---
title: Features overview
url: https://platform.claude.com/docs/en/build-with-claude/overview
description: Explore Claude's advanced features and capabilities.
---

For each feature’s eligibility under zero data retention (ZDR) and HIPAA readiness, see [API and data retention](https://platform.claude.com/docs/en/manage-claude/api-and-data-retention#feature-eligibility).

For administration and governance, see the [Admin API](https://platform.claude.com/docs/en/manage-claude/admin-api), the [Usage and Cost Analytics API](https://platform.claude.com/docs/en/manage-claude/usage-cost-analytics-api), and the [Compliance API](https://platform.claude.com/docs/en/manage-claude/compliance-api).

## Platform features

These Claude Platform features work across its APIs. Each feature’s page says where you can use it.

<Tip>
  You can programmatically discover which capabilities a model supports. The [Models API](https://platform.claude.com/docs/en/api/models/list) returns `max_input_tokens`, `max_tokens`, and a `capabilities` object for every available model.
</Tip>
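
As a minimal sketch of that check, the following code filters a model list by capability and input size. The `example_capability` key, the model IDs, the token counts, and the helper names are placeholders for illustration.

```python
import json
import os
import urllib.request


def fetch_models() -> list:
    """Fetch the first page of the model list (needs ANTHROPIC_API_KEY)."""
    request = urllib.request.Request(
        "https://api.anthropic.com/v1/models",
        headers={
            "x-api-key": os.environ["ANTHROPIC_API_KEY"],
            "anthropic-version": "2026-10-21",
        },
    )
    with urllib.request.urlopen(request) as response:
        return json.load(response)["data"]


def select_models(models: list, capability: str, min_input_tokens: int) -> list:
    """Return the IDs of models that have the capability and enough input room."""
    selected = []
    for model in models:
        # A capability maps to an object with a "supported" flag.
        entry = (model.get("capabilities") or {}).get(capability) or {}
        input_limit = model.get("max_input_tokens") or 0
        if entry.get("supported") and input_limit >= min_input_tokens:
            selected.append(model["id"])
    return selected


# Hypothetical data standing in for the result of fetch_models().
SAMPLE_MODELS = [
    {"id": "model-a", "max_input_tokens": 200_000, "max_tokens": 8_000,
     "capabilities": {"example_capability": {"supported": True}}},
    {"id": "model-b", "max_input_tokens": 50_000, "max_tokens": 8_000,
     "capabilities": {"example_capability": {"supported": True}}},
    {"id": "model-c", "max_input_tokens": 200_000, "max_tokens": 8_000,
     "capabilities": {"example_capability": {"supported": False}}},
]

print(select_models(SAMPLE_MODELS, "example_capability", 100_000))  # ['model-a']
```

A missing capability is treated as unsupported, which is the safer default when the list contains models you have not seen before.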

| Feature | Description |
| :---- | :---- |
| [Advisor tool](https://platform.claude.com/docs/en/agents-and-tools/tool-use/advisor-tool) | Lets a faster executor model consult a more capable advisor model mid-generation for a plan or a course correction. |
| [Agent Skills](https://platform.claude.com/docs/en/agents-and-tools/agent-skills/overview) | Reusable packages of instructions, metadata, and optional scripts that Claude uses automatically when they are relevant to a task. |
| ↳ [Custom Skills](https://platform.claude.com/docs/en/build-with-claude/skills-guide#managing-custom-skills) | Skills you write and upload to your workspace. |
| ↳ [Pre-built Agent Skills](https://platform.claude.com/docs/en/agents-and-tools/agent-skills/overview#pre-built-agent-skills) | Anthropic’s pre-built skills for PowerPoint, Excel, Word, and PDF files. |
| [Batch processing](https://platform.claude.com/docs/en/build-with-claude/batch-processing) | Processes many Messages API requests asynchronously in one batch, at half the standard price. |
| [Browser and computer use SDK toolsets](https://platform.claude.com/docs/en/agents-and-tools/tool-use/browser-use-sdk) | Classes in the Python and TypeScript SDKs that connect the browser use or computer use tool to a browser or desktop that you supply. |
| [Browser use tool](https://platform.claude.com/docs/en/agents-and-tools/tool-use/browser-use-tool) | Lets Claude navigate, read, and interact with webpages in your own browser environment. |
| [Citations](https://platform.claude.com/docs/en/build-with-claude/citations) | Claude’s answers about your documents cite the exact passages that support each claim. |
| [Classifier refusals](https://platform.claude.com/docs/en/build-with-claude/refusals-and-fallback) | Safety classifiers on some models can decline a request; the decline comes back as a normal response, not an error. |
| ↳ [Client-side fallback](https://platform.claude.com/docs/en/build-with-claude/refusals-and-fallback/client-side-fallback) | A middleware in the Anthropic SDKs that retries a refused request on the fallback models you list. |
| ↳ [Fallback credit](https://platform.claude.com/docs/en/build-with-claude/fallback-credit) | Bills a retry of a refused request on another model as if the conversation had been on that model from the start, so you do not pay the prompt-cache write twice. |
| ↳ [Server-side fallback](https://platform.claude.com/docs/en/build-with-claude/refusals-and-fallback/server-side-fallback) | The API retries a refused request on a fallback model within the same call and returns one response. |
| [Computer use tool](https://platform.claude.com/docs/en/agents-and-tools/tool-use/computer-use-tool) | Gives Claude screenshot, mouse, and keyboard control of a desktop environment. |
| [Custom tools](https://platform.claude.com/docs/en/agents-and-tools/tool-use/define-tools) | Tools you define with a name, description, and input schema. Claude requests a call; your code runs the tool and returns the result. |
| [Data residency](https://platform.claude.com/docs/en/manage-claude/data-residency) | Controls for where model inference runs (inference geo) and where data is stored at rest (workspace geo). |
| [Effort](https://platform.claude.com/docs/en/build-with-claude/effort) | A setting that controls how many tokens Claude spends on a response, trading thoroughness for token efficiency. |
| ↳ [Per-message effort](https://platform.claude.com/docs/en/build-with-claude/effort-per-message) | Changes the effort level for later turns of a conversation with a per-message `output_config`, without invalidating the prompt cache. |
| [Fast mode](https://platform.claude.com/docs/en/build-with-claude/fast-mode) | Up to 2.5 times as many output tokens per second from supported models, at premium pricing. |
| [Files API](https://platform.claude.com/docs/en/build-with-claude/files) | Lets you upload a file once, refer to it by `file_id` in later requests, and download files that skills or the code execution tool create. |
| [MCP connector](https://platform.claude.com/docs/en/agents-and-tools/mcp-connector) | Connects Claude to remote MCP servers so it can call their tools, without you running your own MCP client. |
| ↳ [Client-side MCP helpers](https://platform.claude.com/docs/en/agents-and-tools/mcp-connector#client-side-mcp-helpers) | SDK helpers that convert between MCP types and Claude API types when you run your own MCP client, for example to use local servers, prompts, or resources. |
| [MCP tunnels](https://platform.claude.com/docs/en/agents-and-tools/mcp-tunnels/claude-platform/overview) | Connects Claude to MCP servers inside your private network over an outbound-only connection, with no inbound ports open. |
| [Mid-conversation system messages](https://platform.claude.com/docs/en/build-with-claude/mid-conversation-system-messages) | A system instruction added partway through a conversation, without changing the top-level system prompt or the cached prefix before it. |
| ↳ [Mid-conversation tool changes](https://platform.claude.com/docs/en/build-with-claude/mid-conversation-system-messages#mid-conversation-tool-changes) | Offers or withdraws tools partway through a conversation without changing the `tools` array, so the cached prefix stays valid. |
| ↳ [Turn-scoped system messages](https://platform.claude.com/docs/en/build-with-claude/mid-conversation-system-messages#turn-scoped-system-messages) | A mid-conversation system message that applies only until the next user message, then stays in the history but renders nothing and costs no input tokens. |
| [Multilingual support](https://platform.claude.com/docs/en/build-with-claude/multilingual-support) | Claude works in many languages, with strong performance relative to English. |
| [OpenTelemetry](https://platform.claude.com/docs/en/manage-claude/opentelemetry) | Traces your Messages API requests, tool uses, and Managed Agents sessions with OpenTelemetry spans from the Anthropic SDK and the Claude API. |
| ↳ [API tracing](https://platform.claude.com/docs/en/manage-claude/opentelemetry/api) | OpenTelemetry spans that the Claude API sends to your observability platform for each model request and tool use that it runs. |
| ↳ [SDK tracing](https://platform.claude.com/docs/en/manage-claude/opentelemetry/sdk) | OpenTelemetry spans that the Anthropic SDK emits in your application for each request it sends and each tool that its tool runner runs. |
| [Parallel tool use](https://platform.claude.com/docs/en/agents-and-tools/tool-use/parallel-tool-use) | Claude can call several tools in one response. |
| [PDF support](https://platform.claude.com/docs/en/build-with-claude/pdf-support) | Lets Claude read the text, pictures, charts, and tables in PDFs that you send. |
| [Programmatic tool calling](https://platform.claude.com/docs/en/agents-and-tools/tool-use/programmatic-tool-calling) | Lets Claude call your tools from code in the code execution container, instead of making one model round trip for each call. |
| [Prompt caching](https://platform.claude.com/docs/en/build-with-claude/prompt-caching) | Reuses a cached prompt prefix from a recent request to reduce processing time and cost. |
| ↳ [1-hour duration](https://platform.claude.com/docs/en/build-with-claude/prompt-caching#1-hour-cache-duration) | A 1-hour prompt cache lifetime, at a higher cache write price than the 5-minute default. |
| ↳ [5-minute duration (default)](https://platform.claude.com/docs/en/build-with-claude/prompt-caching#how-prompt-caching-works) | The default prompt cache lifetime. Each use of the cached content refreshes it at no extra cost. |
| ↳ [Automatic caching](https://platform.claude.com/docs/en/build-with-claude/prompt-caching#automatic-caching) | Prompt caching with one top-level `cache_control` field: the cache breakpoint goes on the last cacheable block and moves forward as the conversation grows. |
| ↳ [Cache diagnostics](https://platform.claude.com/docs/en/build-with-claude/cache-diagnostics) | Compares a request with your previous one and reports where the prompt prefix changed, to explain cache misses. |
| ↳ [Explicit cache breakpoints](https://platform.claude.com/docs/en/build-with-claude/prompt-caching#explicit-cache-breakpoints) | Prompt caching with `cache_control` on individual content blocks, to choose exactly what is cached. |
| [SDK middleware](https://platform.claude.com/docs/en/cli-sdks-libraries/middleware) | A hook in the Anthropic SDKs that runs your code before each request is sent and after its response is received. |
| [Search results](https://platform.claude.com/docs/en/build-with-claude/search-results) | Content blocks that hold your own search results, with a source and title, so Claude can cite them the same way it cites web search results. |
| [Service tiers](https://platform.claude.com/docs/en/api/service-tiers) | Lets a request use your organization’s Priority Tier capacity. |
| [Session budgets](https://platform.claude.com/docs/en/managed-agents/budgets) | A hard spending limit in US dollars for a single session, measured at public list prices. |
| [Streaming refusals](https://platform.claude.com/docs/en/test-and-evaluate/strengthen-guardrails/handle-streaming-refusals) | A streamed response ends with a `stop_reason` of `"refusal"` when streaming classifiers stop it for a possible policy violation. |
| [Structured outputs](https://platform.claude.com/docs/en/build-with-claude/structured-outputs) | Makes Claude’s response follow a JSON schema that you provide. |
| [Task budgets](https://platform.claude.com/docs/en/build-with-claude/task-budgets) | Tells Claude how many tokens it has for a full agentic loop, so it can plan its work and finish before the budget runs out. |
| [Thinking](https://platform.claude.com/docs/en/build-with-claude/thinking) | Claude works through a problem in thinking blocks before it writes its answer. |
| ↳ [Adaptive thinking](https://platform.claude.com/docs/en/build-with-claude/thinking/adaptive) | Thinking mode in which Claude decides, for each request, whether to think and how much. |
| ↳ [Extended thinking](https://platform.claude.com/docs/en/build-with-claude/extended-thinking) | Manual thinking mode in which you set a fixed thinking token budget (`budget_tokens`) on each request. |
| ↳ [Interleaved thinking](https://platform.claude.com/docs/en/build-with-claude/thinking/interleaved) | Claude thinks between tool calls, reasoning about each result before it acts. |
| ↳ [Preserved thinking](https://platform.claude.com/docs/en/build-with-claude/preserved-thinking) | Claude uses thinking blocks from earlier turns only if the current model can read them and nothing before them (system prompt, tools, earlier messages) has changed. |
| ↳ [Progress updates](https://platform.claude.com/docs/en/build-with-claude/thinking/progress-updates) | Short notes that Claude writes between tool calls, returned as text while the reasoning stays hidden. |
| ↳ [Thinking titles](https://platform.claude.com/docs/en/build-with-claude/thinking/titles) | Short status lines that say what Claude is working on, streamed while it thinks. |
| ↳ [Turning off thinking](https://platform.claude.com/docs/en/build-with-claude/thinking/turn-off) | Claude answers with no up-front thinking, on models that allow it. |
| [Threshold compaction](https://platform.claude.com/docs/en/build-with-claude/compaction-threshold) | Automatic compaction: when a conversation reaches a token threshold, the API summarizes older context inside the request. |
| [Token counting](https://platform.claude.com/docs/en/build-with-claude/token-counting) | Counts the tokens in a message before you send it to Claude. |
| [Tool runner](https://platform.claude.com/docs/en/agents-and-tools/tool-use/tool-runner) | An SDK helper that runs the tool-use loop for you: it runs your tools when Claude calls them and sends the results back. |
| [Tool search tool](https://platform.claude.com/docs/en/agents-and-tools/tool-use/tool-search-tool) | Lets Claude search your tool catalog and load only the tool definitions it needs. |
| [Vision (images)](https://platform.claude.com/docs/en/build-with-claude/vision) | Claude can read and analyze images that you send to it. |
| [Web domain restrictions](https://platform.claude.com/docs/en/managed-agents/tools-web-restrictions) | Lists of allowed or blocked domains that control which sites the web search and web fetch tools can reach. |
| [Web fetch tool](https://platform.claude.com/docs/en/agents-and-tools/tool-use/web-fetch-tool) | A server tool that lets Claude retrieve the full content of webpages and PDF documents at given URLs. |
| ↳ [Dynamic filtering](https://platform.claude.com/docs/en/agents-and-tools/tool-use/web-fetch-tool#dynamic-filtering) | Claude writes and runs code that filters fetched content before it reaches the context window. |
| [Web search tool](https://platform.claude.com/docs/en/agents-and-tools/tool-use/web-search-tool) | A server tool that lets Claude search the web for current information. |
| ↳ [Dynamic filtering](https://platform.claude.com/docs/en/agents-and-tools/tool-use/web-search-tool#dynamic-filtering) | Claude writes and runs code that filters search results before they reach the context window. |
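
Custom tools, parallel tool use, and the tool runner all rest on the same loop: Claude requests one or more calls, and your code runs them and sends the results back. The following is a minimal hand-written sketch of that loop, not the SDK tool runner itself. The `add` tool, the `send` callable, the turn limit, and the scripted responses are hypothetical stand-ins.

```python
# Hypothetical custom tool: a name, a description, and an input schema.
TOOLS = [{
    "name": "add",
    "description": "Add two integers.",
    "input_schema": {
        "type": "object",
        "properties": {"a": {"type": "integer"}, "b": {"type": "integer"}},
        "required": ["a", "b"],
    },
}]
HANDLERS = {"add": lambda args: str(args["a"] + args["b"])}


def run_tool_loop(send, messages: list, max_turns: int = 10) -> dict:
    """Call send() until a response no longer asks for a tool."""
    for _ in range(max_turns):
        response = send(messages, TOOLS)
        messages.append({"role": "assistant", "content": response["content"]})
        if response["stop_reason"] != "tool_use":
            return response
        # One response can hold several calls; answer them all in one message.
        results = [
            {
                "type": "tool_result",
                "tool_use_id": block["id"],
                "content": HANDLERS[block["name"]](block["input"]),
            }
            for block in response["content"]
            if block["type"] == "tool_use"
        ]
        messages.append({"role": "user", "content": results})
    raise RuntimeError("tool loop did not finish within max_turns")


# Hypothetical scripted responses standing in for Messages API calls.
script = iter([
    {"stop_reason": "tool_use", "content": [
        {"type": "tool_use", "id": "call_1", "name": "add", "input": {"a": 1, "b": 2}},
        {"type": "tool_use", "id": "call_2", "name": "add", "input": {"a": 3, "b": 4}},
    ]},
    {"stop_reason": "end_turn", "content": [{"type": "text", "text": "3 and 7"}]},
])

conversation = [{"role": "user", "content": "Add 1 + 2 and 3 + 4."}]
final = run_tool_loop(lambda messages, tools: next(script), conversation)
print(final["content"][0]["text"])  # 3 and 7
```

Each result carries the `tool_use_id` of the call it answers, which is how parallel calls are matched to their results.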
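
Automatic caching and explicit cache breakpoints differ mainly in where `cache_control` goes in the request body. This sketch builds one body of each kind without sending it. The helper names, the `MODEL_ID` placeholder, and the `max_tokens` value are assumptions; check the prompt caching page for minimum cacheable lengths and current field values.

```python
def cache_control(one_hour: bool = False) -> dict:
    """Use the default 5-minute lifetime, or ask for the 1-hour duration."""
    control = {"type": "ephemeral"}
    if one_hour:
        control["ttl"] = "1h"
    return control


def automatic_body(system: str, messages: list) -> dict:
    """One top-level field: the breakpoint follows the last cacheable block."""
    return {
        "model": "MODEL_ID",  # placeholder, not a real model name
        "max_tokens": 1024,   # illustrative value
        "cache_control": cache_control(),
        "system": system,
        "messages": messages,
    }


def explicit_body(system: str, messages: list) -> dict:
    """A breakpoint on one block: the cached prefix ends at the system prompt."""
    return {
        "model": "MODEL_ID",  # placeholder, not a real model name
        "max_tokens": 1024,   # illustrative value
        "system": [{
            "type": "text",
            "text": system,
            "cache_control": cache_control(one_hour=True),
        }],
        "messages": messages,
    }


turns = [{"role": "user", "content": "Summarize section 2."}]
auto = automatic_body("A long, stable system prompt.", turns)
explicit = explicit_body("A long, stable system prompt.", turns)

print(auto["cache_control"])                   # {'type': 'ephemeral'}
print(explicit["system"][0]["cache_control"])  # {'type': 'ephemeral', 'ttl': '1h'}
```

The automatic form tends to suit a growing conversation, while the explicit form suits a fixed prefix that many unrelated requests share.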

## Messages API features

| Feature | Description |
| :---- | :---- |
| [Apple Foundation Models](https://platform.claude.com/docs/en/cli-sdks-libraries/libraries/apple-foundation-models) | A Swift package that makes Claude available as a language model in Apple’s Foundation Models framework. |
| [Async tools](https://platform.claude.com/docs/en/agents-and-tools/tool-use/async-tools) | Lets you answer a slow tool call right away so Claude keeps working, then send the tool’s result when it’s ready. |
| [Bash tool](https://platform.claude.com/docs/en/agents-and-tools/tool-use/bash-tool) | Lets Claude request shell commands, which run in a bash session that keeps its state between commands. |
| [Code execution tool](https://platform.claude.com/docs/en/agents-and-tools/tool-use/code-execution-tool) | Lets Claude run Python and Bash code in a sandboxed container. |
| [Context editing](https://platform.claude.com/docs/en/build-with-claude/context-editing) | Clears selected content, such as old tool results or old thinking blocks, from the conversation history as it grows. |
| [Enterprise Frontier Safeguards](https://platform.claude.com/docs/en/manage-claude/enterprise-frontier-safeguards/overview) | Zero data retention (ZDR) for eligible organizations that use Claude’s most capable models. Sealed Safety Data, the encrypted copy of your prompts and responses, is written to storage that you own. Anthropic Human Review is always off, so your own team reviews the cases that automated safety monitoring flags. |
| ↳ [Enterprise Frontier Safeguards for customer traffic](https://platform.claude.com/docs/en/manage-claude/enterprise-frontier-safeguards/platforms) | Lets an approved company offer Enterprise Frontier Safeguards to its own eligible customers. |
| ↳ [Safety Cases API](https://platform.claude.com/docs/en/manage-claude/enterprise-frontier-safeguards/safety-cases-api) | Lets your own tools list Safety Cases, read their flagged messages, and send your team’s response. |
| [Forced tool use](https://platform.claude.com/docs/en/agents-and-tools/tool-use/define-tools#forcing-tool-use) | Makes Claude call a tool (any of those you provide, or one specific tool) instead of answering directly. |
| [Linked billing](https://platform.claude.com/docs/en/manage-claude/oauth-apps/linked-billing) | Lets your customers pay for the Claude usage in your product through their own Claude organization. |
| [Memory tool](https://platform.claude.com/docs/en/agents-and-tools/tool-use/memory-tool) | Lets Claude store and read information across conversations in a directory of memory files. |
| ↳ [Memory tool helpers](https://platform.claude.com/docs/en/agents-and-tools/tool-use/memory-tool#implement-the-memory-handler) | SDK helpers that handle the memory tool’s interface and tool-use loop, so your code supplies only the storage. |
| [Message streaming](https://platform.claude.com/docs/en/build-with-claude/streaming) | Delivers a Messages API response incrementally, as server-sent events, while it is generated. |
| ↳ [Fine-grained tool streaming](https://platform.claude.com/docs/en/agents-and-tools/tool-use/fine-grained-tool-streaming) | Streams a tool’s input to your client as Claude writes it, without the server first buffering and checking the JSON. On models later than Claude 5.5, a strict tool’s input can arrive in larger parts or all at once. |
| [Message threads](https://platform.claude.com/docs/en/build-with-claude/message-threads) | Gives long-running agents a faster time to first token, especially in long conversations, by sending only the new messages on each request. |
| [On-demand compaction](https://platform.claude.com/docs/en/build-with-claude/compaction-on-demand) | Replaces the earlier messages of a conversation with a summary that Claude writes when your application asks for it. |
| ↳ [Background compaction](https://platform.claude.com/docs/en/build-with-claude/compaction-background) | Runs the on-demand compaction request while the conversation continues on its full history, then swaps in the summary when it arrives. |
| ↳ [Compaction and preserved thinking](https://platform.claude.com/docs/en/build-with-claude/compaction-thinking-blocks) | On models with preserved thinking, thinking blocks in the turns you keep after on-demand compaction can stay valid, under the conditions listed on the feature’s page. |
| ↳ [Keep-tail compaction](https://platform.claude.com/docs/en/build-with-claude/compaction-keep-recent-turns) | On-demand compaction that summarizes the older turns and keeps the last few turns word for word after the summary. |
| ↳ [Tool runner compaction helper](https://platform.claude.com/docs/en/build-with-claude/compaction-on-demand#compact-in-a-loop) | A method on the SDK tool runner that sends the compaction request for you once the current turn and its tool calls finish. |
| [OpenAI SDK compatibility](https://platform.claude.com/docs/en/cli-sdks-libraries/libraries/openai-sdk) | A compatibility layer that lets you call the Claude API with the OpenAI SDK, meant for testing and comparing models. |
| [Resumable Messages](https://platform.claude.com/docs/en/build-with-claude/resumption) | Continues a long response from where it stopped, with a resumption token. |
| [Strict tool use](https://platform.claude.com/docs/en/agents-and-tools/tool-use/strict-tool-use) | Makes Claude’s tool inputs follow the tool’s JSON Schema. |
| [Text editor tool](https://platform.claude.com/docs/en/agents-and-tools/tool-use/text-editor-tool) | Lets Claude view, create, and edit text files with an Anthropic-defined tool. |
| [Typed structured output helpers](https://platform.claude.com/docs/en/build-with-claude/structured-outputs#usage) | SDK helpers that build the JSON schema from a type in your code and parse Claude’s response into that type. |
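
To show what message streaming and fine-grained tool streaming mean for a client, this sketch reassembles text and tool input from server-sent events. It assumes one `data:` line for each event, and the sample stream is hand-written and abbreviated (real streams include more event types). The `read_stream` helper is hypothetical, and the SDKs offer their own streaming helpers.

```python
import json


def read_stream(lines) -> dict:
    """Accumulate text, tool inputs, and the stop reason from SSE lines."""
    text, fragments, stop_reason = [], {}, None
    for line in lines:
        if not line.startswith("data:"):
            continue  # skip "event:" lines and blank separators
        event = json.loads(line[len("data:"):])
        if event["type"] == "content_block_delta":
            delta = event["delta"]
            if delta["type"] == "text_delta":
                text.append(delta["text"])
            elif delta["type"] == "input_json_delta":
                # Group fragments by content block index.
                fragments.setdefault(event["index"], []).append(delta["partial_json"])
        elif event["type"] == "message_delta":
            stop_reason = event["delta"].get("stop_reason")

    tool_inputs = {}
    for index, parts in fragments.items():
        try:
            tool_inputs[index] = json.loads("".join(parts) or "{}")
        except json.JSONDecodeError:
            # Unchecked input can be incomplete, so mark it instead of failing.
            tool_inputs[index] = None
    return {"text": "".join(text), "tool_inputs": tool_inputs, "stop_reason": stop_reason}


# Hypothetical, abbreviated stream.
SAMPLE = r"""
event: content_block_delta
data: {"type": "content_block_delta", "index": 0, "delta": {"type": "text_delta", "text": "Check"}}

event: content_block_delta
data: {"type": "content_block_delta", "index": 0, "delta": {"type": "text_delta", "text": "ing."}}

event: content_block_delta
data: {"type": "content_block_delta", "index": 1, "delta": {"type": "input_json_delta", "partial_json": "{\"city\": "}}

event: content_block_delta
data: {"type": "content_block_delta", "index": 1, "delta": {"type": "input_json_delta", "partial_json": "\"Paris\"}"}}

event: message_delta
data: {"type": "message_delta", "delta": {"stop_reason": "tool_use"}}
"""

result = read_stream(SAMPLE.splitlines())
print(result["text"], result["tool_inputs"])  # Checking. {1: {'city': 'Paris'}}
```

Because the fragments are parsed only after they are joined, the code behaves the same whether the input arrives in small parts, large parts, or all at once.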
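
Keep-tail compaction can be pictured as splitting the history at a turn boundary. The following is a conceptual sketch on a local list, not the API’s compaction request. The `keep_tail` and `summarize` names, the summary text, and the rule that a turn starts at a plain-text user message are the sketch’s own.

```python
def keep_tail(messages: list, summarize, keep_turns: int) -> list:
    """Replace older turns with a summary and keep the last turns unchanged."""
    if keep_turns < 1:
        raise ValueError("keep_turns must be at least 1")
    # In this sketch, a turn starts at a user message with string content, so
    # tool results (list content) stay with the calls they answer.
    starts = [
        i for i, message in enumerate(messages)
        if message["role"] == "user" and isinstance(message["content"], str)
    ]
    if len(starts) <= keep_turns:
        return list(messages)  # nothing old enough to summarize
    cut = starts[-keep_turns]
    summary = {"role": "assistant", "content": f"Summary: {summarize(messages[:cut])}"}
    return [summary] + messages[cut:]


def fake_summarize(older: list) -> str:
    """Hypothetical stand-in for the summary that Claude writes."""
    return f"{len(older)} earlier messages"


history = []
for n in (1, 2, 3):
    history.append({"role": "user", "content": f"question {n}"})
    history.append({"role": "assistant", "content": f"answer {n}"})

compacted = keep_tail(history, fake_summarize, keep_turns=2)
print(compacted[0]["content"])  # Summary: 2 earlier messages
print(len(compacted))           # 5
```

Cutting at a turn boundary avoids keeping a tool result whose matching tool call was summarized away.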

## Managed Agents features

| Feature | Description |
| :---- | :---- |
| [Agent configurations](https://platform.claude.com/docs/en/managed-agents/agent-setup) | A reusable, versioned configuration of the model, system prompt, tools, MCP servers, and skills that a session runs. |
| [Agent toolset](https://platform.claude.com/docs/en/managed-agents/tools) | A set of built-in tools (bash, read, write, edit, glob, grep, web fetch, and web search) that the agent uses in its sandbox. |
| [Async tools in Claude Managed Agents](https://platform.claude.com/docs/en/managed-agents/async-tools) | Lets the agent keep working and respond to your messages while its tool calls run. |
| [Cloud sandboxes](https://platform.claude.com/docs/en/managed-agents/environments) | Isolated Linux containers on Anthropic-managed infrastructure where a session’s tools and code run. |
| [Console agent builder](https://platform.claude.com/docs/en/managed-agents/onboarding) | A visual interface in the Claude Console to create, configure, and test agents. |
| [Dreams](https://platform.claude.com/docs/en/managed-agents/dreams) | A job that reads a memory store and past session transcripts and writes a new, reorganized memory store. |
| [Event deltas](https://platform.claude.com/docs/en/managed-agents/event-deltas) | Live previews of the agent’s response text on the session event stream while the model is still generating it. |
| [GitHub access](https://platform.claude.com/docs/en/managed-agents/github) | Access to GitHub from a session: repositories mounted in the sandbox, and the GitHub MCP server for pull requests. |
| [Memory stores](https://platform.claude.com/docs/en/managed-agents/memory) | Collections of text documents that an agent reads and writes, so that information persists across sessions. |
| [Multiagent orchestration](https://platform.claude.com/docs/en/managed-agents/multiagent-orchestration) | Lets a session’s agent hand work to other agents, as subagents or in workflows, and consult an advisor model. |
| ↳ [Dynamic workflows](https://platform.claude.com/docs/en/managed-agents/workflow-runs) | Programs that an agent writes to run many agents in the background and combine their results. |
| ↳ [Session threads](https://platform.claude.com/docs/en/managed-agents/session-threads) | The threads in which the agents of a multiagent session work. You can list, stream, interrupt, and archive them. |
| [Outcomes](https://platform.claude.com/docs/en/managed-agents/define-outcomes) | A target result for a session, with a rubric that a separate grader uses to check the agent’s work until the target is met. |
| [Permission policies](https://platform.claude.com/docs/en/managed-agents/permission-policies) | Settings that control whether each call to the agent’s built-in, MCP, and custom tools is allowed, waits for your approval, or is checked by the server. |
| [Scheduled deployments](https://platform.claude.com/docs/en/managed-agents/scheduled-deployments) | Runs an agent on a cron schedule, so that its sessions start automatically. |
| [Self-hosted Claude Managed Agents](https://platform.claude.com/docs/en/managed-agents/self-hosted) | The whole Managed Agents service on your own infrastructure: you host the API, the agent loop, the storage, and the sandboxes. |
| [Self-hosted sandboxes](https://platform.claude.com/docs/en/managed-agents/self-hosted-sandboxes) | Sandboxes on your own infrastructure that run the agent’s tool calls, while Claude still runs on Anthropic’s side. |
| ↳ [Memory stores in self-hosted sandboxes](https://platform.claude.com/docs/en/managed-agents/self-hosted-sandboxes-memory) | Memory stores that your worker downloads into a self-hosted sandbox and syncs back to the store. |
| ↳ [Prebuilt self-hosted workers](https://platform.claude.com/docs/en/managed-agents/self-hosted-sandboxes-workers) | Workers in the `ant` CLI and the Python, TypeScript, and Go SDKs that claim sessions from a self-hosted environment and run their tool calls. |
| [Session viewer](https://platform.claude.com/docs/en/managed-agents/session-observability) | A viewer in the Claude Console, plus per-session usage totals, that shows what an agent did and what it used. |
| [Vaults](https://platform.claude.com/docs/en/managed-agents/vaults) | Stores of per-user credentials for third-party services that you register once and reference by ID when you create a session. |
| ↳ [Workload authorization grants](https://platform.claude.com/docs/en/managed-agents/workload-authorization-grants) | Short-lived signed grants that let an agent call an OAuth-protected MCP server as itself, with no secret for you to store. |
| [Webhooks](https://platform.claude.com/docs/en/managed-agents/webhooks) | Notifications to your HTTPS endpoint when events happen in your Managed Agents resources, such as a change in a session’s status. |
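
Outcomes describe a loop in which the agent works and a separate grader checks the work against a rubric. This is a conceptual sketch of that loop, not the Managed Agents API. The function names, the keyword-matching grader, and the feedback format are placeholders for illustration.

```python
def pursue_outcome(work, grade, rubric: list, max_iterations: int = 3) -> tuple:
    """Alternate work and grading until no rubric criterion is left unmet."""
    draft, unmet = "", list(rubric)
    for iteration in range(1, max_iterations + 1):
        draft = work(draft, unmet)    # the agent sees what is still missing
        unmet = grade(draft, rubric)  # the grader sees only the draft and rubric
        if not unmet:
            return draft, iteration
    # The loop is capped by max_iterations, which defaults to 3 for an outcome.
    raise RuntimeError(f"unmet criteria: {unmet}")


def fake_agent(draft: str, unmet: list) -> str:
    """Hypothetical agent that addresses one criterion on each pass."""
    return draft + unmet[0] + "\n"


def fake_grader(draft: str, rubric: list) -> list:
    """Hypothetical grader that looks for each criterion as plain text."""
    return [criterion for criterion in rubric if criterion not in draft]


report, passes = pursue_outcome(fake_agent, fake_grader, ["Summary", "Risks"])
print(passes)  # 2
```

Keeping the grader separate means the agent does not decide for itself that the target is met.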