---
title: Text watermark
url: https://platform.claude.com/docs/en/build-with-claude/text-watermark
description: What Anthropic's text watermark leaves unchanged, where to find the models and platforms it covers, and which sampling parameters to omit if you rely on it.
---

Text generated by supported Claude models carries Anthropic’s text watermark. [How Claude marks AI-generated content](https://support.claude.com/en/articles/16266773-how-claude-marks-ai-generated-content) lists the models and platforms it covers, and [How Claude’s text watermark works](https://www.anthropic.com/news/claude-text-watermark) gives the background.

The watermark doesn’t change the meaning, quality, or readability of the output. It adds no tokens or hidden characters and carries no information about you or your organization. You don’t need to change your requests or response handling for it. If you rely on the watermark and set `temperature`, `top_p`, or `top_k`, see [Sampling settings](https://platform.claude.com/docs/en/build-with-claude/text-watermark#sampling-settings).

## Sampling settings

**This section applies to:** Claude Opus 4.6, Claude Sonnet 4.6, Claude Opus 4.5, Claude Sonnet 4.5, Claude Haiku 4.5, Claude Opus 3 ([model access on request](https://www.anthropic.com/research/deprecation-updates-opus-3))

If you need your output to carry the watermark, omit `temperature`, `top_p`, and `top_k` from your requests. If a request sets any of them to a non-default value, the output might not carry the watermark.
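The following minimal sketch shows one way to omit the three parameters, assuming your code builds the request body as a dictionary with the parameters at the top level, as in a Messages API request. The helper `without_sampling_params` is hypothetical, and the model ID, prompt, and parameter values are illustrative.

```python
import json

# The parameters to omit if you need the output to carry the watermark.
SAMPLING_PARAMS = ("temperature", "top_p", "top_k")


def without_sampling_params(body: dict) -> dict:
    """Hypothetical helper: return a copy of body without the sampling parameters.

    Assumption: the parameters are top-level keys of the request body.
    """
    return {key: value for key, value in body.items() if key not in SAMPLING_PARAMS}


# Illustrative request body; the model ID and values are examples only.
request_body = {
    "model": "claude-sonnet-4-6",
    "max_tokens": 1024,
    "temperature": 0.2,
    "top_k": 40,
    "messages": [{"role": "user", "content": "Summarize this report."}],
}

# The original dictionary is left unchanged; send the cleaned copy instead.
cleaned_body = without_sampling_params(request_body)
print(json.dumps(cleaned_body, indent=2))
```

The sketch removes the keys rather than setting them to default values, so it doesn’t depend on knowing each parameter’s default.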

Your framework or client library might set these parameters even if your own code doesn’t. If you need the watermark, check both the library’s settings and the request body it sends, and remove any of the three parameters it sets.
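As a rough sketch of that check, assume you can capture the raw JSON body your library sends, for example through its debug logging or a request hook. How you capture it depends on the library and isn’t shown here. The helper `find_sampling_params` is hypothetical, and `captured_body` is an illustrative payload, not the output of any real library.

```python
import json

# The parameters to look for in the outgoing request.
SAMPLING_PARAMS = ("temperature", "top_p", "top_k")


def find_sampling_params(raw_body: bytes) -> list:
    """Hypothetical helper: list the sampling parameters present in a JSON body.

    Assumption: the body is a JSON object with these names as top-level keys.
    """
    body = json.loads(raw_body)
    return [name for name in SAMPLING_PARAMS if name in body]


# Illustrative payload standing in for a body captured from your library.
captured_body = (
    b'{"model": "claude-sonnet-4-6", "max_tokens": 1024, "temperature": 0.7, '
    b'"messages": [{"role": "user", "content": "Hello"}]}'
)

found = find_sampling_params(captured_body)
if found:
    print("Remove from library settings:", ", ".join(found))
# prints "Remove from library settings: temperature"
```

Checking the serialized body catches values the library adds after your code hands off the request. The sketch only looks at top-level keys, so adjust it if your library or platform nests or renames these parameters.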