---
title: Using the Messages API
url: https://platform.claude.com/docs/en/build-with-claude/working-with-messages
description: "Request patterns for the Messages API: a basic request, multi-turn conversations, mid-conversation system messages, prefill and its alternatives, and images."
featureMetadata:
  status: stable
  zdr:
    eligibility: eligible
    note: Restrictions apply to [Covered Models](https://platform.claude.com/docs/en/manage-claude/api-and-data-retention#model-specific-data-retention-requirements). Standard API calls for generating Claude responses.
  supportedModels:
    - claude-fable-5-2
    - claude-mythos-5-2
    - claude-fable-5-1
    - claude-mythos-5-1
    - claude-fable-5
    - claude-mythos-5
    - claude-mythos-preview
    - claude-opus-5-6
    - claude-opus-5-5
    - claude-opus-5
    - claude-sonnet-5-6
    - claude-sonnet-5-5
    - claude-sonnet-5
    - claude-haiku-5-5
    - claude-haiku-4-5-20251001
    - claude-opus-4-8
    - claude-opus-4-7
    - claude-opus-4-6
    - claude-sonnet-4-6
    - claude-opus-4-5-20251101
  supportedPlatforms:
    Claude API: stable
    Amazon Bedrock: stable
    Amazon Bedrock (bedrock-runtime): stable
    Claude Platform on AWS: stable
    Claude Models on Google Cloud (Anthropic managed): stable
    Claude Models on Google Cloud (Google managed): stable
    Microsoft Foundry: stable
---

This page covers a [basic request](https://platform.claude.com/docs/en/build-with-claude/working-with-messages#basic-request-and-response), [multi-turn conversations](https://platform.claude.com/docs/en/build-with-claude/working-with-messages#multiple-conversational-turns), [mid-conversation system messages](https://platform.claude.com/docs/en/build-with-claude/working-with-messages#system-role-in-messages), [prefilling a response](https://platform.claude.com/docs/en/build-with-claude/working-with-messages#putting-words-in-claudes-mouth), [alternatives to a prefill](https://platform.claude.com/docs/en/build-with-claude/working-with-messages#alternatives-to-a-prefill), and [images in requests](https://platform.claude.com/docs/en/build-with-claude/working-with-messages#vision).

Anthropic offers two ways to build with Claude, each suited to different use cases:

|  | Messages API | Claude Managed Agents |
| ----- | ----- | ----- |
| **What it is** | Direct model prompting access | Pre-built, configurable agent harness that runs in managed infrastructure |
| **Best for** | Custom agent loops and fine-grained control | Long-running tasks and asynchronous work |

For complete API specifications, see the [Messages API reference](https://platform.claude.com/docs/en/api/messages/create). For the managed agent harness instead, see the [Claude Managed Agents overview](https://platform.claude.com/docs/en/managed-agents/overview).

## Basic request and response

<CodeGroup>
  ```bash cURL
  curl https://api.anthropic.com/v1/messages \
    -H "x-api-key: $ANTHROPIC_API_KEY" \
    -H "anthropic-version: 2026-10-21" \
    -H "content-type: application/json" \
    -d '{
      "model": "claude-opus-5-6",
      "max_tokens": 1024,
      "messages": [
        {"role": "user", "content": "Hello, Claude"}
      ]
    }'
  ```

  ```bash CLI
  ant messages create \
    --model claude-opus-5-6 \
    --max-tokens 1024 \
    --message '{role: user, content: "Hello, Claude"}'
  ```

  ```python Python
  import anthropic

  message = anthropic.Anthropic().messages.create(
      model="claude-opus-5-6",
      max_tokens=1024,
      messages=[{"role": "user", "content": "Hello, Claude"}],
  )
  print(message)
  ```

  ```typescript TypeScript
  import Anthropic from "@anthropic-ai/sdk";

  const anthropic = new Anthropic();

  const message = await anthropic.messages.create({
    model: "claude-opus-5-6",
    max_tokens: 1024,
    messages: [{ role: "user", content: "Hello, Claude" }]
  });
  console.log(message);
  ```

  ```csharp C#
  AnthropicClient client = new();

  var parameters = new MessageCreateParams
  {
      Model = Model.ClaudeOpus5_6,
      MaxTokens = 1024,
      Messages = [new UserMessageParam { Content = "Hello, Claude" }]
  };
  var message = await client.Messages.Create(parameters);
  Console.WriteLine(message);
  ```

  ```go Go
  client := anthropic.NewClient()

  response, err := client.Messages.New(context.TODO(), anthropic.MessageNewParams{
  	Model:     anthropic.ModelClaudeOpus5_6,
  	MaxTokens: 1024,
  	Messages: []anthropic.MessageParam{
  		anthropic.NewUserMessage(anthropic.NewTextBlock("Hello, Claude")),
  	},
  })
  if err != nil {
  	log.Fatal(err)
  }
  fmt.Println(response.RawJSON())
  ```

  ```java Java
  AnthropicClient client = AnthropicOkHttpClient.fromEnv();

  MessageCreateParams params = MessageCreateParams.builder()
      .model(Model.CLAUDE_OPUS_5_6)
      .maxTokens(1024L)
      .addUserMessage("Hello, Claude")
      .build();

  Message response = client.messages().create(params);
  System.out.println(response);
  ```

  ```php PHP
  $client = new Client();

  $message = $client->messages->create(
      maxTokens: 1024,
      messages: [['role' => 'user', 'content' => 'Hello, Claude']],
      model: Model::CLAUDE_OPUS_5_6,
  );
  echo json_encode($message, JSON_PRETTY_PRINT), PHP_EOL;
  ```

  ```ruby Ruby
  require "anthropic"

  client = Anthropic::Client.new

  message = client.messages.create(
    model: Anthropic::Model::CLAUDE_OPUS_5_6,
    max_tokens: 1024,
    messages: [
      { role: "user", content: "Hello, Claude" }
    ]
  )
  puts message
  ```

  ```rust Rust
  let client = anthropic::Client::from_env()?;

  let params = MessageCreateParams::new(
      Model::ClaudeOpus5_6,
      [MessageParam::user("Hello, Claude")],
      1024, // max_tokens
  );
  let message = client.messages().create(params).await?;
  println!("{message:#?}");
  ```
</CodeGroup>

```json Output
{
  "id": "msg_01XFDUDYJgAACzvnptvVoYEL",
  "type": "message",
  "role": "assistant",
  "content": [
    {
      "type": "text",
      "text": "Hello!"
    }
  ],
  "model": "claude-opus-5-6",
  "stop_reason": "end_turn",
  "stop_sequence": null,
  "usage": {
    "input_tokens": 12,
    "output_tokens": 6
  }
}
```

On every model, refusal responses (`stop_reason: "refusal"`) also include a `stop_details` object that identifies the policy category that triggered the refusal. See [Refusal responses](https://platform.claude.com/docs/en/build-with-claude/refusals-and-fallback/reference/responses) for the field reference and [Refusals and fallback](https://platform.claude.com/docs/en/build-with-claude/refusals-and-fallback#what-to-do) for example handling code.
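
The following minimal sketch shows one way to read a response like the one above: check `stop_reason` first, and then collect the `text` blocks. It assumes that the response is already parsed into a dictionary. The `RefusalError` and `read_reply` names are hypothetical, and the sketch passes `stop_details` along without assuming which fields it holds.

```python
class RefusalError(Exception):
    """Hypothetical error type that carries the stop_details object."""

    def __init__(self, stop_details):
        super().__init__("Claude declined to respond")
        self.stop_details = stop_details


def read_reply(response: dict) -> str:
    """Hypothetical helper: return the reply text, or raise on a refusal."""
    if response["stop_reason"] == "refusal":
        raise RefusalError(response.get("stop_details"))
    # content is an array of blocks, so join only the text blocks.
    return "".join(
        block["text"] for block in response["content"] if block["type"] == "text"
    )


response = {
    "content": [{"type": "text", "text": "Hello!"}],
    "stop_reason": "end_turn",
}
print(read_reply(response))  # Hello!
```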

Omit `temperature`, `top_p`, and `top_k`, and use prompting to guide Claude instead. Starting with [API version `2026-10-21`](https://platform.claude.com/docs/en/api/migration-2026-10-21#sampling-parameters), sending any of them returns a 400 error on every model. On earlier API versions, Claude 4.7 and later models and Claude Mythos Preview [can return a 400 error](https://platform.claude.com/docs/en/build-with-claude/thinking/reference/configuration#sampling-parameters) if you send them.
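
If existing code still sets these parameters, one option is to drop them before you send the request. This minimal sketch assumes that you build the request body as a dictionary. The `without_sampling_params` helper and the `0.7` value are hypothetical.

```python
SAMPLING_PARAMS = ("temperature", "top_p", "top_k")


def without_sampling_params(body: dict) -> dict:
    """Hypothetical helper: copy a request body, leaving out sampling fields."""
    return {key: value for key, value in body.items() if key not in SAMPLING_PARAMS}


old_body = {
    "model": "claude-opus-5-6",
    "max_tokens": 1024,
    "temperature": 0.7,  # Illustrative value left over from older code.
    "messages": [{"role": "user", "content": "Hello, Claude"}],
}
new_body = without_sampling_params(old_body)
print(sorted(new_body))  # ['max_tokens', 'messages', 'model']
```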

## Multiple conversational turns

By default, the Messages API is stateless, so you send the full conversation history with each request. To continue a conversation, add the response’s `content` to `messages` as an `assistant` message, and then add the next `user` message. Keep that `content` unchanged: it can hold `thinking` and `tool_use` blocks, and during tool use, those blocks must go back exactly as they came.

Earlier `assistant` messages don’t have to come from Claude. You can write them yourself, as the following example does. In a request, `content` can be a string or an array of blocks. In a response, it’s an array of blocks. An `assistant` message in the last position is a special case. See [Prefilling Claude’s response](https://platform.claude.com/docs/en/build-with-claude/working-with-messages#putting-words-in-claudes-mouth).

<CodeGroup>
  ```bash cURL
  curl https://api.anthropic.com/v1/messages \
    -H "x-api-key: $ANTHROPIC_API_KEY" \
    -H "anthropic-version: 2026-10-21" \
    -H "content-type: application/json" \
    -d '{
      "model": "claude-opus-5-6",
      "max_tokens": 1024,
      "messages": [
        {"role": "user", "content": "Hello, Claude"},
        {"role": "assistant", "content": "Hello!"},
        {"role": "user", "content": "Can you describe LLMs to me?"}
      ]
    }'
  ```

  ```bash CLI
  ant messages create \
    --model claude-opus-5-6 \
    --max-tokens 1024 \
    --message '{role: user, content: "Hello, Claude"}' \
    --message '{role: assistant, content: "Hello!"}' \
    --message '{role: user, content: "Can you describe LLMs to me?"}'
  ```

  ```python Python
  import anthropic

  message = anthropic.Anthropic().messages.create(
      model="claude-opus-5-6",
      max_tokens=1024,
      messages=[
          {"role": "user", "content": "Hello, Claude"},
          {"role": "assistant", "content": "Hello!"},
          {"role": "user", "content": "Can you describe LLMs to me?"},
      ],
  )
  print(message)
  ```

  ```typescript TypeScript
  import Anthropic from "@anthropic-ai/sdk";

  const anthropic = new Anthropic();

  const message = await anthropic.messages.create({
    model: "claude-opus-5-6",
    max_tokens: 1024,
    messages: [
      { role: "user", content: "Hello, Claude" },
      { role: "assistant", content: "Hello!" },
      { role: "user", content: "Can you describe LLMs to me?" }
    ]
  });
  console.log(message);
  ```

  ```csharp C#
  AnthropicClient client = new();

  var parameters = new MessageCreateParams
  {
      Model = Model.ClaudeOpus5_6,
      MaxTokens = 1024,
      Messages =
      [
          new UserMessageParam { Content = "Hello, Claude" },
          new AssistantMessageParam { Content = "Hello!" },
          new UserMessageParam { Content = "Can you describe LLMs to me?" }
      ]
  };

  var message = await client.Messages.Create(parameters);
  Console.WriteLine(message);
  ```

  ```go Go
  client := anthropic.NewClient()

  response, err := client.Messages.New(context.TODO(), anthropic.MessageNewParams{
  	Model:     anthropic.ModelClaudeOpus5_6,
  	MaxTokens: 1024,
  	Messages: []anthropic.MessageParam{
  		anthropic.NewUserMessage(anthropic.NewTextBlock("Hello, Claude")),
  		anthropic.NewAssistantMessage(anthropic.NewTextBlock("Hello!")),
  		anthropic.NewUserMessage(anthropic.NewTextBlock("Can you describe LLMs to me?")),
  	},
  })
  if err != nil {
  	log.Fatal(err)
  }
  fmt.Println(response.RawJSON())
  ```

  ```java Java
  AnthropicClient client = AnthropicOkHttpClient.fromEnv();

  MessageCreateParams params = MessageCreateParams.builder()
      .model(Model.CLAUDE_OPUS_5_6)
      .maxTokens(1024L)
      .addUserMessage("Hello, Claude")
      .addAssistantMessage("Hello!")
      .addUserMessage("Can you describe LLMs to me?")
      .build();

  Message response = client.messages().create(params);
  System.out.println(response);
  ```

  ```php PHP
  $client = new Client();

  $message = $client->messages->create(
      maxTokens: 1024,
      messages: [
          ['role' => 'user', 'content' => 'Hello, Claude'],
          ['role' => 'assistant', 'content' => 'Hello!'],
          ['role' => 'user', 'content' => 'Can you describe LLMs to me?'],
      ],
      model: Model::CLAUDE_OPUS_5_6,
  );

  echo json_encode($message, JSON_PRETTY_PRINT), PHP_EOL;
  ```

  ```ruby Ruby
  require "anthropic"

  client = Anthropic::Client.new

  message = client.messages.create(
    model: Anthropic::Model::CLAUDE_OPUS_5_6,
    max_tokens: 1024,
    messages: [
      { role: "user", content: "Hello, Claude" },
      { role: "assistant", content: "Hello!" },
      { role: "user", content: "Can you describe LLMs to me?" }
    ]
  )
  puts message
  ```

  ```rust Rust
  let client = anthropic::Client::from_env()?;

  let messages = [
      MessageParam::user("Hello, Claude"),
      MessageParam::assistant("Hello!"),
      MessageParam::user("Can you describe LLMs to me?"),
  ];
  let params = MessageCreateParams::new(Model::ClaudeOpus5_6, messages, 1024);
  let message = client.messages().create(params).await?;
  println!("{message:#?}");
  ```
</CodeGroup>

```json Output
{
  "id": "msg_018gCsTGsXkYJVqYPxTgDHBU",
  "type": "message",
  "role": "assistant",
  "content": [
    {
      "type": "text",
      "text": "Sure, I'd be happy to provide..."
    }
  ],
  "model": "claude-opus-5-6",
  "stop_reason": "end_turn",
  "stop_sequence": null,
  "usage": {
    "input_tokens": 30,
    "output_tokens": 309
  }
}
```
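
To carry a real response forward instead of a handwritten one, pass its `content` back as a whole. This minimal sketch assumes that the response is already parsed into a dictionary. The `continue_conversation` helper, the sample response, and the follow-up question are hypothetical.

```python
def continue_conversation(messages: list, response: dict, next_content) -> list:
    """Hypothetical helper: build the messages array for the next request."""
    return [
        *messages,
        # Send every block back unchanged, not just the text blocks.
        {"role": "assistant", "content": response["content"]},
        # next_content can be a string or an array of blocks.
        {"role": "user", "content": next_content},
    ]


history = [{"role": "user", "content": "Can you describe LLMs to me?"}]
response = {  # Illustrative response with a placeholder signature.
    "content": [
        {"type": "thinking", "thinking": "", "signature": "placeholder"},
        {"type": "text", "text": "Sure, I'd be happy to provide..."},
    ]
}
history = continue_conversation(history, response, "Can you give an example?")
print([message["role"] for message in history])  # ['user', 'assistant', 'user']
```

Extracting only the text and sending that back would drop the `thinking` block, so the helper reuses the whole array.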

With [message threads](https://platform.claude.com/docs/en/build-with-claude/message-threads), in beta, the API can keep the conversation so that each later request sends only the new messages. A thread is best-effort and short-lived, so your application still keeps the whole conversation. Plan for a thread to expire 5 minutes after the last response that the API stored. The API deletes every thread no more than 1 hour after its last use (see [How long a thread lasts](https://platform.claude.com/docs/en/build-with-claude/message-threads#lifetime)).
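
The following minimal sketch shows the bookkeeping on your side only: keep the whole conversation, and choose between sending the new messages and sending everything based on the 5-minute window. The `LocalHistory` class and its methods are hypothetical, and the sketch leaves out the thread request parameters themselves.

```python
from typing import Optional

THREAD_TTL_SECONDS = 5 * 60  # Plan for expiry 5 minutes after the last stored response.


class LocalHistory:
    """Hypothetical record of the full conversation, kept by your application."""

    def __init__(self) -> None:
        self.messages: list = []
        self._stored_count = 0
        self._stored_at: Optional[float] = None

    def add(self, message: dict) -> None:
        self.messages.append(message)

    def mark_stored(self, now: float) -> None:
        """Call after adding a response that the API stored in the thread."""
        self._stored_count = len(self.messages)
        self._stored_at = now

    def messages_to_send(self, now: float) -> list:
        """Return only new messages while the thread is likely still alive."""
        if self._stored_at is None or now - self._stored_at >= THREAD_TTL_SECONDS:
            return list(self.messages)
        return self.messages[self._stored_count:]


history = LocalHistory()
history.add({"role": "user", "content": "Hello, Claude"})
history.add({"role": "assistant", "content": "Hello!"})
history.mark_stored(now=0)
history.add({"role": "user", "content": "Can you describe LLMs to me?"})

print(len(history.messages_to_send(now=60)))  # 1
print(len(history.messages_to_send(now=400)))  # 3
```

Because a thread is best-effort, also be ready to resend `history.messages` in full inside the window.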

### System role in messages

Where a system instruction goes depends on when it should start to apply:

* **From the first turn:** Use the top-level `system` field (Ruby: `system_`; C# and Go: `System`).
* **Partway through a conversation:** On [supported models](https://platform.claude.com/docs/en/build-with-claude/mid-conversation-system-messages#feature-availability), add a message with `"role": "system"` right after a user turn (see the [placement rules](https://platform.claude.com/docs/en/build-with-claude/mid-conversation-system-messages#limitations)). Leave it there in later requests.

A [mid-conversation system message](https://platform.claude.com/docs/en/build-with-claude/mid-conversation-system-messages) has the same authority as the top-level field. Adding one doesn’t invalidate the [prompt cache](https://platform.claude.com/docs/en/build-with-claude/prompt-caching) for what comes before it.
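
The following minimal sketch puts both placements in one request body. It assumes a supported model and string `content` for the system message, and it checks only the rule that the message comes right after a user turn, not the full placement rules. The `add_system_message` helper and the instruction text are hypothetical.

```python
def add_system_message(messages: list, text: str) -> list:
    """Hypothetical helper: append a system message right after a user turn."""
    if not messages or messages[-1]["role"] != "user":
        raise ValueError("A system message must come right after a user turn")
    # Assumption: string content, as for the other roles on this page.
    return [*messages, {"role": "system", "content": text}]


messages = [
    {"role": "user", "content": "Hello, Claude"},
    {"role": "assistant", "content": "Hello!"},
    {"role": "user", "content": "Can you describe LLMs to me?"},
]

body = {
    "model": "claude-opus-5-6",  # Assumption: check that the model is supported.
    "max_tokens": 1024,
    # Applies from the first turn.
    "system": "Write for a reader who is new to machine learning.",
    # Applies from this point on. Keep it in place in later requests.
    "messages": add_system_message(messages, "Keep answers under 100 words."),
}
print([message["role"] for message in body["messages"]])
```

The helper appends instead of editing earlier messages, so everything before the new message stays the same as in the previous request.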

## Prefilling Claude’s response

A prefill is text that you write in an `assistant` message and put last in `messages`. An `assistant` message anywhere else in `messages` isn’t a prefill. Claude continues the prefilled text, and the response holds only the continuation.

Use a prefill to control how a response starts, for example, to force a fixed format or to skip a preamble.

Whether the API accepts a prefill depends on the model, not on the API version:

* **Claude 4.5 and earlier models:** The API accepts a prefill unless the model is retired on the platform that you use. All requests to a retired model fail. To check a model’s status, see [Model deprecations](https://platform.claude.com/docs/en/about-claude/model-deprecations).
* **All other models:** The API returns a 400 error (see the [Prefill not supported](https://platform.claude.com/docs/en/api/errors#prefill-not-supported) section of the Claude API errors page). Use one of the [alternatives to a prefill](https://platform.claude.com/docs/en/build-with-claude/working-with-messages#alternatives-to-a-prefill) instead.

Claude Opus 4.5 is deprecated on [Anthropic-operated platforms](https://platform.claude.com/docs/en/about-claude/model-deprecations#overview). Claude Sonnet 4.5 is retired on the same platforms. For retirement dates and recommended replacements, see [Deprecation history](https://platform.claude.com/docs/en/about-claude/model-deprecations#deprecation-history) on the Model deprecations page. [Partner-operated platforms](https://platform.claude.com/docs/en/about-claude/model-deprecations#overview) set their own retirement schedules.

The recommended replacements for Claude Opus 4.5 and Claude Sonnet 4.5 don’t accept a prefill.

The following example runs on Claude Opus 4.5 and sets the format of a multiple-choice answer. The prefill, `The answer is (`, ends right before the answer’s letter so that Claude writes the letter first. Because the answer is one letter, the example also sets `max_tokens` to `1`. For a longer answer, set a higher `max_tokens`.

<CodeGroup>
  ```bash cURL
  curl https://api.anthropic.com/v1/messages \
    -H "x-api-key: $ANTHROPIC_API_KEY" \
    -H "anthropic-version: 2026-10-21" \
    -H "content-type: application/json" \
    -d '{
      "model": "claude-opus-4-5-20251101",
      "max_tokens": 1,
      "messages": [
        {"role": "user", "content": "What is Latin for ant? (A) Apoidea, (B) Rhopalocera, (C) Formicidae"},
        {"role": "assistant", "content": "The answer is ("}
      ]
    }'
  ```

  ```bash CLI
  ant messages create \
    --model claude-opus-4-5-20251101 \
    --max-tokens 1 \
    --message '{role: user, content: "What is Latin for ant? (A) Apoidea, (B) Rhopalocera, (C) Formicidae"}' \
    --message '{role: assistant, content: "The answer is ("}'
  ```

  ```python Python
  import anthropic

  message = anthropic.Anthropic().messages.create(
      model="claude-opus-4-5-20251101",
      max_tokens=1,
      messages=[
          {
              "role": "user",
              "content": "What is Latin for ant? (A) Apoidea, (B) Rhopalocera, (C) Formicidae",
          },
          {"role": "assistant", "content": "The answer is ("},
      ],
  )
  print(message)
  ```

  ```typescript TypeScript
  import Anthropic from "@anthropic-ai/sdk";

  const anthropic = new Anthropic();

  const message = await anthropic.messages.create({
    model: "claude-opus-4-5-20251101",
    max_tokens: 1,
    messages: [
      {
        role: "user",
        content: "What is Latin for ant? (A) Apoidea, (B) Rhopalocera, (C) Formicidae"
      },
      { role: "assistant", content: "The answer is (" }
    ]
  });
  console.log(message);
  ```

  ```csharp C#
  AnthropicClient client = new();

  var parameters = new MessageCreateParams
  {
      Model = Model.ClaudeOpus4_5_20251101,
      MaxTokens = 1,
      Messages = [
          new UserMessageParam { Content = "What is Latin for ant? (A) Apoidea, (B) Rhopalocera, (C) Formicidae" },
          new AssistantMessageParam { Content = "The answer is (" }
      ]
  };

  var message = await client.Messages.Create(parameters);
  Console.WriteLine(message);
  ```

  ```go Go
  client := anthropic.NewClient()

  message, err := client.Messages.New(context.TODO(), anthropic.MessageNewParams{
  	Model:     anthropic.ModelClaudeOpus4_5_20251101,
  	MaxTokens: 1,
  	Messages: []anthropic.MessageParam{
  		anthropic.NewUserMessage(anthropic.NewTextBlock("What is Latin for ant? (A) Apoidea, (B) Rhopalocera, (C) Formicidae")),
  		anthropic.NewAssistantMessage(anthropic.NewTextBlock("The answer is (")),
  	},
  })
  if err != nil {
  	log.Fatal(err)
  }
  fmt.Println(message.RawJSON())
  ```

  ```java Java
  AnthropicClient client = AnthropicOkHttpClient.fromEnv();

  MessageCreateParams params = MessageCreateParams.builder()
      .model(Model.CLAUDE_OPUS_4_5_20251101)
      .maxTokens(1L)
      .addUserMessage("What is Latin for ant? (A) Apoidea, (B) Rhopalocera, (C) Formicidae")
      .addAssistantMessage("The answer is (")
      .build();

  Message message = client.messages().create(params);
  IO.println(message);
  ```

  ```php PHP
  $client = new Client();

  $message = $client->messages->create(
      maxTokens: 1,
      messages: [
          ['role' => 'user', 'content' => 'What is Latin for ant? (A) Apoidea, (B) Rhopalocera, (C) Formicidae'],
          ['role' => 'assistant', 'content' => 'The answer is ('],
      ],
      model: Model::CLAUDE_OPUS_4_5_20251101,
  );
  echo json_encode($message, JSON_PRETTY_PRINT), PHP_EOL;
  ```

  ```ruby Ruby
  require "anthropic"

  client = Anthropic::Client.new

  message = client.messages.create(
    model: Anthropic::Model::CLAUDE_OPUS_4_5_20251101,
    max_tokens: 1,
    messages: [
      {
        role: "user",
        content: "What is Latin for ant? (A) Apoidea, (B) Rhopalocera, (C) Formicidae"
      },
      { role: "assistant", content: "The answer is (" }
    ]
  )
  puts message
  ```

  ```rust Rust
  let client = anthropic::Client::from_env()?;

  let messages = [
      MessageParam::user("What is Latin for ant? (A) Apoidea, (B) Rhopalocera, (C) Formicidae"),
      MessageParam::assistant("The answer is ("),
  ];
  let params = MessageCreateParams::new(Model::ClaudeOpus4_5_20251101, messages, 1);
  let message = client.messages().create(params).await?;
  println!("{message:#?}");
  ```
</CodeGroup>

```json Output
{
  "id": "msg_01Q8Faay6S7QPTvEUUQARt7h",
  "type": "message",
  "role": "assistant",
  "content": [
    {
      "type": "text",
      "text": "C"
    }
  ],
  "model": "claude-opus-4-5-20251101",
  "stop_reason": "max_tokens",
  "stop_sequence": null,
  "usage": {
    "input_tokens": 42,
    "output_tokens": 1
  }
}
```

Note two fields in this response:

* **`text`:** The value is `C`. It holds only the continuation, not the prefill.
* **`stop_reason`:** The value is `max_tokens` because the example ends the response after one token.

To get the full text, `The answer is (C`, join the prefill and the `text` value in your code.
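
A minimal sketch of that join, assuming that the response is already parsed into a dictionary. The `full_text` helper is hypothetical.

```python
def full_text(prefill: str, response: dict) -> str:
    """Hypothetical helper: join the prefill and Claude's continuation."""
    continuation = "".join(
        block["text"] for block in response["content"] if block["type"] == "text"
    )
    # Add no separator: Claude continues from the prefill's last character.
    return prefill + continuation


response = {"content": [{"type": "text", "text": "C"}], "stop_reason": "max_tokens"}
print(full_text("The answer is (", response))  # The answer is (C
```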

On Claude 4.5 and earlier models, these limits apply to a prefill:

* **Whitespace:** If the prefill ends with whitespace, the API returns a 400 error.
* **Structured outputs:** If the request also sets `output_config.format`, the API returns a 400 error (see the [Feature compatibility](https://platform.claude.com/docs/en/build-with-claude/structured-outputs#feature-compatibility) section of the Structured outputs page).
* **[Extended thinking](https://platform.claude.com/docs/en/build-with-claude/extended-thinking):** If the request also sets `thinking.type` to `enabled`, the prefill causes no error. The API treats thinking as off, so the response has no `thinking` block.

The `message` field in each 400 error says what caused it.
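
You can also catch these cases before you send the request. This minimal sketch assumes a Claude 4.5 or earlier model and a request body built as a dictionary. The `check_prefill` helper and its wording are hypothetical, and it covers only the three limits listed here.

```python
def check_prefill(body: dict) -> list:
    """Hypothetical helper: list the prefill limits that a request body hits."""
    last = body["messages"][-1]
    if last["role"] != "assistant":
        return []  # Only an assistant message in the last position is a prefill.

    content = last["content"]
    if isinstance(content, str):
        text = content
    else:
        text = "".join(b["text"] for b in content if b["type"] == "text")

    findings = []
    if text != text.rstrip():
        findings.append("error: prefill ends with whitespace")
    if "format" in body.get("output_config", {}):
        findings.append("error: prefill with output_config.format")
    if body.get("thinking", {}).get("type") == "enabled":
        # Not an error, but the response has no thinking block.
        findings.append("note: thinking is treated as off")
    return findings


body = {
    "messages": [
        {"role": "user", "content": "What is Latin for ant?"},
        {"role": "assistant", "content": "The answer is "},
    ]
}
print(check_prefill(body))  # ['error: prefill ends with whitespace']
```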

### Alternatives to a prefill

In place of a prefill, end `messages` with a `user` message. Then, choose an approach by what you want from the response:

* **JSON that follows a schema:** Use [structured outputs](https://platform.claude.com/docs/en/build-with-claude/structured-outputs), which make the response follow the schema. With an `enum` in the schema, they also limit a value to fixed options, apart from [capitalization on Claude 5.5 and earlier models](https://platform.claude.com/docs/en/build-with-claude/structured-outputs/earlier-models#enum-value-casing).
* **Another output format:** Describe the format in the system prompt, which is the request’s [`system` field](https://platform.claude.com/docs/en/api/messages/create#create.system).
* **No preamble:** Ask in the system prompt for a direct answer.
* **A continuation, fewer refusals, or a consistent role:** See the [Migrating away from prefilled responses](https://platform.claude.com/docs/en/build-with-claude/prompt-engineering/claude-prompting-best-practices#migrating-away-from-prefilled-responses) section of the Prompting best practices page.

Unlike a prefill, a system prompt instruction doesn’t guarantee how the response starts, so check the response’s text in your code.
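
For the structured outputs approach, a request body might look like this minimal sketch. The shape inside `output_config.format` (`type` set to `json_schema`, plus a `schema`) is an assumption, so confirm it on the Structured outputs page. The `answer` property and the `parse_answer` helper are hypothetical.

```python
import json

OPTIONS = ["A", "B", "C"]

body = {
    "model": "claude-opus-5-6",
    "max_tokens": 1024,
    "messages": [
        {
            "role": "user",
            "content": "What is Latin for ant? (A) Apoidea, (B) Rhopalocera, (C) Formicidae",
        }
    ],
    "output_config": {
        # Assumption: confirm this shape in the structured outputs reference.
        "format": {
            "type": "json_schema",
            "schema": {
                "type": "object",
                "properties": {"answer": {"type": "string", "enum": OPTIONS}},
                "required": ["answer"],
                "additionalProperties": False,
            },
        }
    },
}


def parse_answer(text: str) -> str:
    """Hypothetical helper: read the answer from the response's JSON text."""
    # Uppercase the value because capitalization can differ on some models.
    answer = json.loads(text)["answer"].upper()
    if answer not in OPTIONS:
        raise ValueError(f"Unexpected answer: {answer}")
    return answer


print(parse_answer('{"answer": "c"}'))  # C
```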

The following example asks the prefill example’s multiple-choice question with no `assistant` message. To keep any explanation out of the reply, the system prompt tells Claude to work out the answer in its [thinking](https://platform.claude.com/docs/en/build-with-claude/thinking) and give only the letter. Thinking tokens count toward `max_tokens` (Java and PHP: `maxTokens`; C# and Go: `MaxTokens`), so the example sets that limit to `1024`, not `1`.

<CodeGroup>
  ```bash cURL
  curl https://api.anthropic.com/v1/messages \
    -H "x-api-key: $ANTHROPIC_API_KEY" \
    -H "anthropic-version: 2026-10-21" \
    -H "content-type: application/json" \
    -d '{
      "model": "claude-opus-5-6",
      "max_tokens": 1024,
      "system": "Answer with only the letter of the correct option. Work it out in your thinking first. The reply is plain text with no Markdown and holds nothing but the answer.",
      "messages": [
        {"role": "user", "content": "What is Latin for ant? (A) Apoidea, (B) Rhopalocera, (C) Formicidae"}
      ]
    }'
  ```

  ```bash CLI
  ant messages create \
    --model claude-opus-5-6 \
    --max-tokens 1024 \
    --system "Answer with only the letter of the correct option. Work it out in your thinking first. The reply is plain text with no Markdown and holds nothing but the answer." \
    --message '{role: user, content: "What is Latin for ant? (A) Apoidea, (B) Rhopalocera, (C) Formicidae"}'
  ```

  ```python Python
  import anthropic

  message = anthropic.Anthropic().messages.create(
      model="claude-opus-5-6",
      max_tokens=1024,
      system="Answer with only the letter of the correct option. Work it out in your thinking first. The reply is plain text with no Markdown and holds nothing but the answer.",
      messages=[
          {
              "role": "user",
              "content": "What is Latin for ant? (A) Apoidea, (B) Rhopalocera, (C) Formicidae",
          }
      ],
  )
  answer = next(
      (block.text.strip() for block in message.content if block.type == "text"), None
  )
  if answer not in ("A", "B", "C"):
      raise ValueError(f"Unexpected answer: {answer}")
  print(answer)
  ```

  ```typescript TypeScript
  import Anthropic from "@anthropic-ai/sdk";

  const anthropic = new Anthropic();

  const message = await anthropic.messages.create({
    model: "claude-opus-5-6",
    max_tokens: 1024,
    system:
      "Answer with only the letter of the correct option. Work it out in your thinking first. The reply is plain text with no Markdown and holds nothing but the answer.",
    messages: [
      {
        role: "user",
        content: "What is Latin for ant? (A) Apoidea, (B) Rhopalocera, (C) Formicidae"
      }
    ]
  });
  const answer = message.content.find((block) => block.type === "text")?.text.trim();
  if (answer === undefined || !["A", "B", "C"].includes(answer)) {
    throw new Error(`Unexpected answer: ${answer}`);
  }
  console.log(answer);
  ```

  ```csharp C#
  AnthropicClient client = new();

  var parameters = new MessageCreateParams
  {
      Model = Model.ClaudeOpus5_6,
      MaxTokens = 1024,
      System = "Answer with only the letter of the correct option. Work it out in your thinking first. The reply is plain text with no Markdown and holds nothing but the answer.",
      Messages = [
          new UserMessageParam { Content = "What is Latin for ant? (A) Apoidea, (B) Rhopalocera, (C) Formicidae" }
      ]
  };

  var message = await client.Messages.Create(parameters);
  string? answer = null;
  foreach (var block in message.Content)
  {
      if (block.TryPickText(out var textBlock))
      {
          answer = textBlock.Text.Trim();
          break;
      }
  }
  if (answer is not ("A" or "B" or "C"))
  {
      throw new InvalidOperationException($"Unexpected answer: {answer}");
  }
  Console.WriteLine(answer);
  ```

  ```go Go
  client := anthropic.NewClient()

  message, err := client.Messages.New(context.TODO(), anthropic.MessageNewParams{
  	Model:     anthropic.ModelClaudeOpus5_6,
  	MaxTokens: 1024,
  	System: []anthropic.TextBlockParam{
  		{Text: "Answer with only the letter of the correct option. Work it out in your thinking first. The reply is plain text with no Markdown and holds nothing but the answer."},
  	},
  	Messages: []anthropic.MessageParam{
  		anthropic.NewUserMessage(anthropic.NewTextBlock("What is Latin for ant? (A) Apoidea, (B) Rhopalocera, (C) Formicidae")),
  	},
  })
  if err != nil {
  	log.Fatal(err)
  }
  var answer string
  for _, block := range message.Content {
  	if textBlock, ok := block.AsAny().(anthropic.TextBlock); ok {
  		answer = strings.TrimSpace(textBlock.Text)
  		break
  	}
  }
  if !slices.Contains([]string{"A", "B", "C"}, answer) {
  	log.Fatalf("unexpected answer: %q", answer)
  }
  fmt.Println(answer)
  ```

  ```java Java
  AnthropicClient client = AnthropicOkHttpClient.fromEnv();

  MessageCreateParams params = MessageCreateParams.builder()
      .model(Model.CLAUDE_OPUS_5_6)
      .maxTokens(1024L)
      .system("Answer with only the letter of the correct option. Work it out in your thinking first. The reply is plain text with no Markdown and holds nothing but the answer.")
      .addUserMessage("What is Latin for ant? (A) Apoidea, (B) Rhopalocera, (C) Formicidae")
      .build();

  Message message = client.messages().create(params);
  String answer = message.content().stream()
      .flatMap(block -> block.text().stream())
      .map(textBlock -> textBlock.text().strip())
      .findFirst()
      .orElse("");
  if (!List.of("A", "B", "C").contains(answer)) {
      throw new IllegalStateException("Unexpected answer: " + answer);
  }
  IO.println(answer);
  ```

  ```php PHP
  $client = new Client();

  $message = $client->messages->create(
      maxTokens: 1024,
      messages: [
          ['role' => 'user', 'content' => 'What is Latin for ant? (A) Apoidea, (B) Rhopalocera, (C) Formicidae'],
      ],
      model: Model::CLAUDE_OPUS_5_6,
      system: 'Answer with only the letter of the correct option. Work it out in your thinking first. The reply is plain text with no Markdown and holds nothing but the answer.',
  );
  $answer = null;
  foreach ($message->content as $block) {
      if ($block instanceof \Anthropic\Messages\TextBlock) {
          $answer = trim($block->text);
          break;
      }
  }
  if (!in_array($answer, ['A', 'B', 'C'], true)) {
      throw new \UnexpectedValueException("Unexpected answer: {$answer}");
  }
  echo $answer, PHP_EOL;
  ```

  ```ruby Ruby
  require "anthropic"

  client = Anthropic::Client.new

  message = client.messages.create(
    model: Anthropic::Model::CLAUDE_OPUS_5_6,
    max_tokens: 1024,
    system_: "Answer with only the letter of the correct option. Work it out in your thinking first. The reply is plain text with no Markdown and holds nothing but the answer.",
    messages: [
      {
        role: "user",
        content: "What is Latin for ant? (A) Apoidea, (B) Rhopalocera, (C) Formicidae"
      }
    ]
  )
  text_block = message.content.find { |block| block.is_a?(Anthropic::Models::TextBlock) }
  answer = text_block&.text&.strip
  raise "Unexpected answer: #{answer.inspect}" unless %w[A B C].include?(answer)
  puts answer
  ```

  ```rust Rust
  #[tokio::main]
  async fn main() -> anyhow::Result<()> {
      let client = anthropic::Client::from_env()?;

      let question =
          MessageParam::user("What is Latin for ant? (A) Apoidea, (B) Rhopalocera, (C) Formicidae");
      let system = "Answer with only the letter of the correct option. Work it out in your thinking \
          first. The reply is plain text with no Markdown and holds nothing but the answer.";
      let params = MessageCreateParams::builder()
          .model(Model::ClaudeOpus5_6)
          .max_tokens(1024)
          .messages([question])
          .system(system)
          .build();
      let message = client.messages().create(params).await?;

      match message.text().trim() {
          answer @ ("A" | "B" | "C") => println!("{answer}"),
          answer => anyhow::bail!("Unexpected answer: {answer}"),
      }
      Ok(())
  }
  ```
</CodeGroup>

The API returns a response like the following. The SDK examples print only the answer, `C`.

```json Output
{
  "id": "msg_01HCDu5LRGeP2o7s2xGmxyx8",
  "type": "message",
  "role": "assistant",
  "content": [
    {
      "type": "thinking",
      "thinking": "",
      "signature": "EosnCkYICxIMMb3LzNrMu..."
    },
    {
      "type": "text",
      "text": "C"
    }
  ],
  "model": "claude-opus-5-6",
  "stop_reason": "end_turn",
  "stop_sequence": null,
  "usage": {
    "input_tokens": 95,
    "output_tokens": 31
  }
}
```

The `thinking` field is empty because the request doesn’t [ask for a summary of the thinking](https://platform.claude.com/docs/en/build-with-claude/thinking/reference/configuration#display-values). Thinking is still billed as output, so this response counts 31 output tokens for a one-letter answer. To use fewer, set a lower [effort](https://platform.claude.com/docs/en/build-with-claude/effort) level.

On a question this simple, Claude might skip thinking and return only the `text` block. Find that block by its `type`, not by its position. Then, trim the text’s whitespace and check that it’s `A`, `B`, or `C`.

What to do when the check fails depends on the response’s `stop_reason`:

* **`max_tokens`:** Thinking counts toward the limit, so the response might end before it has a `text` block. Raise `max_tokens` and send the request again.
* **`refusal`:** Claude declined to respond. To retry on another model, see [Refusals and fallback](https://platform.claude.com/docs/en/build-with-claude/refusals-and-fallback).
* **Any other value:** Send the request again or report the failure.
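
One way to turn these cases into code is a function that picks the next action after a failed check. In this sketch, the `next_step` helper, the action names, the three-attempt cap, and the choice to double `max_tokens` are all assumptions for illustration.

```python
MAX_ATTEMPTS = 3  # Assumption: an arbitrary cap so retries can't loop forever.


def next_step(stop_reason, request, attempt):
    """Hypothetical helper: return (action, request) after a failed check.

    `attempt` is the number of requests sent so far, starting at 1.
    """
    if stop_reason == "refusal":
        # Leave the request unchanged and let the caller pick another model.
        return "fallback", request
    if attempt >= MAX_ATTEMPTS:
        return "report", request
    if stop_reason == "max_tokens":
        # Assumption: doubling the limit leaves room for the text block.
        return "retry", {**request, "max_tokens": request["max_tokens"] * 2}
    return "retry", request


request = {"model": "claude-opus-5-6", "max_tokens": 1024}
action, retry_request = next_step("max_tokens", request, attempt=1)
print(action, retry_request["max_tokens"])  # retry 2048
```

The function returns a new dictionary when it raises the limit, so the original request stays unchanged.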

The example’s model has thinking on by default. To use thinking on a Claude 4.6 or later model that has it [off by default](https://platform.claude.com/docs/en/build-with-claude/thinking/reference/configuration#thinking-types-by-model), send `thinking: {"type": "adaptive"}`.
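
As a minimal sketch, the request body for such a model might look like the following. It assumes `claude-opus-4-6` is one of the models with thinking off by default, so check the linked table for the model you use.

```python
import json

body = {
    # Assumption: this model has thinking off by default.
    "model": "claude-opus-4-6",
    "max_tokens": 1024,
    # Top-level field that turns on adaptive thinking.
    "thinking": {"type": "adaptive"},
    "messages": [
        {
            "role": "user",
            "content": "What is Latin for ant? (A) Apoidea, (B) Rhopalocera, (C) Formicidae",
        }
    ],
}

# Print the JSON you would send to /v1/messages.
print(json.dumps(body, indent=2))
```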

## Vision

Claude can read both text and images in requests. Send each image as an `image` content block whose `source` has the type `base64`, `url`, or `file`. The `file` source type references an image uploaded through the [Files API](https://platform.claude.com/docs/en/build-with-claude/files). Supported media types are `image/jpeg`, `image/png`, `image/gif`, and `image/webp`. For more details, see the [Vision](https://platform.claude.com/docs/en/build-with-claude/vision) guide.
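
This sketch builds an `image` block for each source type and picks the `base64` media type from the file’s leading bytes. The helper names and the sample file ID are hypothetical, and the `file_id` field name is an assumption to confirm in the Files API guide.

```python
import base64


def detect_media_type(data):
    """Hypothetical helper: map the file signature to a supported media type."""
    if data.startswith(b"\xff\xd8\xff"):
        return "image/jpeg"
    if data.startswith(b"\x89PNG\r\n\x1a\n"):
        return "image/png"
    if data.startswith((b"GIF87a", b"GIF89a")):
        return "image/gif"
    if data[:4] == b"RIFF" and data[8:12] == b"WEBP":
        return "image/webp"
    raise ValueError("Unsupported image format")


def image_from_bytes(data):
    """Hypothetical helper: embed the image bytes as base64."""
    source = {
        "type": "base64",
        "media_type": detect_media_type(data),
        "data": base64.standard_b64encode(data).decode("utf-8"),
    }
    return {"type": "image", "source": source}


def image_from_url(url):
    """Hypothetical helper: reference an image by URL."""
    return {"type": "image", "source": {"type": "url", "url": url}}


def image_from_file(file_id):
    """Hypothetical helper: reference an image uploaded through the Files API."""
    # Assumption: the source field is named "file_id".
    return {"type": "image", "source": {"type": "file", "file_id": file_id}}


# A PNG signature alone (not a full image) is enough to exercise the detection.
block = image_from_bytes(b"\x89PNG\r\n\x1a\n")
print(block["source"]["media_type"])  # image/png
print(image_from_file("file_example"))  # "file_example" is a hypothetical ID
```

Reading the signature avoids trusting a file extension that might not match the image’s actual format.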

The following example makes two separate requests with the same image, the first as `base64` and the second as a `url`. In your own code, send only one.

<CodeGroup>
  ```bash cURL
  # Option 1: base64-encoded image
  IMAGE_BASE64=$(curl "https://platform.claude.com/docs/images/vision-example.jpg" | base64 | tr -d '\n')

  curl https://api.anthropic.com/v1/messages \
    -H "x-api-key: $ANTHROPIC_API_KEY" \
    -H "anthropic-version: 2026-10-21" \
    -H "content-type: application/json" \
    -d @- <<EOF
  {
    "model": "claude-opus-5-6",
    "max_tokens": 1024,
    "messages": [
      {"role": "user", "content": [
        {"type": "image", "source": {
          "type": "base64",
          "media_type": "image/jpeg",
          "data": "$IMAGE_BASE64"
        }},
        {"type": "text", "text": "What is in the above image?"}
      ]}
    ]
  }
  EOF

  # Option 2: URL-referenced image
  curl https://api.anthropic.com/v1/messages \
    -H "x-api-key: $ANTHROPIC_API_KEY" \
    -H "anthropic-version: 2026-10-21" \
    -H "content-type: application/json" \
    -d '{
      "model": "claude-opus-5-6",
      "max_tokens": 1024,
      "messages": [
        {"role": "user", "content": [
          {"type": "image", "source": {
            "type": "url",
            "url": "https://platform.claude.com/docs/images/vision-example.jpg"
          }},
          {"type": "text", "text": "What is in the above image?"}
        ]}
      ]
    }'
  ```

  ```bash CLI
  # Option 1: base64-encoded image (CLI auto-encodes binary @file refs)
  curl -s "https://platform.claude.com/docs/images/vision-example.jpg" \
    -o ./vision-example.jpg

  ant messages create <<'YAML'
  model: claude-opus-5-6
  max_tokens: 1024
  messages:
    - role: user
      content:
        - type: image
          source:
            type: base64
            media_type: image/jpeg
            data: "@./vision-example.jpg"
        - type: text
          text: What is in the above image?
  YAML

  # Option 2: URL-referenced image
  ant messages create <<'YAML'
  model: claude-opus-5-6
  max_tokens: 1024
  messages:
    - role: user
      content:
        - type: image
          source:
            type: url
            url: https://platform.claude.com/docs/images/vision-example.jpg
        - type: text
          text: What is in the above image?
  YAML
  ```

  ```python Python
  import base64

  import anthropic
  import httpx2

  # Option 1: base64-encoded image
  image_url = "https://platform.claude.com/docs/images/vision-example.jpg"
  image_media_type = "image/jpeg"
  image_data = base64.standard_b64encode(httpx2.get(image_url).content).decode("utf-8")

  message = anthropic.Anthropic().messages.create(
      model="claude-opus-5-6",
      max_tokens=1024,
      messages=[
          {
              "role": "user",
              "content": [
                  {
                      "type": "image",
                      "source": {
                          "type": "base64",
                          "media_type": image_media_type,
                          "data": image_data,
                      },
                  },
                  {"type": "text", "text": "What is in the above image?"},
              ],
          }
      ],
  )
  print(message)

  # Option 2: URL-referenced image
  message_from_url = anthropic.Anthropic().messages.create(
      model="claude-opus-5-6",
      max_tokens=1024,
      messages=[
          {
              "role": "user",
              "content": [
                  {
                      "type": "image",
                      "source": {
                          "type": "url",
                          "url": "https://platform.claude.com/docs/images/vision-example.jpg",
                      },
                  },
                  {"type": "text", "text": "What is in the above image?"},
              ],
          }
      ],
  )
  print(message_from_url)
  ```

  ```typescript TypeScript
  import Anthropic from "@anthropic-ai/sdk";

  const anthropic = new Anthropic();

  // Option 1: base64-encoded image
  const imageUrl = "https://platform.claude.com/docs/images/vision-example.jpg";
  const imageMediaType = "image/jpeg";
  const imageArrayBuffer = await (await fetch(imageUrl)).arrayBuffer();
  const imageData = Buffer.from(imageArrayBuffer).toString("base64");

  const message = await anthropic.messages.create({
    model: "claude-opus-5-6",
    max_tokens: 1024,
    messages: [
      {
        role: "user",
        content: [
          {
            type: "image",
            source: {
              type: "base64",
              media_type: imageMediaType,
              data: imageData
            }
          },
          {
            type: "text",
            text: "What is in the above image?"
          }
        ]
      }
    ]
  });
  console.log(message);

  // Option 2: URL-referenced image
  const messageFromUrl = await anthropic.messages.create({
    model: "claude-opus-5-6",
    max_tokens: 1024,
    messages: [
      {
        role: "user",
        content: [
          {
            type: "image",
            source: {
              type: "url",
              url: "https://platform.claude.com/docs/images/vision-example.jpg"
            }
          },
          {
            type: "text",
            text: "What is in the above image?"
          }
        ]
      }
    ]
  });
  console.log(messageFromUrl);
  ```

  ```csharp C#
  using System;
  using System.Collections.Generic;
  using System.Net.Http;
  using Anthropic;
  using Anthropic.Models.Messages;

  AnthropicClient client = new();

  // Option 1: base64-encoded image
  string imageUrl = "https://platform.claude.com/docs/images/vision-example.jpg";

  using HttpClient httpClient = new();
  byte[] imageBytes = await httpClient.GetByteArrayAsync(imageUrl);
  string imageData = Convert.ToBase64String(imageBytes);

  var parameters = new MessageCreateParams
  {
      Model = Model.ClaudeOpus5_6,
      MaxTokens = 1024,
      Messages =
      [
          new UserMessageParam
          {
              Content = new List<ContentBlockParam>
              {
                  new ContentBlockParam(new ImageBlockParam(
                      new ImageBlockParamSource(new Base64ImageSource()
                      {
                          Data = imageData,
                          MediaType = MediaType.ImageJpeg,
                      })
                  )),
                  new ContentBlockParam(new TextBlockParam("What is in the above image?")),
              },
          }
      ]
  };

  var message = await client.Messages.Create(parameters);
  Console.WriteLine(message);

  // Option 2: URL-referenced image
  var parametersFromUrl = new MessageCreateParams
  {
      Model = Model.ClaudeOpus5_6,
      MaxTokens = 1024,
      Messages =
      [
          new UserMessageParam
          {
              Content = new List<ContentBlockParam>
              {
                  new ContentBlockParam(new ImageBlockParam(
                      new ImageBlockParamSource(new UrlImageSource()
                      {
                          Url = "https://platform.claude.com/docs/images/vision-example.jpg",
                      })
                  )),
                  new ContentBlockParam(new TextBlockParam("What is in the above image?")),
              },
          }
      ]
  };

  var messageFromUrl = await client.Messages.Create(parametersFromUrl);
  Console.WriteLine(messageFromUrl);
  ```

  ```go Go
  package main

  import (
  	"context"
  	"encoding/base64"
  	"fmt"
  	"io"
  	"log"
  	"net/http"

  	"github.com/anthropics/anthropic-sdk-go/v2"
  )

  func main() {
  	client := anthropic.NewClient()

  	// Option 1: base64-encoded image
  	imageURL := "https://platform.claude.com/docs/images/vision-example.jpg"

  	req, err := http.NewRequest("GET", imageURL, nil)
  	if err != nil {
  		log.Fatal(err)
  	}
  	req.Header.Set("User-Agent", "AnthropicDocsBot/1.0")

  	resp, err := http.DefaultClient.Do(req)
  	if err != nil {
  		log.Fatal(err)
  	}
  	defer resp.Body.Close()

  	imageBytes, err := io.ReadAll(resp.Body)
  	if err != nil {
  		log.Fatal(err)
  	}
  	imageData := base64.StdEncoding.EncodeToString(imageBytes)

  	message, err := client.Messages.New(context.TODO(), anthropic.MessageNewParams{
  		Model:     anthropic.ModelClaudeOpus5_6,
  		MaxTokens: 1024,
  		Messages: []anthropic.MessageParam{
  			anthropic.NewUserMessage(
  				anthropic.NewImageBlockBase64("image/jpeg", imageData),
  				anthropic.NewTextBlock("What is in the above image?"),
  			),
  		},
  	})
  	if err != nil {
  		log.Fatal(err)
  	}
  	fmt.Println(message.RawJSON())

  	// Option 2: URL-referenced image
  	messageFromURL, err := client.Messages.New(context.TODO(), anthropic.MessageNewParams{
  		Model:     anthropic.ModelClaudeOpus5_6,
  		MaxTokens: 1024,
  		Messages: []anthropic.MessageParam{
  			anthropic.NewUserMessage(
  				anthropic.NewImageBlock(anthropic.URLImageSourceParam{
  					URL: "https://platform.claude.com/docs/images/vision-example.jpg",
  				}),
  				anthropic.NewTextBlock("What is in the above image?"),
  			),
  		},
  	})
  	if err != nil {
  		log.Fatal(err)
  	}
  	fmt.Println(messageFromURL.RawJSON())
  }
  ```

  ```java Java
  import com.anthropic.client.AnthropicClient;
  import com.anthropic.client.okhttp.AnthropicOkHttpClient;
  import com.anthropic.models.messages.Base64ImageSource;
  import com.anthropic.models.messages.ContentBlockParam;
  import com.anthropic.models.messages.ImageBlockParam;
  import com.anthropic.models.messages.Message;
  import com.anthropic.models.messages.MessageCreateParams;
  import com.anthropic.models.messages.Model;
  import com.anthropic.models.messages.TextBlockParam;
  import com.anthropic.models.messages.UrlImageSource;
  import java.net.URI;
  import java.net.http.HttpClient;
  import java.net.http.HttpRequest;
  import java.net.http.HttpResponse;
  import java.util.Base64;
  import java.util.List;

  public class VisionExample {
      public static void main(String[] args) throws Exception {
          AnthropicClient client = AnthropicOkHttpClient.fromEnv();

          // Option 1: base64-encoded image
          String imageUrl = "https://platform.claude.com/docs/images/vision-example.jpg";

          HttpClient httpClient = HttpClient.newHttpClient();
          HttpRequest request = HttpRequest.newBuilder()
              .uri(URI.create(imageUrl))
              .build();
          HttpResponse<byte[]> response = httpClient.send(request, HttpResponse.BodyHandlers.ofByteArray());
          String imageData = Base64.getEncoder().encodeToString(response.body());

          List<ContentBlockParam> base64Content = List.of(
              ContentBlockParam.ofImage(
                  ImageBlockParam.builder()
                      .source(Base64ImageSource.builder()
                          .data(imageData)
                          .mediaType(Base64ImageSource.MediaType.IMAGE_JPEG)
                          .build())
                      .build()),
              ContentBlockParam.ofText(
                  TextBlockParam.builder()
                      .text("What is in the above image?")
                      .build())
          );

          Message message = client.messages().create(
              MessageCreateParams.builder()
                  .model(Model.CLAUDE_OPUS_5_6)
                  .maxTokens(1024L)
                  .addUserMessageOfContentBlockParams(base64Content)
                  .build());
          System.out.println(message);

          // Option 2: URL-referenced image
          List<ContentBlockParam> urlContent = List.of(
              ContentBlockParam.ofImage(
                  ImageBlockParam.builder()
                      .source(UrlImageSource.builder()
                          .url("https://platform.claude.com/docs/images/vision-example.jpg")
                          .build())
                      .build()),
              ContentBlockParam.ofText(
                  TextBlockParam.builder()
                      .text("What is in the above image?")
                      .build())
          );

          Message messageFromUrl = client.messages().create(
              MessageCreateParams.builder()
                  .model(Model.CLAUDE_OPUS_5_6)
                  .maxTokens(1024L)
                  .addUserMessageOfContentBlockParams(urlContent)
                  .build());
          System.out.println(messageFromUrl);
      }
  }
  ```

  ```php PHP
  <?php

  require_once __DIR__ . '/vendor/autoload.php';

  use Anthropic\Client;

  $client = new Client();

  // Option 1: base64-encoded image
  $image_url = 'https://platform.claude.com/docs/images/vision-example.jpg';
  $image_media_type = 'image/jpeg';
  $image_data = base64_encode(file_get_contents($image_url));

  $message = $client->messages->create(
      maxTokens: 1024,
      messages: [
          [
              'role' => 'user',
              'content' => [
                  [
                      'type' => 'image',
                      'source' => [
                          'type' => 'base64',
                          'media_type' => $image_media_type,
                          'data' => $image_data,
                      ],
                  ],
                  [
                      'type' => 'text',
                      'text' => 'What is in the above image?',
                  ],
              ],
          ],
      ],
      model: 'claude-opus-5-6',
  );
  echo $message;

  // Option 2: URL-referenced image
  $message_from_url = $client->messages->create(
      maxTokens: 1024,
      messages: [
          [
              'role' => 'user',
              'content' => [
                  [
                      'type' => 'image',
                      'source' => [
                          'type' => 'url',
                          'url' => 'https://platform.claude.com/docs/images/vision-example.jpg',
                      ],
                  ],
                  [
                      'type' => 'text',
                      'text' => 'What is in the above image?',
                  ],
              ],
          ],
      ],
      model: 'claude-opus-5-6',
  );
  echo $message_from_url;
  ```

  ```ruby Ruby
  require "anthropic"
  require "base64"
  require "net/http"

  client = Anthropic::Client.new

  # Option 1: base64-encoded image
  image_url = "https://platform.claude.com/docs/images/vision-example.jpg"
  image_media_type = "image/jpeg"
  image_data = Base64.strict_encode64(Net::HTTP.get(URI(image_url)))

  message = client.messages.create(
    model: "claude-opus-5-6",
    max_tokens: 1024,
    messages: [
      {
        role: "user",
        content: [
          {
            type: "image",
            source: {
              type: "base64",
              media_type: image_media_type,
              data: image_data
            }
          },
          {
            type: "text",
            text: "What is in the above image?"
          }
        ]
      }
    ]
  )
  puts message

  # Option 2: URL-referenced image
  message_from_url = client.messages.create(
    model: "claude-opus-5-6",
    max_tokens: 1024,
    messages: [
      {
        role: "user",
        content: [
          {
            type: "image",
            source: {
              type: "url",
              url: "https://platform.claude.com/docs/images/vision-example.jpg"
            }
          },
          {
            type: "text",
            text: "What is in the above image?"
          }
        ]
      }
    ]
  )
  puts message_from_url
  ```

  ```rust Rust
  #[tokio::main]
  async fn main() -> anyhow::Result<()> {
      use anthropic::types::messages::{
          Base64ImageSourceMediaType, ContentBlockParam, ImageBlockParam, MessageCreateParams,
          MessageParam, Model,
      };

      let client = anthropic::Client::from_env()?;
      let image_url = "https://platform.claude.com/docs/images/vision-example.jpg";

      // Option 1: base64-encoded image
      let image_data = reqwest::get(image_url).await?.bytes().await?;
      let question = MessageParam::user([
          ImageBlockParam::from_bytes(image_data, Base64ImageSourceMediaType::Jpeg).into(),
          ContentBlockParam::text("What is in the above image?"),
      ]);
      let params = MessageCreateParams::new(Model::ClaudeOpus5_6, [question], 1024);
      let message = client.messages().create(params).await?;
      println!("{message:#?}");

      // Option 2: URL-referenced image
      let question = MessageParam::user([
          ImageBlockParam::from_url(image_url).into(),
          ContentBlockParam::text("What is in the above image?"),
      ]);
      let params = MessageCreateParams::new(Model::ClaudeOpus5_6, [question], 1024);
      let message_from_url = client.messages().create(params).await?;
      println!("{message_from_url:#?}");
      Ok(())
  }
  ```
</CodeGroup>

Each request returns a response like the following.

```json Output
{
  "id": "msg_011CdKmWtV3oFx1C5yUbf5CY",
  "type": "message",
  "role": "assistant",
  "content": [
    {
      "type": "text",
      "text": "This image is a beautiful minimalist/flat-design illustration of a sunset landscape. Here's what it contains:\n\n**Sky & Sun:**\n- A warm gradient sky transitioning from golden-yellow at the top to deep orange toward the horizon\n- A large pale yellow sun positioned in the upper-right area\n\n**Birds:**\n- Three small silhouetted birds flying in the upper-left portion of the sky, depicted as simple \"M\" or \"v\" shapes\n\n**Mountains:**\n- Multiple layered mountain peaks in purple and maroon tones\n- The mountains overlap to create depth, with varying shades of dusty purple and deep burgundy\n\n**Water:**\n- A dark purple body of water at the bottom of the image\n- A reflection of the sun shown as horizontal cream/peach colored lines in the center-bottom area\n\nThe overall style is clean, geometric, and uses a warm sunset color palette (oranges, yellows, purples, and maroons), giving it a peaceful, serene aesthetic typical of modern vector/flat design artwork."
    }
  ],
  "model": "claude-opus-5-6",
  "stop_reason": "end_turn",
  "stop_sequence": null,
  "usage": {
    "input_tokens": 1030,
    "output_tokens": 350
  }
}
```

## Next steps

<CardGroup cols={2}>
  <Card title="Stop reasons and fallback" icon="list" href="https://platform.claude.com/docs/en/build-with-claude/handling-stop-reasons">
    Handle each `stop_reason` value and decide what to do when a response ends.
  </Card>

  <Card title="Tool use with Claude" icon="wrench" href="https://platform.claude.com/docs/en/agents-and-tools/tool-use/overview">
    Give Claude tools to call external services and APIs from within the Messages API.
  </Card>

  <Card title="Computer use tool" icon="computer" href="https://platform.claude.com/docs/en/agents-and-tools/tool-use/computer-use-tool">
    Let Claude control a desktop environment through the Messages API.
  </Card>

  <Card title="Browser use tool" icon="browser" href="https://platform.claude.com/docs/en/agents-and-tools/tool-use/browser-use-tool">
    Let Claude navigate, read, and interact with webpages in a browser you run.
  </Card>

  <Card title="Structured outputs" icon="code-brackets" href="https://platform.claude.com/docs/en/build-with-claude/structured-outputs">
    Get guaranteed, schema-validated JSON output from Claude.
  </Card>

  <Card title="Task budgets" icon="gauge" href="https://platform.claude.com/docs/en/build-with-claude/task-budgets">
    Set an advisory token budget across a full agentic loop with `output_config.task_budget`.
  </Card>
</CardGroup>

## Availability

The Messages API is available on every model. It’s eligible for zero data retention (restrictions apply to Covered Models) and HIPAA readiness.

### API support

#### Claude API, [Amazon Bedrock](https://platform.claude.com/docs/en/build-with-claude/claude-in-amazon-bedrock), [Amazon Bedrock (bedrock-runtime)](https://platform.claude.com/docs/en/build-with-claude/claude-on-amazon-bedrock-legacy), [Claude Platform on AWS](https://platform.claude.com/docs/en/build-with-claude/claude-platform-on-aws), [Claude Models on Google Cloud (Anthropic managed)](https://platform.claude.com/docs/en/build-with-claude/claude-models-on-google-cloud/anthropic-managed), [Claude Models on Google Cloud (Google managed)](https://platform.claude.com/docs/en/build-with-claude/claude-models-on-google-cloud/google-managed), [Microsoft Foundry](https://platform.claude.com/docs/en/build-with-claude/claude-in-microsoft-foundry)

| Status | Models |
| ----- | ----- |
| Available | [All models](https://platform.claude.com/docs/en/models/overview) |

### Data handling

[Data handling overview](https://platform.claude.com/docs/en/manage-claude/api-and-data-retention#feature-eligibility)

| Item | Zero data retention | HIPAA |
| ----- | ----- | ----- |
| Status | Eligible (restrictions apply to [Covered Models](https://platform.claude.com/docs/en/manage-claude/api-and-data-retention#model-specific-data-retention-requirements)) | Eligible |
| Details | Standard API calls for generating Claude responses. | — |

Applicable endpoints:

* `/v1/messages`
