---
title: Fallback credit
url: https://platform.claude.com/docs/en/build-with-claude/fallback-credit
description: Retry a refused request on another model without paying to cache the conversation twice.
featureMetadata:
  status: beta
  betaHeader: fallback-credit-2026-07-01
  supportedModels:
    - claude-fable-5-2
    - claude-mythos-5-2
    - claude-fable-5-1
    - claude-mythos-5-1
    - claude-fable-5
    - claude-opus-5-6
    - claude-opus-5-5
    - claude-opus-5
    - claude-sonnet-5-6
    - claude-sonnet-5-5
  supportedPlatforms:
    Claude API: beta
    Amazon Bedrock:
      availability: beta
      note: On Claude Models on Google Cloud (Google managed) and Amazon Bedrock, the token is bound to your caller identity (there are no workspaces).
    Amazon Bedrock (bedrock-runtime):
      availability: beta
      note: On Claude Models on Google Cloud (Google managed) and Amazon Bedrock, the token is bound to your caller identity (there are no workspaces).
    Claude Platform on AWS: beta
    Claude Models on Google Cloud (Anthropic managed): beta
    Claude Models on Google Cloud (Google managed):
      availability: beta
      note: On Claude Models on Google Cloud (Google managed) and Amazon Bedrock, the token is bound to your caller identity (there are no workspaces).
    Microsoft Foundry: beta
---

> **Fallback credit is in beta:** Send the `fallback-credit-2026-07-01` beta header on both the first request and the retry.

To have Claude Code add fallback credit to your project, run this command in Claude Code:

```text
/claude-api redeem fallback credit in this project's refusal retries, as https://platform.claude.com/docs/en/build-with-claude/fallback-credit describes
```

Fallback credit lowers the cost of retrying a refused request on another model. A refusal can return a credit token, and a retry that sends the token is billed as if the conversation had been on the second model from the start. The token can also let the second model finish a partial answer.

## When to use fallback credit

Use fallback credit when you:

* Write your own retry after a refusal
* Cache long conversations or system prompts
* Want the second model to continue an answer instead of starting over

If you don’t need custom retry logic, use [server-side fallback](https://platform.claude.com/docs/en/build-with-claude/refusals-and-fallback/server-side-fallback) or [client-side fallback](https://platform.claude.com/docs/en/build-with-claude/refusals-and-fallback/client-side-fallback) instead. Both apply the credit for you. If your requests use Resumable Messages, follow [Retry on another model](https://platform.claude.com/docs/en/build-with-claude/resumption-refusals#retry-on-another-model), where the resumption token gives the same credit.

Fallback credit is available only on the Messages API. With Managed Agents, handle the refused turn as [Refusals and fallback](https://platform.claude.com/docs/en/build-with-claude/refusals-and-fallback#managed-agents) describes.

## What fallback credit does

Each model has its own prompt cache. A retry on another model writes the conversation to that model’s cache, and cache writes cost more than cache reads. With the token, the part of the prompt that the first model read from its cache is billed at the read price on the retry.

Suppose the first model read 100,000 tokens from its cache, and the fallback model’s input price is $5 USD per million tokens. Caching them again costs $0.625 USD (1.25 times the input price) without the token and $0.05 USD (0.1 times the input price) with it. The refusal and the retry’s other tokens are billed as usual.
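
The following sketch reproduces that arithmetic so that you can estimate the saving for your own prompt sizes. The `cached_prefix_cost` helper is hypothetical, and the 1.25 and 0.1 multipliers are inferred from the figures in this example, so check them against the pricing for your model and cache duration.

```python Python
from decimal import Decimal

# Assumed multipliers, inferred from the $0.625 and $0.05 figures.
CACHE_WRITE_MULTIPLIER = Decimal("1.25")
CACHE_READ_MULTIPLIER = Decimal("0.1")


def cached_prefix_cost(
    tokens: int, price_per_million: Decimal, credited: bool
) -> Decimal:
    """Hypothetical helper: USD cost of the cached prefix on the fallback model."""
    base = Decimal(tokens) * price_per_million / 1_000_000
    # With the credit, the prefix is billed as a read instead of a write.
    multiplier = CACHE_READ_MULTIPLIER if credited else CACHE_WRITE_MULTIPLIER
    return base * multiplier


without_token = cached_prefix_cost(100_000, Decimal("5"), credited=False)
with_token = cached_prefix_cost(100_000, Decimal("5"), credited=True)
print(f"{without_token:.3f} {with_token:.3f}")  # 0.625 0.050
```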

See [Availability](https://platform.claude.com/docs/en/build-with-claude/fallback-credit#feature-availability) for the supported models.

## Basic usage

Send the beta header on both requests. On a [refusal that you want to retry](https://platform.claude.com/docs/en/build-with-claude/refusals-and-fallback/reference/categories#handling-by-category), send the same request to a [permitted fallback model](https://platform.claude.com/docs/en/build-with-claude/refusals-and-fallback/reference/fallback-models#permitted-fallback-models) within 5 minutes, and set `fallback_credit_token` to the token in the refusal’s `stop_details`. [Some refusals have no token](https://platform.claude.com/docs/en/build-with-claude/fallback-credit/redemption#when-a-refusal-has-a-token). A retry without a token can run and bill server tools again.

<CodeGroup exclude="shell">
  <CodeGroupItem language="cURL">
    This example needs more logic than a single shell command. Use the [Anthropic SDK](https://platform.claude.com/docs/en/cli-sdks-libraries/overview) to run it.
  </CodeGroupItem>

  <CodeGroupItem language="CLI">
    This example needs more logic than a single shell command. Use the [Anthropic SDK](https://platform.claude.com/docs/en/cli-sdks-libraries/overview) to run it.
  </CodeGroupItem>

  ```python Python
  import anthropic
  from anthropic.types.beta import BetaMessage, BetaMessageParam

  client = anthropic.Anthropic()
  messages: list[BetaMessageParam] = [
      {"role": "user", "content": "How do I prevent buffer overflows in C?"}
  ]


  def send(
      model: str, messages: list[BetaMessageParam], token: str | None = None
  ) -> BetaMessage:
      return client.beta.messages.create(
          model=model,
          max_tokens=1024,
          cache_control={"type": "ephemeral"},
          messages=messages,
          fallback_credit_token=token or anthropic.omit,
          betas=["fallback-credit-2026-07-01"],
      )


  response = send("claude-opus-5-5", messages)
  details = response.stop_details
  if details and details.type == "refusal":
      token = details.fallback_credit_token
      response = send("claude-opus-4-8", messages, token)
  print(response.model)
  ```

  ```typescript TypeScript
  import Anthropic from "@anthropic-ai/sdk";

  const client = new Anthropic();
  const request: Anthropic.Beta.MessageCreateParamsNonStreaming = {
    model: "claude-opus-5-5",
    max_tokens: 1024,
    cache_control: { type: "ephemeral" },
    messages: [{ role: "user", content: "How do I prevent buffer overflows in C?" }],
    betas: ["fallback-credit-2026-07-01"]
  };

  let response = await client.beta.messages.create(request);
  const details = response.stop_details;
  if (details?.type === "refusal") {
    response = await client.beta.messages.create({
      ...request,
      model: "claude-opus-4-8",
      fallback_credit_token: details.fallback_credit_token ?? undefined
    });
  }
  console.log(response.model);
  ```

  ```csharp C#
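  using Anthropic;
  using Anthropic.Models.Beta;
  using Anthropic.Models.Beta.Messages;
  using Model = Anthropic.Models.Messages.Model;

  AnthropicClient client = new();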
  MessageCreateParams request = new()
  {
      Model = Model.ClaudeOpus5_5,
      MaxTokens = 1024,
      CacheControl = new BetaCacheControlEphemeral(),
      Messages =
      [
          new BetaUserMessageParam
          {
              Content = "How do I prevent buffer overflows in C?",
          },
      ],
      Betas = [AnthropicBeta.FallbackCredit2026_07_01],
  };

  var response = await client.Beta.Messages.Create(request);
  if (response.StopDetails is { } stop && stop.TryPickRefusal(out var details))
  {
      var retry = request with { Model = Model.ClaudeOpus4_8 };
      if (details.FallbackCreditToken is string token)
          retry = retry with { FallbackCreditToken = token };
      response = await client.Beta.Messages.Create(retry);
  }
  Console.WriteLine(response.Model.Raw());
  ```

  ```go Go
  package main

  import (
  	"context"
  	"fmt"
  	"log"

  	"github.com/anthropics/anthropic-sdk-go/v2"
  )

  func main() {
  	ctx := context.Background()
  	client := anthropic.NewClient()
  	request := anthropic.BetaMessageNewParams{
  		Model:        anthropic.ModelClaudeOpus5_5,
  		MaxTokens:    1024,
  		CacheControl: anthropic.NewBetaCacheControlEphemeralParam(),
  		Messages: []anthropic.BetaMessageParam{
  			anthropic.NewBetaUserMessage(
  				anthropic.NewBetaTextBlock(
  					"How do I prevent buffer overflows in C?",
  				),
  			),
  		},
  		Betas: []anthropic.AnthropicBeta{
  			anthropic.AnthropicBetaFallbackCredit2026_07_01,
  		},
  	}

  	response, err := client.Beta.Messages.New(ctx, request)
  	if err != nil {
  		log.Fatal(err)
  	}
  	if response.StopReason == anthropic.BetaStopReasonRefusal {
  		details := response.StopDetails
  		// Repeat the same request on the fallback model.
  		retry := request
  		retry.Model = anthropic.ModelClaudeOpus4_8
  		// Some refusals have no token, so send it only when it is present.
  		if token := details.FallbackCreditToken; token != "" {
  			retry.FallbackCreditToken.OfString = anthropic.String(token)
  		}
  		if response, err = client.Beta.Messages.New(ctx, retry); err != nil {
  			log.Fatal(err)
  		}
  	}
  	fmt.Println(response.Model)
  }
  ```

  ```java Java
  import com.anthropic.client.AnthropicClient;
  import com.anthropic.client.okhttp.AnthropicOkHttpClient;
  import com.anthropic.models.beta.AnthropicBeta;
  import com.anthropic.models.beta.messages.*;
  import com.anthropic.models.messages.Model;

  void main() {
      AnthropicClient client = AnthropicOkHttpClient.fromEnv();
      MessageCreateParams request = MessageCreateParams.builder()
          .model(Model.CLAUDE_OPUS_5_5)
          .maxTokens(1024)
          .cacheControl(BetaCacheControlEphemeral.builder().build())
          .addUserMessage("How do I prevent buffer overflows in C?")
          .addBeta(AnthropicBeta.FALLBACK_CREDIT_2026_07_01)
          .build();

      BetaMessage response = client.beta().messages().create(request);
      if (response.stopDetails().flatMap(BetaStopDetails::refusal).orElse(null)
              instanceof BetaRefusalStopDetails details) {
          // Repeat the same request on the fallback model.
          MessageCreateParams.Builder retry = request.toBuilder()
              .model(Model.CLAUDE_OPUS_4_8);
          // Some refusals have no token, so send it only when it is present.
          details.fallbackCreditToken().ifPresent(retry::fallbackCreditToken);
          response = client.beta().messages().create(retry.build());
      }
      IO.println(response.model().asString());
  }
  ```

  ```php PHP
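  <?php

  require __DIR__ . '/vendor/autoload.php';

  use Anthropic\Beta\AnthropicBeta;
  use Anthropic\Client;
  use Anthropic\Messages\Model;

  $client = new Client();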
  $request = [
      'model' => Model::CLAUDE_OPUS_5_5,
      'maxTokens' => 1024,
      'cacheControl' => ['type' => 'ephemeral'],
      'messages' => [
          [
              'role' => 'user',
              'content' => 'How do I prevent buffer overflows in C?',
          ],
      ],
      'betas' => [AnthropicBeta::FALLBACK_CREDIT_2026_07_01],
  ];

  $response = $client->beta->messages->create(...$request);
  $details = $response->stopDetails;
  if ($details instanceof \Anthropic\Beta\Messages\BetaRefusalStopDetails) {
      $retry = [
          ...$request,
          'model' => Model::CLAUDE_OPUS_4_8,
          'fallbackCreditToken' => $details->fallbackCreditToken,
      ];
      $response = $client->beta->messages->create(...$retry);
  }
  echo $response->model, PHP_EOL;
  ```

  ```ruby Ruby
  require "anthropic"

  client = Anthropic::Client.new
  request = {
    model: Anthropic::Model::CLAUDE_OPUS_5_5,
    max_tokens: 1024,
    cache_control: {type: :ephemeral},
    messages: [
      {role: "user", content: "How do I prevent buffer overflows in C?"}
    ],
    betas: [Anthropic::AnthropicBeta::FALLBACK_CREDIT_2026_07_01]
  }

  response = client.beta.messages.create(**request)
  details = response.stop_details
  if details.is_a?(Anthropic::Beta::BetaRefusalStopDetails)
    retry_request = request.merge(
      model: Anthropic::Model::CLAUDE_OPUS_4_8,
      fallback_credit_token: details.fallback_credit_token
    ).compact
    response = client.beta.messages.create(**retry_request)
  end
  puts response.model
  ```

  ```rust Rust
  let client = Client::from_env()?;
  let messages = client.beta().messages();
  let question = BetaMessageParam::user("How do I prevent buffer overflows in C?");
  let request = MessageCreateParams::builder()
      .model(Model::ClaudeOpus5_5)
      .max_tokens(1024)
      .messages([question])
      .cache_control(BetaCacheControlEphemeral::new())
      .add_beta(AnthropicBeta::FallbackCredit2026_07_01)
      .build();

  let mut response = messages.create(&request).await?;
  if let Some(BetaStopDetails::Refusal(details)) = &response.stop_details {
      let mut retry = request.model(Model::ClaudeOpus4_8);
      if let Some(token) = &details.fallback_credit_token {
          retry = retry.fallback_credit_token(token);
      }
      response = messages.create(retry).await?;
  }
  println!("{}", response.model);
  ```
</CodeGroup>
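
If your retry can be delayed, for example by a queue, the token might be missing or past its 5-minute window by the time you send it. This minimal sketch builds the retry body as a plain dictionary and attaches the token only when both conditions hold. The `build_retry` helper and the token value are hypothetical.

```python Python
from typing import Any

TOKEN_WINDOW_SECONDS = 5 * 60


def build_retry(
    request: dict[str, Any],
    stop_details: dict[str, Any],
    fallback_model: str,
    seconds_since_refusal: float,
) -> dict[str, Any]:
    """Hypothetical helper: copy the request and point it at the fallback model."""
    retry = {**request, "model": fallback_model}
    token = stop_details.get("fallback_credit_token")
    # Send the retry within 5 minutes.
    if token and seconds_since_refusal < TOKEN_WINDOW_SECONDS:
        retry["fallback_credit_token"] = token
    return retry


request = {
    "model": "claude-opus-5-5",
    "max_tokens": 1024,
    "messages": [
        {"role": "user", "content": "How do I prevent buffer overflows in C?"}
    ],
}
# Placeholder token for illustration only.
details = {"type": "refusal", "fallback_credit_token": "example-token"}

fresh = build_retry(request, details, "claude-opus-4-8", 30)
stale = build_retry(request, details, "claude-opus-4-8", 600)
print("fallback_credit_token" in fresh, "fallback_credit_token" in stale)  # True False
```

Before you send a retry that has no token, decide whether running server tools a second time is acceptable.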

## Continue a partial response

When `fallback_has_prefill_claim` in `stop_details` is `true`, add the refused response’s `content` to the end of `messages` as one assistant message. Before you send it, leave out tool calls that have no result, then trim the trailing whitespace from the last text block. The fallback model continues from there, and server tools that already ran don’t run again.

<CodeGroup exclude="shell">
  ```python Python
  import anthropic
  from anthropic.types.beta import BetaContentBlock, BetaMessage, BetaMessageParam

  client = anthropic.Anthropic()
  messages: list[BetaMessageParam] = [
      {"role": "user", "content": "How do I prevent buffer overflows in C?"}
  ]


  def send(
      model: str, messages: list[BetaMessageParam], token: str | None = None
  ) -> BetaMessage:
      return client.beta.messages.create(
          model=model,
          max_tokens=1024,
          cache_control={"type": "ephemeral"},
          messages=messages,
          fallback_credit_token=token or anthropic.omit,
          betas=["fallback-credit-2026-07-01"],
      )


  def continuation(content: list[BetaContentBlock]) -> BetaMessageParam:
      blocks = [block for block in content if block.type != "tool_use"]
      if blocks and blocks[-1].type == "text":
          blocks[-1] = blocks[-1].model_copy(update={"text": blocks[-1].text.rstrip()})
      return {"role": "assistant", "content": blocks}


  response = send("claude-opus-5-5", messages)
  details = response.stop_details
  if details and details.type == "refusal":
      token = details.fallback_credit_token
      if details.fallback_has_prefill_claim:
          messages = [*messages, continuation(response.content)]
      response = send("claude-opus-4-8", messages, token)
  print(response.model)
  ```

  ```typescript TypeScript
  import Anthropic from "@anthropic-ai/sdk";

  const client = new Anthropic();
  const request: Anthropic.Beta.MessageCreateParamsNonStreaming = {
    model: "claude-opus-5-5",
    max_tokens: 1024,
    cache_control: { type: "ephemeral" },
    messages: [{ role: "user", content: "How do I prevent buffer overflows in C?" }],
    betas: ["fallback-credit-2026-07-01"]
  };

  function continuation(
    content: Anthropic.Beta.BetaContentBlock[]
  ): Anthropic.Beta.BetaMessageParam {
    const blocks = content.filter((block) => block.type !== "tool_use");
    const last = blocks.at(-1);
    if (last?.type === "text") {
      blocks[blocks.length - 1] = { ...last, text: last.text.trimEnd() };
    }
    return { role: "assistant", content: blocks };
  }

  let response = await client.beta.messages.create(request);
  const details = response.stop_details;
  if (details?.type === "refusal") {
    response = await client.beta.messages.create({
      ...request,
      model: "claude-opus-4-8",
      fallback_credit_token: details.fallback_credit_token ?? undefined,
      messages: details.fallback_has_prefill_claim
        ? [...request.messages, continuation(response.content)]
        : request.messages
    });
  }
  console.log(response.model);
  ```

  ```csharp C#
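  using System.Text.Json;
  using System.Text.Json.Nodes;
  using Anthropic;
  using Anthropic.Models.Beta;
  using Anthropic.Models.Beta.Messages;
  using Model = Anthropic.Models.Messages.Model;

  AnthropicClient client = new();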
  MessageCreateParams request = new()
  {
      Model = Model.ClaudeOpus5_5,
      MaxTokens = 1024,
      CacheControl = new BetaCacheControlEphemeral(),
      Messages =
      [
          new BetaUserMessageParam
          {
              Content = "How do I prevent buffer overflows in C?",
          },
      ],
      Betas = [AnthropicBeta.FallbackCredit2026_07_01],
  };

  static BetaMessageParam Continuation(BetaMessage refused)
  {
      var blocks = JsonArray.Create(refused.RawData["content"])!;
      blocks.RemoveAll(block => (string?)block?["type"] == "tool_use");
      if (blocks is [.., JsonObject last] && (string?)last["type"] == "text")
          last["text"] = ((string)last["text"]!).TrimEnd();
      return new BetaAssistantMessageParam
      {
          Content = new BetaMessageContentParam(
              JsonSerializer.SerializeToElement(blocks)),
      };
  }

  var response = await client.Beta.Messages.Create(request);
  if (response.StopDetails is { } stop && stop.TryPickRefusal(out var details))
  {
      var retry = request with { Model = Model.ClaudeOpus4_8 };
      if (details.FallbackCreditToken is string token)
          retry = retry with { FallbackCreditToken = token };
      if (details.FallbackHasPrefillClaim is true)
          retry = retry with
          {
              Messages = [.. request.Messages, Continuation(response)],
          };
      response = await client.Beta.Messages.Create(retry);
  }
  Console.WriteLine(response.Model.Raw());
  ```

  ```go Go
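  package main

  import (
  	"context"
  	"fmt"
  	"log"
  	"slices"
  	"strings"
  	"unicode"

  	"github.com/anthropics/anthropic-sdk-go/v2"
  )

  // continuation drops tool_use blocks and trims the last text block.
  func continuation(refused *anthropic.BetaMessage) anthropic.BetaMessageParam {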
  	turn := refused.ToParam()
  	blocks := slices.DeleteFunc(turn.OfAssistant.Content,
  		func(block anthropic.BetaContentBlockParamUnion) bool {
  			return block.OfToolUse != nil
  		})
  	if len(blocks) > 0 {
  		if text := blocks[len(blocks)-1].OfText; text != nil {
  			text.Text = strings.TrimRightFunc(text.Text, unicode.IsSpace)
  		}
  	}
  	turn.OfAssistant.Content = blocks
  	return turn
  }

  func main() {
  	ctx := context.Background()
  	client := anthropic.NewClient()
  	request := anthropic.BetaMessageNewParams{
  		Model:        anthropic.ModelClaudeOpus5_5,
  		MaxTokens:    1024,
  		CacheControl: anthropic.NewBetaCacheControlEphemeralParam(),
  		Messages: []anthropic.BetaMessageParam{
  			anthropic.NewBetaUserMessage(
  				anthropic.NewBetaTextBlock(
  					"How do I prevent buffer overflows in C?",
  				),
  			),
  		},
  		Betas: []anthropic.AnthropicBeta{
  			anthropic.AnthropicBetaFallbackCredit2026_07_01,
  		},
  	}

  	response, err := client.Beta.Messages.New(ctx, request)
  	if err != nil {
  		log.Fatal(err)
  	}
  	if response.StopReason == anthropic.BetaStopReasonRefusal {
  		details := response.StopDetails
  		retry := request
  		retry.Model = anthropic.ModelClaudeOpus4_8
  		if token := details.FallbackCreditToken; token != "" {
  			retry.FallbackCreditToken.OfString = anthropic.String(token)
  		}
  		if details.FallbackHasPrefillClaim {
  			retry.Messages = append(
  				slices.Clone(request.Messages),
  				continuation(response),
  			)
  		}
  		if response, err = client.Beta.Messages.New(ctx, retry); err != nil {
  			log.Fatal(err)
  		}
  	}
  	fmt.Println(response.Model)
  }
  ```

  ```java Java
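  import com.anthropic.client.AnthropicClient;
  import com.anthropic.client.okhttp.AnthropicOkHttpClient;
  import com.anthropic.models.beta.AnthropicBeta;
  import com.anthropic.models.beta.messages.*;
  import com.anthropic.models.messages.Model;

  // Drops tool_use blocks and trims the last text block.
  List<BetaContentBlockParam> continuation(BetaMessage refused) {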
      List<BetaContentBlockParam> blocks = new ArrayList<>(
          refused.content().stream()
              .filter(block -> !block.isToolUse())
              .map(BetaContentBlock::toParam)
              .toList());
      if (!blocks.isEmpty() && blocks.getLast().isText()) {
          var last = blocks.removeLast().asText();
          blocks.add(BetaContentBlockParam.ofText(
              last.toBuilder().text(last.text().stripTrailing()).build()));
      }
      return blocks;
  }

  void main() {
      AnthropicClient client = AnthropicOkHttpClient.fromEnv();
      MessageCreateParams request = MessageCreateParams.builder()
          .model(Model.CLAUDE_OPUS_5_5)
          .maxTokens(1024)
          .cacheControl(BetaCacheControlEphemeral.builder().build())
          .addUserMessage("How do I prevent buffer overflows in C?")
          .addBeta(AnthropicBeta.FALLBACK_CREDIT_2026_07_01)
          .build();

      BetaMessage response = client.beta().messages().create(request);
      if (response.stopDetails().flatMap(BetaStopDetails::refusal).orElse(null)
              instanceof BetaRefusalStopDetails details) {
          MessageCreateParams.Builder retry = request.toBuilder()
              .model(Model.CLAUDE_OPUS_4_8);
          details.fallbackCreditToken().ifPresent(retry::fallbackCreditToken);
          if (details.fallbackHasPrefillClaim().orElse(false)) {
              retry.addAssistantMessageOfContentBlockParams(
                  continuation(response));
          }
          response = client.beta().messages().create(retry.build());
      }
      IO.println(response.model().asString());
  }
  ```

  ```php PHP
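  <?php

  require __DIR__ . '/vendor/autoload.php';

  use Anthropic\Beta\AnthropicBeta;
  use Anthropic\Beta\Messages\BetaAssistantMessageParam;
  use Anthropic\Beta\Messages\BetaMessage;
  use Anthropic\Client;
  use Anthropic\Messages\Model;

  $client = new Client();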
  $request = [
      'model' => Model::CLAUDE_OPUS_5_5,
      'maxTokens' => 1024,
      'cacheControl' => ['type' => 'ephemeral'],
      'messages' => [
          [
              'role' => 'user',
              'content' => 'How do I prevent buffer overflows in C?',
          ],
      ],
      'betas' => [AnthropicBeta::FALLBACK_CREDIT_2026_07_01],
  ];
  $continuation = function (BetaMessage $refused): BetaAssistantMessageParam {
      $blocks = array_values(array_filter(
          $refused->content,
          fn ($block) => !$block instanceof \Anthropic\Beta\Messages\BetaToolUseBlock,
      ));
      $last = end($blocks);
      if ($last instanceof \Anthropic\Beta\Messages\BetaTextBlock) {
          $blocks[count($blocks) - 1] = $last->withText(rtrim($last->text));
      }

      return BetaAssistantMessageParam::fromArray(['content' => $blocks]);
  };

  $response = $client->beta->messages->create(...$request);
  $details = $response->stopDetails;
  if ($details instanceof \Anthropic\Beta\Messages\BetaRefusalStopDetails) {
      $retry = [
          ...$request,
          'model' => Model::CLAUDE_OPUS_4_8,
          'fallbackCreditToken' => $details->fallbackCreditToken,
      ];
      if ($details->fallbackHasPrefillClaim) {
          $retry['messages'][] = $continuation($response);
      }
      $response = $client->beta->messages->create(...$retry);
  }
  echo $response->model, PHP_EOL;
  ```

  ```ruby Ruby
  require "anthropic"

  client = Anthropic::Client.new
  request = {
    model: Anthropic::Model::CLAUDE_OPUS_5_5,
    max_tokens: 1024,
    cache_control: {type: :ephemeral},
    messages: [
      {role: "user", content: "How do I prevent buffer overflows in C?"}
    ],
    betas: [Anthropic::AnthropicBeta::FALLBACK_CREDIT_2026_07_01]
  }

  def continuation(content)
    blocks = content.map(&:to_h).reject { |block| block[:type] == :tool_use }
    last = blocks.last
    if last && last[:type] == :text
      blocks[-1] = last.merge(text: last[:text].rstrip)
    end
    {role: "assistant", content: blocks}
  end

  response = client.beta.messages.create(**request)
  details = response.stop_details
  if details.is_a?(Anthropic::Beta::BetaRefusalStopDetails)
    retry_request = request.merge(
      model: Anthropic::Model::CLAUDE_OPUS_4_8,
      fallback_credit_token: details.fallback_credit_token
    ).compact
    if details.fallback_has_prefill_claim
      retry_request[:messages] += [continuation(response.content)]
    end
    response = client.beta.messages.create(**retry_request)
  end
  puts response.model
  ```

  ```rust Rust
  fn continuation(refused: &BetaMessage) -> BetaMessage {
      let mut turn = refused.clone();
      turn.content
          .retain(|block| !matches!(block, BetaContentBlock::ToolUse(_)));
      if let Some(BetaContentBlock::Text(block)) = turn.content.last_mut() {
          block.text.truncate(block.text.trim_end().len());
      }
      turn
  }

  #[tokio::main]
  async fn main() -> anthropic::Result<()> {
      let client = Client::from_env()?;
      let messages = client.beta().messages();
      let question = BetaMessageParam::user("How do I prevent buffer overflows in C?");
      let request = MessageCreateParams::builder()
          .model(Model::ClaudeOpus5_5)
          .max_tokens(1024)
          .messages([question])
          .cache_control(BetaCacheControlEphemeral::new())
          .add_beta(AnthropicBeta::FallbackCredit2026_07_01)
          .build();

      let mut response = messages.create(&request).await?;
      if let Some(BetaStopDetails::Refusal(details)) = &response.stop_details {
          let mut retry = request.model(Model::ClaudeOpus4_8);
          if let Some(token) = &details.fallback_credit_token {
              retry = retry.fallback_credit_token(token);
          }
          if details.fallback_has_prefill_claim == Some(true) {
              retry = retry.add_message(continuation(&response));
          }
          response = messages.create(retry).await?;
      }
      println!("{}", response.model);
      Ok(())
  }
  ```
</CodeGroup>
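
These examples drop every `tool_use` block. The following sketch applies the rule to raw JSON content: it keeps a `tool_use` block only when a block in the same response answers it through `tool_use_id`. The `continuation_from_json` helper and the sample blocks are hypothetical.

```python Python
from typing import Any

CALL_TYPES = {"tool_use"}


def continuation_from_json(content: list[dict[str, Any]]) -> dict[str, Any]:
    """Hypothetical helper: build the assistant message that the retry continues."""
    answered = {block["tool_use_id"] for block in content if "tool_use_id" in block}
    # Copy each kept block so that the original content isn't modified.
    blocks = [
        dict(block)
        for block in content
        if block["type"] not in CALL_TYPES or block["id"] in answered
    ]
    # Trim after filtering, because removing a call can expose a text block.
    if blocks and blocks[-1]["type"] == "text":
        blocks[-1]["text"] = blocks[-1]["text"].rstrip()
    return {"role": "assistant", "content": blocks}


# Simplified placeholder blocks for illustration only.
refused_content = [
    {"type": "server_tool_use", "id": "srvtoolu_1", "name": "web_search", "input": {}},
    {"type": "web_search_tool_result", "tool_use_id": "srvtoolu_1", "content": []},
    {"type": "text", "text": "Check every buffer length. \n"},
    {"type": "tool_use", "id": "call_2", "name": "lookup", "input": {}},
]
turn = continuation_from_json(refused_content)
print([block["type"] for block in turn["content"]])
# ['server_tool_use', 'web_search_tool_result', 'text']
```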

## Check that the credit applied

Read `usage.fallback_credit` in the retry’s response. When its `status.type` is `redeemed`, the credited tokens have moved from `cache_creation_input_tokens` to `cache_read_input_tokens`.

```json Response
{
  "usage": {
    "input_tokens": 32,
    "cache_creation_input_tokens": 0,
    "cache_read_input_tokens": 100000,
    "output_tokens": 264,
    "fallback_credit": { "status": { "type": "redeemed" } }
  }
}
```
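
To log whether each retry got the credit, you can read that field from the parsed response. This minimal sketch uses a hypothetical `credit_redeemed` helper. `fallback_credit` is present on every response to a non-batch request that carried a `fallback_credit_token`, and absent otherwise.

```python Python
import json
from typing import Any


def credit_redeemed(usage: dict[str, Any]) -> bool:
    """Hypothetical helper: report whether the retry redeemed its token."""
    # The field is absent when the request carried no token.
    credit = usage.get("fallback_credit") or {}
    status = credit.get("status") or {}
    return status.get("type") == "redeemed"


body = json.loads(
    '{"usage": {"cache_creation_input_tokens": 0,'
    ' "cache_read_input_tokens": 100000,'
    ' "fallback_credit": {"status": {"type": "redeemed"}}}}'
)
print(credit_redeemed(body["usage"]))  # True
```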

## Serve the retry when the token fails

By default, a retry whose token fails returns a 400 error. To get the answer at the normal price instead, set `fallback_credit_token` to `{"token": token, "mode": "best_effort"}` in place of the string. [Redemption modes](https://platform.claude.com/docs/en/build-with-claude/fallback-credit/redemption#redemption-modes) compares the two modes. To handle the error in your own code, follow [Recovering from a rejected fallback credit retry](https://platform.claude.com/docs/en/build-with-claude/refusals-and-fallback/examples/recovering-from-a-rejected-fallback-credit-retry).

## Considerations

* **Matching request:** The retry must repeat the prompt, tools, and thinking blocks exactly. [Fields that must match](https://platform.claude.com/docs/en/build-with-claude/fallback-credit/redemption#fields-that-must-match) lists what can change.
* **Server tools:** If server tools have run and `fallback_has_prefill_claim` is `true`, the token works only when you [continue the response](https://platform.claude.com/docs/en/build-with-claude/fallback-credit#continue-a-partial-response). Any retry that doesn’t continue the response can run and bill those tools again.
* **Cost:** The credit covers only what was read from the cache. [Fallback credit pricing](https://platform.claude.com/docs/en/build-with-claude/fallback-credit/pricing) has the details.
* **Conflicts:** The retry can’t set `fallbacks`, and [batch processing](https://platform.claude.com/docs/en/build-with-claude/batch-processing) neither returns nor redeems tokens.
* **Resumable Messages:** A request that turns on `resumption` can’t send `fallback_credit_token`, and its refusals return `null` in `fallback_credit_token` and `fallback_has_prefill_claim`.
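
Some of these rules can be checked before you send the retry. The following sketch is a partial, local check on plain request dictionaries, not the validation that the API runs. The `retry_problems` helper and its `server_tools_ran` argument are hypothetical, and it compares only `system`, `tools`, and `messages`.

```python Python
from typing import Any

# A subset of the fields that must match, not the full list.
MATCHING_FIELDS = ("system", "tools")


def retry_problems(
    original: dict[str, Any],
    retry: dict[str, Any],
    stop_details: dict[str, Any],
    server_tools_ran: bool,
) -> list[str]:
    """Hypothetical helper: list likely reasons that a credited retry would fail."""
    problems = []
    if "fallbacks" in retry:
        problems.append("retry sets fallbacks")
    for field in MATCHING_FIELDS:
        if original.get(field) != retry.get(field):
            problems.append(f"{field} changed")

    # The retry must start with the original messages, unchanged.
    sent = original["messages"]
    if retry["messages"][: len(sent)] != sent:
        problems.append("messages changed")

    # A continuation adds exactly one assistant message at the end.
    extra = retry["messages"][len(sent) :]
    continues = len(extra) == 1 and extra[0]["role"] == "assistant"
    must_continue = server_tools_ran and stop_details.get("fallback_has_prefill_claim")
    if must_continue and not continues:
        problems.append("retry must continue the response")
    return problems


original = {
    "model": "claude-opus-5-5",
    "messages": [{"role": "user", "content": "Hi"}],
}
restart = {**original, "model": "claude-opus-4-8"}
details = {"type": "refusal", "fallback_has_prefill_claim": True}
print(retry_problems(original, restart, details, server_tools_ran=True))
# ['retry must continue the response']
```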

## More on fallback credit

<CardGroup cols={2}>
  <Card title="Fallback credit pricing" icon="coins" href="https://platform.claude.com/docs/en/build-with-claude/fallback-credit/pricing">
    What the credit takes off a retry’s bill, and where the response shows it.
  </Card>

  <Card title="Fallback credit troubleshooting" icon="tool" href="https://platform.claude.com/docs/en/build-with-claude/fallback-credit/troubleshooting">
    Fixes for a missing token, a credit that didn’t apply, and each error that a retry can return.
  </Card>
</CardGroup>

## Reference

<CardGroup cols={2}>
  <Card title="Fallback credit redemption" icon="file" href="https://platform.claude.com/docs/en/build-with-claude/fallback-credit/redemption">
    When a refusal has a credit token, what a retry must match, and how each mode and platform handles it.
  </Card>
</CardGroup>

## Examples

<CardGroup cols={2}>
  <Card title="Recovering from a rejected fallback credit retry" icon="scales" href="https://platform.claude.com/docs/en/build-with-claude/refusals-and-fallback/examples/recovering-from-a-rejected-fallback-credit-retry">
    Step down through simpler retries when the API rejects a credit token, without running server tools twice.
  </Card>
</CardGroup>

## Related topics

<CardGroup cols={2}>
  <Card title="Prompt caching" icon="bolt" href="https://platform.claude.com/docs/en/build-with-claude/prompt-caching">
    Reuse the start of a prompt across requests, so that repeated content costs less and responses start sooner.
  </Card>
</CardGroup>

## Availability

Fallback credit is in beta on select models.

### API support

* **[Messages API](https://platform.claude.com/docs/en/build-with-claude/working-with-messages)**: Needed only when you write the retry yourself. Send the `fallback-credit-2026-07-01` beta header and put the refusal’s `fallback_credit_token` on the retry.
* **[Managed Agents](https://platform.claude.com/docs/en/managed-agents/overview)**: Not available.

#### Claude API, [Claude Models on Google Cloud (Anthropic managed)](https://platform.claude.com/docs/en/build-with-claude/claude-models-on-google-cloud/anthropic-managed), [Microsoft Foundry (hosted on Anthropic)](https://platform.claude.com/docs/en/build-with-claude/claude-in-microsoft-foundry)

| API | Status | Models |
| ----- | ----- | ----- |
| [Messages API](https://platform.claude.com/docs/en/build-with-claude/working-with-messages) | Beta | [Claude Fable 5.2](https://platform.claude.com/docs/en/models/fable-5-2/overview), [Claude Mythos 5.2](https://platform.claude.com/docs/en/models/mythos-5-2/overview), [Claude Fable 5.1](https://platform.claude.com/docs/en/models/fable-5-1/overview), [Claude Mythos 5.1](https://platform.claude.com/docs/en/models/mythos-5-1/overview), [Claude Fable 5](https://platform.claude.com/docs/en/models/fable-5/overview), [Claude Opus 5.6](https://platform.claude.com/docs/en/models/opus-5-6/overview), [Claude Opus 5.5](https://platform.claude.com/docs/en/models/opus-5-5/overview), [Claude Opus 5](https://platform.claude.com/docs/en/models/opus-5/overview), [Claude Sonnet 5.6](https://platform.claude.com/docs/en/models/sonnet-5-6/overview), [Claude Sonnet 5.5](https://platform.claude.com/docs/en/models/sonnet-5-5/overview) |

#### [Amazon Bedrock](https://platform.claude.com/docs/en/build-with-claude/claude-in-amazon-bedrock)

| API | Status | Models |
| ----- | ----- | ----- |
| [Messages API](https://platform.claude.com/docs/en/build-with-claude/working-with-messages) | Beta<sup>1</sup> | Claude Fable 5.1, Claude Mythos 5.1, Claude Fable 5, Claude Opus 5.5, Claude Opus 5, Claude Sonnet 5.5 |

1. On Claude Models on Google Cloud (Google managed) and Amazon Bedrock, the token is bound to your caller identity (there are no workspaces).

#### [Amazon Bedrock (bedrock-runtime)](https://platform.claude.com/docs/en/build-with-claude/claude-on-amazon-bedrock-legacy)

| API | Status | Models |
| ----- | ----- | ----- |
| [Messages API](https://platform.claude.com/docs/en/build-with-claude/working-with-messages) | Beta<sup>1</sup> | Claude Fable 5.2, Claude Opus 5.6, Claude Sonnet 5.6 |

1. On Claude Models on Google Cloud (Google managed) and Amazon Bedrock, the token is bound to your caller identity (there are no workspaces).

#### [Claude Platform on AWS](https://platform.claude.com/docs/en/build-with-claude/claude-platform-on-aws)

| API | Status | Models |
| ----- | ----- | ----- |
| [Messages API](https://platform.claude.com/docs/en/build-with-claude/working-with-messages) | Beta | Claude Fable 5.2, Claude Fable 5.1, Claude Fable 5, Claude Opus 5.6, Claude Opus 5.5, Claude Opus 5, Claude Sonnet 5.6, Claude Sonnet 5.5 |

#### [Claude Models on Google Cloud (Google managed)](https://platform.claude.com/docs/en/build-with-claude/claude-models-on-google-cloud/google-managed)

| API | Status | Models |
| ----- | ----- | ----- |
| [Messages API](https://platform.claude.com/docs/en/build-with-claude/working-with-messages) | Beta<sup>1</sup> | Claude Fable 5.2, Claude Mythos 5.2, Claude Fable 5.1, Claude Mythos 5.1, Claude Fable 5, Claude Opus 5.6, Claude Opus 5.5, Claude Opus 5, Claude Sonnet 5.6, Claude Sonnet 5.5 |

1. On Claude Models on Google Cloud (Google managed) and Amazon Bedrock, the token is bound to your caller identity (there are no workspaces).

#### [Microsoft Foundry (hosted on Azure)](https://platform.claude.com/docs/en/build-with-claude/claude-in-microsoft-foundry)

| API | Status | Models |
| ----- | ----- | ----- |
| [Messages API](https://platform.claude.com/docs/en/build-with-claude/working-with-messages) | Beta | Claude Opus 5.5, Claude Opus 5, Claude Sonnet 5.6, Claude Sonnet 5.5 |

### Required beta headers

[Beta headers overview](https://platform.claude.com/docs/en/api/beta-headers)

Beta headers allow you to access experimental features and new model capabilities before they become part of the standard API.

| Header | Cloud platforms |
| ----- | ----- |
| `fallback-credit-2026-07-01` or `server-side-fallback-2026-07-01` or `fallback-credit-2026-06-01` or `server-side-fallback-2026-06-01` | Claude API, Claude Platform on AWS, Claude Models on Google Cloud (Anthropic managed), [Microsoft Foundry](https://platform.claude.com/docs/en/build-with-claude/claude-in-microsoft-foundry) |
| `fallback-credit-2026-07-01` or `fallback-credit-2026-06-01` | Amazon Bedrock, Amazon Bedrock (bedrock-runtime), Claude Models on Google Cloud (Google managed) |
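
If one codebase targets several platforms, you can encode this table and check a request’s betas against it. In this minimal sketch, the `enables_fallback_credit` helper is hypothetical and the platform keys are the display names from the table, not API identifiers.

```python Python
FALLBACK_CREDIT = {"fallback-credit-2026-07-01", "fallback-credit-2026-06-01"}
SERVER_SIDE = {"server-side-fallback-2026-07-01", "server-side-fallback-2026-06-01"}

# Keys are display names from the table, used here for illustration only.
ACCEPTED_BETAS = {
    "Claude API": FALLBACK_CREDIT | SERVER_SIDE,
    "Claude Platform on AWS": FALLBACK_CREDIT | SERVER_SIDE,
    "Claude Models on Google Cloud (Anthropic managed)": FALLBACK_CREDIT | SERVER_SIDE,
    "Microsoft Foundry": FALLBACK_CREDIT | SERVER_SIDE,
    "Amazon Bedrock": FALLBACK_CREDIT,
    "Amazon Bedrock (bedrock-runtime)": FALLBACK_CREDIT,
    "Claude Models on Google Cloud (Google managed)": FALLBACK_CREDIT,
}


def enables_fallback_credit(platform: str, betas: list[str]) -> bool:
    """Hypothetical helper: True if any beta in the list qualifies on the platform."""
    return not ACCEPTED_BETAS[platform].isdisjoint(betas)


betas = ["server-side-fallback-2026-07-01"]
print(enables_fallback_credit("Amazon Bedrock", betas))  # False
```

Both `fallback-credit` headers appear in every row of the table, so either one works across all of these platforms.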