---
title: Resumable Messages
url: https://platform.claude.com/docs/en/build-with-claude/resumption
description: Continue a long response from where it stopped, with a resumption token.
featureMetadata:
  status: beta
  betaHeader: resumption-2026-10-08
  supportedModels:
    - claude-fable-5-2
    - claude-mythos-5-2
    - claude-fable-5-1
    - claude-mythos-5-1
    - claude-fable-5
    - claude-mythos-5
    - claude-opus-5-6
    - claude-opus-5-5
    - claude-opus-5
    - claude-sonnet-5-6
    - claude-sonnet-5-5
    - claude-sonnet-5
    - claude-haiku-5-5
    - claude-opus-4-8
  supportedPlatforms:
    Claude API: beta
    Amazon Bedrock:
      availability: beta
      note: Not available in AWS GovCloud.
    Amazon Bedrock (bedrock-runtime):
      availability: beta
      note: Through InvokeModel only (not Converse). Not available in AWS GovCloud.
    Claude Platform on AWS: beta
    Claude Models on Google Cloud (Anthropic managed): beta
    Claude Models on Google Cloud (Google managed): beta
    Microsoft Foundry: beta
---

Suppose you ask Claude for a 20,000-word guide, and the response reaches its length limit in the middle of a sentence. You want the rest of that guide, not a new one. Resumable Messages let one assistant turn span several requests. A long response can pause and finish in a later request, so Claude continues its work instead of starting again.

Resumable Messages are a beta feature, provided under your agreement with Anthropic, such as the [Commercial Terms of Service](https://www.anthropic.com/legal/commercial-terms), and the Beta Services section of the [Service Specific Terms](https://www.anthropic.com/legal/service-specific-terms).

## When to use Resumable Messages

Use Resumable Messages when you:

* Need more output in a turn than one request allows
* Need more time for a turn than one request allows
* Have long responses that stop in the middle of a sentence or a tool call

Resumable Messages are intended for long responses, and a short response might not get a resumption token. In that case, follow [The response has no token](https://platform.claude.com/docs/en/build-with-claude/resumption-troubleshooting#the-response-has-no-token) in Resumable Messages troubleshooting.

## How Resumable Messages work

When a response stops at `max_tokens`, at the [server timeout](https://platform.claude.com/docs/en/build-with-claude/resumption-requests#server-timeout), or with `pause_turn`, the API can pause the turn and return a resumption token. The client can send the complete blocks back with the token, and Claude continues from where it stopped.

![A turn pauses with a resumption token, and a second request continues it from where it stopped.](https://platform.claude.com/docs/images/resumable-messages-flow.svg)

The diagram shows this sequence between your application and the Claude API:

1. Your application sends a request that enables Resumable Messages: the `anthropic-beta` header `resumption-2026-10-08`, a user message, and `resumption` of type `enabled`.
2. The API pauses the turn and returns a resumption token. In this example, `content` holds a complete `thinking` block, and `incomplete_content` holds an `incomplete_text` item that you don’t send back. The `stop_reason` is `max_tokens`. The field `stop_details.resumption` has the type `available` and the token, which stands for the incomplete block.
3. Your application sends the same request with the complete blocks in an `assistant` message and the token in `resumption`.
4. Claude continues from where it stopped, and the `text` block arrives whole, with the output from before the pause and the new output. The `stop_reason` `end_turn` means that the turn is finished. If the turn pauses again, your application adds the new blocks and sends the new token, repeating steps 3 and 4.

The result is one assistant turn from two requests: the `thinking` block from response 1 and the `text` block from response 2.

The API replays incomplete blocks when you resume, so you don’t send them back. A resuming request can pause too: a turn can take several resuming requests when the output is large compared to `max_tokens` or the server timeout.
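A minimal sketch of how two responses add up to one turn, using plain dictionaries instead of API calls. The helper names (`assemble_turn`, `unseen_text`) and the sample text are hypothetical, and the sketch assumes that a replayed `text` block starts with the partial text from before the pause.

```python
def assemble_turn(responses):
    """Hypothetical helper: join the complete blocks of each response, in order."""
    # incomplete_content is never read here, because the API replays that block.
    return [block for response in responses for block in response["content"]]


def unseen_text(whole_text, already_shown):
    """Hypothetical helper: return the text that a reader hasn't seen yet."""
    # Assumption: the replayed block begins with the partial text.
    return whole_text.removeprefix(already_shown)


# Sample data for illustration only.
paused = {
    "content": [{"type": "thinking", "thinking": "", "signature": "sig"}],
    "incomplete_content": [{"type": "incomplete_text", "text": "An ind"}],
    "stop_reason": "max_tokens",
}
resumed = {
    "content": [{"type": "text", "text": "An index speeds up lookups."}],
    "stop_reason": "end_turn",
}

turn = assemble_turn([paused, resumed])
print([block["type"] for block in turn])  # ['thinking', 'text']

shown = paused["incomplete_content"][0]["text"]
print(unseen_text(turn[1]["text"], shown))  # ex speeds up lookups.
```

Appending the `incomplete_text` item to the turn would duplicate “An ind”, because the resumed `text` block already contains it.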

## Resume automatically

The SDK can resume for you. When you create the client, pass the helper for your language, with a limit on the resuming requests of each turn:

* **Python, PHP, and Ruby:** `BetaAutoResumeMiddleware`
* **TypeScript:** `betaAutoResumeMiddleware()`
* **C#:** `BetaAutoResumeHandler`
* **Go:** `betaresumption.WithResumes()`
* **Java:** `BetaAutoResumeInterceptor`
* **Rust:** `beta_max_resumes()`

For requests through `client.beta.messages` (C# and Go: `client.Beta.Messages`; Java and Rust: `client.beta().messages()`; PHP: `$client->beta->messages`), the SDK enables Resumable Messages, sends the beta header, and returns the output of all the requests as one response. The stream of that response doesn’t repeat the output from before a pause. The API bills each of those requests. The points to check in [Resume a turn](https://platform.claude.com/docs/en/build-with-claude/resumption#resume-a-turn) apply too, and [SDK helpers](https://platform.claude.com/docs/en/build-with-claude/resumption-special-cases#sdk-helpers) lists the rules.

<CodeGroup exclude="shell:cURL, shell:CLI">
  ```python Python
  from anthropic import Anthropic, BetaAutoResumeMiddleware

  client = Anthropic(middleware=[BetaAutoResumeMiddleware(max_resumes=3)])

  with client.beta.messages.stream(
      model="claude-opus-5-6",
      max_tokens=32768,
      messages=[{"role": "user", "content": "Write a 20,000-word guide to SQL indexes."}],
  ) as stream:
      response = stream.get_final_message()

  print(response.stop_details)
  ```

  ```typescript TypeScript
  import { betaAutoResumeMiddleware } from "@anthropic-ai/sdk";

  const client = new Anthropic({
    middleware: [betaAutoResumeMiddleware({ maxResumes: 3 })]
  });

  const stream = client.beta.messages.stream({
    model: "claude-opus-5-6",
    max_tokens: 32768,
    messages: [{ role: "user", content: "Write a 20,000-word guide to SQL indexes." }]
  });

  const response = await stream.finalMessage();
  console.log(response.stop_details);
  ```

  ```csharp C#
  using Anthropic;
  using Anthropic.Helpers;
  using Anthropic.Models.Beta.Messages;
  using Model = Anthropic.Models.Messages.Model;

  AnthropicClient client = new() { Handlers = [new BetaAutoResumeHandler(maxResumes: 3)] };

  var stream = client.Beta.Messages.CreateStreaming(
      new MessageCreateParams
      {
          Model = Model.ClaudeOpus5_6,
          MaxTokens = 32768,
          Messages =
          [
              new BetaUserMessageParam { Content = "Write a 20,000-word guide to SQL indexes." },
          ],
      }
  );

  var response = await stream.Aggregate();
  Console.WriteLine(response.StopDetails);
  ```

  ```go Go
  package main

  import (
  	"context"
  	"fmt"
  	"log"

  	"github.com/anthropics/anthropic-sdk-go/v2"
  	"github.com/anthropics/anthropic-sdk-go/v2/lib/betaresumption"
  )

  func main() {
  	client := anthropic.NewClient(betaresumption.WithResumes(3))
  	ctx := context.Background()

  	stream := client.Beta.Messages.NewStreaming(ctx, anthropic.BetaMessageNewParams{
  		Model:     anthropic.ModelClaudeOpus5_6,
  		MaxTokens: 32768,
  		Messages: []anthropic.BetaMessageParam{
  			anthropic.NewBetaUserMessage(anthropic.NewBetaTextBlock("Write a 20,000-word guide to SQL indexes.")),
  		},
  	})

  	response := anthropic.BetaMessage{}
  	for stream.Next() {
  		if err := response.Accumulate(stream.Current()); err != nil {
  			log.Fatal(err)
  		}
  	}
  	if err := stream.Err(); err != nil {
  		log.Fatal(err)
  	}

  	fmt.Println(response.StopDetails.RawJSON())
  }
  ```

  ```java Java
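  import com.anthropic.client.okhttp.AnthropicOkHttpClient;
  import com.anthropic.helpers.BetaAutoResumeInterceptor;
  import com.anthropic.helpers.BetaMessageAccumulator;
  import com.anthropic.models.beta.messages.MessageCreateParams;
  import com.anthropic.models.messages.Model;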

  void main() {
      var client = AnthropicOkHttpClient.builder()
          .fromEnv()
          .addInterceptor(BetaAutoResumeInterceptor.builder().maxResumes(3).build())
          .build();

      var request = MessageCreateParams.builder()
          .model(Model.CLAUDE_OPUS_5_6)
          .maxTokens(32768)
          .addUserMessage("Write a 20,000-word guide to SQL indexes.")
          .build();

      var accumulator = BetaMessageAccumulator.create();
      try (var stream = client.beta().messages().createStreaming(request)) {
          stream.stream().forEach(accumulator::accumulate);
      }

      accumulator.message().stopDetails().ifPresent(IO::println);
  }
  ```

  ```php PHP
  use Anthropic\Client;
  use Anthropic\Lib\Middleware\BetaAutoResumeMiddleware;
  use Anthropic\Lib\Streaming\MessageAccumulator;
  use Anthropic\Messages\Model;

  $client = new Client(
      requestOptions: ['middleware' => [new BetaAutoResumeMiddleware(maxResumes: 3)]],
  );

  $stream = $client->beta->messages->createStream(
      maxTokens: 32768,
      messages: [['role' => 'user', 'content' => 'Write a 20,000-word guide to SQL indexes.']],
      model: Model::CLAUDE_OPUS_5_6,
  );

  $accumulator = MessageAccumulator::forBetaMessages();
  foreach ($stream as $event) {
      $accumulator->accumulate($event);
  }

  echo json_encode($accumulator->message()->stopDetails), PHP_EOL;
  ```

  ```ruby Ruby
  require "anthropic"

  client = Anthropic::Client.new(
    middleware: [Anthropic::BetaAutoResumeMiddleware.new(max_resumes: 3)]
  )

  response = client.beta.messages.stream(
    model: Anthropic::Model::CLAUDE_OPUS_5_6,
    max_tokens: 32768,
    messages: [{ role: "user", content: "Write a 20,000-word guide to SQL indexes." }]
  ).accumulated_message

  puts response.stop_details
  ```

  ```rust Rust
  use anthropic::types::beta::messages::{BetaMessageParam, MessageCreateParams};
  use anthropic::types::messages::Model;

  let client = anthropic::ClientBuilder::from_env()
      .beta_max_resumes(3)
      .build()?;

  let question = BetaMessageParam::user("Write a 20,000-word guide to SQL indexes.");
  let params = MessageCreateParams::builder()
      .model(Model::ClaudeOpus5_6)
      .max_tokens(32_768)
      .add_message(question)
      .build();

  let call = client.beta().messages().create_stream(params);
  let response = call.accumulate().await?.final_message().await?;
  println!("{:?}", response.stop_details);
  ```
</CodeGroup>

The response can still be unfinished if the turn reaches your limit on resuming requests or stops without a token. Check it as [Handle the last response](https://platform.claude.com/docs/en/build-with-claude/resumption#handle-the-last-response) describes.
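One way to make that check, as a minimal sketch over a response held as a dictionary. The function `turn_state` and its three labels are hypothetical, and the `max_tokens`, `server_timeout`, and `pause_turn` stop types are the ones that can pause a turn.

```python
# The stop_details types that can pause a turn.
PAUSING_TYPES = {"max_tokens", "server_timeout", "pause_turn"}


def turn_state(response):
    """Hypothetical helper: label the last response of a turn."""
    details = response.get("stop_details") or {}
    if details.get("type") not in PAUSING_TYPES:
        # The turn didn't pause. Read stop_reason to learn why it ended.
        return "ended"
    resumption = details.get("resumption") or {}
    if resumption.get("type") == "available":
        # The output is unfinished, and a token can continue it.
        return "resumable"
    # The output is unfinished, and there is no token to send back.
    return "unfinished"


# Sample data for illustration only.
last = {
    "stop_reason": "max_tokens",
    "stop_details": {
        "type": "max_tokens",
        "resumption": {"type": "available", "token": "sample-token"},
    },
}
print(turn_state(last))  # resumable
```

The sketch treats any resumption type other than `available` as having no token, so it doesn’t depend on the names of the other types.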

## Resume a turn

To resume a turn yourself, send a request that enables Resumable Messages, then send back the token of each paused response until the turn ends. Check these points first, even if the SDK resumes for you:

* **Credentials:** On the Claude API, sign in with the CLI, as [Interactive sign-in](https://platform.claude.com/docs/en/cli-sdks-libraries/cli/authentication#interactive-login) describes. The requests on this page [take their access token from that sign-in](https://platform.claude.com/docs/en/cli-sdks-libraries/cli/scripting#authenticate-curl-requests-with-cli-credentials). [Authentication](https://platform.claude.com/docs/en/manage-claude/authentication) lists other credentials.
* **Cloud platforms:** On a cloud platform, use that platform’s credentials, and read [Cloud platforms](https://platform.claude.com/docs/en/build-with-claude/resumption-requests#cloud-platforms) first. Some of the rules in that section help you avoid a lost token or a higher cost.
* **SDK:** The SDK can [resume automatically](https://platform.claude.com/docs/en/build-with-claude/resumption#resume-automatically). If you use the SDK, read [SDK helpers](https://platform.claude.com/docs/en/build-with-claude/resumption-special-cases#sdk-helpers) first.
* **Client timeout:** If your client limits the time of a whole request, set that timeout to the [server timeout](https://platform.claude.com/docs/en/build-with-claude/resumption-requests#server-timeout) or higher, so that it waits for the response.
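The client timeout point can be sketched with `asyncio.wait_for`, which limits the time of a whole awaited call. The helper names and the 30-second margin are hypothetical placeholders. The server timeout is 60 minutes by default.

```python
import asyncio

# Hypothetical margin for network delay after the server pauses the turn.
MARGIN_SECONDS = 30.0


def whole_request_timeout(configured, server_timeout):
    """Hypothetical helper: never give up before the server can pause the turn."""
    return max(configured, server_timeout + MARGIN_SECONDS)


async def send_with_deadline(send, configured, server_timeout):
    """Await send(), and cancel it only after the adjusted deadline."""
    timeout = whole_request_timeout(configured, server_timeout)
    return await asyncio.wait_for(send(), timeout=timeout)


async def fake_send():
    """Stand-in for a streaming request to the API."""
    await asyncio.sleep(0.01)
    return {"stop_reason": "end_turn"}


# 3600.0 seconds is the default server timeout of 60 minutes.
result = asyncio.run(send_with_deadline(fake_send, 60.0, server_timeout=3600.0))
print(result["stop_reason"])  # end_turn
```

A client that gives up earlier than the server never receives the paused response, so it has no token to send back.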

### Send the first request

Send the `resumption-2026-10-08` [beta header](https://platform.claude.com/docs/en/api/beta-headers) and `"resumption": {"type": "enabled"}`, with no token. Stream each request, as you do other [long requests](https://platform.claude.com/docs/en/api/errors#long-requests). Build each response from its [stream events](https://platform.claude.com/docs/en/build-with-claude/resumption-responses#stream-events), and leave a block out of `content` if it closes with `incomplete: true`. With the SDK, read the [final message](https://platform.claude.com/docs/en/build-with-claude/streaming#get-the-final-message-without-handling-events) instead. It has the same fields as a response without streaming.

<CodeGroup>
  ```bash cURL
  # The API returns the stream events. The token is in the message_delta event.
  curl https://api.anthropic.com/v1/messages \
    -H "Authorization: Bearer $(ant auth print-credentials --access-token)" \
    -H "anthropic-version: 2026-10-21" \
    -H "anthropic-beta: resumption-2026-10-08" \
    -H "content-type: application/json" \
    -d '{
      "model": "claude-opus-5-6",
      "max_tokens": 32768,
      "stream": true,
      "messages": [
        {"role": "user", "content": "Write a 20,000-word guide to SQL indexes."}
      ],
      "resumption": {"type": "enabled"}
    }'
  ```

  ```bash CLI
  # The CLI prints the stream events. The token is in the message_delta event.
  ant beta:messages create \
    --beta resumption-2026-10-08 \
    --stream \
    --model claude-opus-5-6 \
    --max-tokens 32768 \
    --message '{role: user, content: "Write a 20,000-word guide to SQL indexes."}' \
    --resumption '{type: enabled}'
  ```

  ```python Python
  import anthropic

  client = anthropic.Anthropic()

  with client.beta.messages.stream(
      model="claude-opus-5-6",
      max_tokens=32768,
      messages=[{"role": "user", "content": "Write a 20,000-word guide to SQL indexes."}],
      resumption={"type": "enabled"},
      betas=["resumption-2026-10-08"],
  ) as stream:
      response = stream.get_final_message()

  print(response.stop_details)
  ```

  ```typescript TypeScript
  import Anthropic from "@anthropic-ai/sdk";

  const client = new Anthropic();

  const stream = client.beta.messages.stream({
    model: "claude-opus-5-6",
    max_tokens: 32768,
    messages: [{ role: "user", content: "Write a 20,000-word guide to SQL indexes." }],
    resumption: { type: "enabled" },
    betas: ["resumption-2026-10-08"]
  });

  const response = await stream.finalMessage();
  console.log(response.stop_details);
  ```

  ```csharp C#
  using Anthropic;
  using Anthropic.Models.Beta;
  using Anthropic.Models.Beta.Messages;
  using Model = Anthropic.Models.Messages.Model;

  AnthropicClient client = new();

  var stream = client.Beta.Messages.CreateStreaming(
      new MessageCreateParams
      {
          Model = Model.ClaudeOpus5_6,
          MaxTokens = 32768,
          Messages =
          [
              new BetaUserMessageParam { Content = "Write a 20,000-word guide to SQL indexes." },
          ],
          Resumption = new BetaResumptionEnabled(),
          Betas = [AnthropicBeta.Resumption2026_10_08],
      }
  );

  var response = await stream.Aggregate();
  Console.WriteLine(response.StopDetails);
  ```

  ```go Go
  package main

  import (
  	"context"
  	"fmt"
  	"log"

  	"github.com/anthropics/anthropic-sdk-go/v2"
  )

  func main() {
  	client := anthropic.NewClient()
  	ctx := context.Background()

  	stream := client.Beta.Messages.NewStreaming(ctx, anthropic.BetaMessageNewParams{
  		Model:     anthropic.ModelClaudeOpus5_6,
  		MaxTokens: 32768,
  		Messages: []anthropic.BetaMessageParam{
  			anthropic.NewBetaUserMessage(anthropic.NewBetaTextBlock("Write a 20,000-word guide to SQL indexes.")),
  		},
  		Resumption: anthropic.BetaResumptionParamUnion{
  			OfEnabled: &anthropic.BetaResumptionEnabledParam{},
  		},
  		Betas: []anthropic.AnthropicBeta{anthropic.AnthropicBetaResumption2026_10_08},
  	})

  	response := anthropic.BetaMessage{}
  	for stream.Next() {
  		if err := response.Accumulate(stream.Current()); err != nil {
  			log.Fatal(err)
  		}
  	}
  	if err := stream.Err(); err != nil {
  		log.Fatal(err)
  	}

  	fmt.Println(response.StopDetails.RawJSON())
  }
  ```

  ```java Java
  import com.anthropic.client.okhttp.AnthropicOkHttpClient;
  import com.anthropic.helpers.BetaMessageAccumulator;
  import com.anthropic.models.beta.AnthropicBeta;
  import com.anthropic.models.beta.messages.BetaResumptionEnabled;
  import com.anthropic.models.beta.messages.MessageCreateParams;
  import com.anthropic.models.messages.Model;

  void main() {
      var client = AnthropicOkHttpClient.fromEnv();

      var request = MessageCreateParams.builder()
          .model(Model.CLAUDE_OPUS_5_6)
          .maxTokens(32768)
          .addUserMessage("Write a 20,000-word guide to SQL indexes.")
          .resumption(BetaResumptionEnabled.builder().build())
          .addBeta(AnthropicBeta.RESUMPTION_2026_10_08)
          .build();

      var accumulator = BetaMessageAccumulator.create();
      try (var stream = client.beta().messages().createStreaming(request)) {
          stream.stream().forEach(accumulator::accumulate);
      }

      accumulator.message().stopDetails().ifPresent(IO::println);
  }
  ```

  ```php PHP
  use Anthropic\Beta\AnthropicBeta;
  use Anthropic\Beta\Messages\BetaResumptionEnabled;
  use Anthropic\Client;
  use Anthropic\Lib\Streaming\MessageAccumulator;
  use Anthropic\Messages\Model;

  $client = new Client();

  $stream = $client->beta->messages->createStream(
      maxTokens: 32768,
      messages: [['role' => 'user', 'content' => 'Write a 20,000-word guide to SQL indexes.']],
      model: Model::CLAUDE_OPUS_5_6,
      resumption: BetaResumptionEnabled::with(),
      betas: [AnthropicBeta::RESUMPTION_2026_10_08],
  );

  $accumulator = MessageAccumulator::forBetaMessages();
  foreach ($stream as $event) {
      $accumulator->accumulate($event);
  }

  echo json_encode($accumulator->message()->stopDetails), PHP_EOL;
  ```

  ```ruby Ruby
  require "anthropic"

  client = Anthropic::Client.new

  response = client.beta.messages.stream(
    model: Anthropic::Model::CLAUDE_OPUS_5_6,
    max_tokens: 32768,
    messages: [{ role: "user", content: "Write a 20,000-word guide to SQL indexes." }],
    resumption: { type: :enabled },
    betas: [Anthropic::AnthropicBeta::RESUMPTION_2026_10_08]
  ).accumulated_message

  puts response.stop_details
  ```

  ```rust Rust
  use anthropic::types::beta::AnthropicBeta;
  use anthropic::types::beta::messages::{
      BetaMessageParam, BetaResumptionParam, MessageCreateParams,
  };
  use anthropic::types::messages::Model;

  let client = anthropic::Client::from_env()?;

  let question = BetaMessageParam::user("Write a 20,000-word guide to SQL indexes.");
  let params = MessageCreateParams::builder()
      .model(Model::ClaudeOpus5_6)
      .max_tokens(32_768)
      .add_message(question)
      .resumption(BetaResumptionParam::enabled())
      .add_beta(AnthropicBeta::Resumption2026_10_08)
      .build();

  let call = client.beta().messages().create_stream(params);
  let response = call.accumulate().await?.final_message().await?;
  println!("{:?}", response.stop_details);
  ```
</CodeGroup>

In this example, the response completes a [`thinking` block](https://platform.claude.com/docs/en/build-with-claude/thinking), then reaches `max_tokens` inside a `text` block. Without streaming, the response looks like this:

```json Paused response
{
  "id": "msg_01XFDUDYJgAACzvnptvVoYEL",
  "type": "message",
  "role": "assistant",
  "content": [{ "type": "thinking", "thinking": "", "signature": "EqQBCgIYAhIM..." }],
  "incomplete_content": [{ "type": "incomplete_text", "text": "An ind", "citations": null }],
  "stop_reason": "max_tokens",
  "stop_details": {
    "type": "max_tokens",
    "resumption": { "type": "available", "token": "Er0BCkYIBxgC..." }
  }
}
```

`content` holds the complete blocks, and `stop_details.resumption` holds the token. `incomplete_content` is for information only, so don’t send its items back in `messages`. [Response fields](https://platform.claude.com/docs/en/build-with-claude/resumption-responses#response-fields) describes each field.
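If you read the stream without an SDK, you build these fields from the events yourself. This is a minimal sketch over events that are already parsed into dictionaries. The function `build_response` is hypothetical. It assumes that `incomplete: true` arrives on the `content_block_stop` event and that `stop_details` sits inside the `delta` of `message_delta`, so confirm both against the stream events reference. It doesn’t handle citations or error events.

```python
import json


def build_response(events):
    """Hypothetical helper: fold stream events into the fields needed to resume."""
    open_blocks, json_parts, content = {}, {}, []
    stop_reason = stop_details = None
    for event in events:
        kind, index = event["type"], event.get("index")
        if kind == "content_block_start":
            open_blocks[index] = dict(event["content_block"])
        elif kind == "content_block_delta":
            block, delta = open_blocks[index], event["delta"]
            if delta["type"] == "text_delta":
                block["text"] += delta["text"]
            elif delta["type"] == "thinking_delta":
                block["thinking"] += delta["thinking"]
            elif delta["type"] == "signature_delta":
                block["signature"] = delta["signature"]
            elif delta["type"] == "input_json_delta":
                json_parts.setdefault(index, []).append(delta["partial_json"])
        elif kind == "content_block_stop":
            block = open_blocks.pop(index)
            raw_input = "".join(json_parts.pop(index, []))
            # Assumption: the incomplete flag is on this event.
            if event.get("incomplete"):
                continue  # Leave the block out of content.
            if raw_input:
                block["input"] = json.loads(raw_input)
            content.append(block)
        elif kind == "message_delta":
            stop_reason = event["delta"].get("stop_reason")
            # Assumption: stop_details is a field of the delta.
            stop_details = event["delta"].get("stop_details")
    return {"content": content, "stop_reason": stop_reason, "stop_details": stop_details}


# Sample events for illustration only.
events = [
    {"type": "content_block_start", "index": 0,
     "content_block": {"type": "thinking", "thinking": ""}},
    {"type": "content_block_delta", "index": 0,
     "delta": {"type": "signature_delta", "signature": "sig"}},
    {"type": "content_block_stop", "index": 0},
    {"type": "content_block_start", "index": 1,
     "content_block": {"type": "text", "text": ""}},
    {"type": "content_block_delta", "index": 1,
     "delta": {"type": "text_delta", "text": "An ind"}},
    {"type": "content_block_stop", "index": 1, "incomplete": True},
    {"type": "message_delta", "delta": {
        "stop_reason": "max_tokens",
        "stop_details": {
            "type": "max_tokens",
            "resumption": {"type": "available", "token": "sample-token"},
        },
    }},
]

response = build_response(events)
print([block["type"] for block in response["content"]])  # ['thinking']
print(response["stop_details"]["resumption"]["token"])  # sample-token
```

The sketch checks the flag before it parses tool input, because the input of an incomplete tool call might not be valid JSON yet.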

### Send the token back

The API bills each request that it serves, retries included, so [set a budget for the turn](https://platform.claude.com/docs/en/build-with-claude/resumption-pricing#controlling-spend). While `stop_details.resumption` has the type `available`, repeat these steps:

1. Add the response’s `content` to one `assistant` message at the end of `messages`. Use the same message for every response of the turn. If no block of the paused turn is complete, leave `messages` as it is. Send a complete `tool_use` block back without a `tool_result`, as [Client tools](https://platform.claude.com/docs/en/build-with-claude/resumption-special-cases#client-tools) describes.
2. Set `resumption.token` to the token of that response. If a response returned a `container`, [send the container ID](https://platform.claude.com/docs/en/build-with-claude/resumption-special-cases#server-tools) too.
3. Send the request again. Change only the [fields that can change](https://platform.claude.com/docs/en/build-with-claude/resumption-requests#fields-that-can-change).
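The three steps can be sketched as a loop with a limit on resuming requests. The names `run_turn`, `send`, and `max_resumes` are hypothetical, and `send` stands for any function that streams a request and returns the final message as a dictionary. The sketch assumes that the original `messages` end with a user message, and that a returned `container` has an `id` that goes back in the request’s `container` field.

```python
def resumption_token(response):
    """Return the token if the turn can resume, otherwise None."""
    details = response.get("stop_details") or {}
    resumption = details.get("resumption") or {}
    if resumption.get("type") == "available":
        return resumption["token"]
    return None


def run_turn(send, request, max_resumes):
    """Hypothetical helper: return the turn's blocks and its last response."""
    blocks, current, resumes = [], request, 0
    while True:
        response = send(current)
        blocks.extend(response["content"])
        token = resumption_token(response)
        if token is None or resumes >= max_resumes:
            return blocks, response

        current = dict(current)
        # Step 1: one assistant message holds the complete blocks of the turn.
        if blocks:
            assistant = {"role": "assistant", "content": list(blocks)}
            current["messages"] = request["messages"] + [assistant]
        # Step 2: use the newest token. The container shape is an assumption.
        current["resumption"] = {"type": "enabled", "token": token}
        if response.get("container"):
            current["container"] = response["container"]["id"]
        # Step 3: the next pass of the loop sends the request again.
        resumes += 1


def paused(content, token):
    """Build a sample paused response for the demo."""
    resumption = {"type": "available", "token": token}
    details = {"type": "max_tokens", "resumption": resumption}
    return {"content": content, "stop_reason": "max_tokens", "stop_details": details}


# Scripted replies for illustration only: two pauses, then the end of the turn.
replies = iter([
    paused([{"type": "thinking", "thinking": "", "signature": "sig"}], "token-1"),
    paused([], "token-2"),
    {"content": [{"type": "text", "text": "Done."}], "stop_reason": "end_turn"},
])
sent = []


def fake_send(request):
    """Stand-in for the API: record the request and return the next reply."""
    sent.append(request)
    return next(replies)


first_request = {
    "messages": [{"role": "user", "content": "Write a long guide."}],
    "resumption": {"type": "enabled"},
}
blocks, last = run_turn(fake_send, first_request, max_resumes=3)
print([block["type"] for block in blocks], last["stop_reason"])
# ['thinking', 'text'] end_turn
```

Rebuilding `messages` from the original request on each pass keeps a single `assistant` message at the end, however many times the turn pauses.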

If the request fails, see [Resumable Messages troubleshooting](https://platform.claude.com/docs/en/build-with-claude/resumption-troubleshooting). A retry can run server tools again.

The following example resumes the turn once. To resume again, add the new blocks to the same `assistant` message and use the new token. In the cURL and CLI examples, replace the sample blocks and token with those of your paused response:

<CodeGroup>
  ```bash cURL
  # The API returns the stream events. If the turn pauses again, the new token is in the message_delta event.
  curl https://api.anthropic.com/v1/messages \
    -H "Authorization: Bearer $(ant auth print-credentials --access-token)" \
    -H "anthropic-version: 2026-10-21" \
    -H "anthropic-beta: resumption-2026-10-08" \
    -H "content-type: application/json" \
    -d '{
      "model": "claude-opus-5-6",
      "max_tokens": 32768,
      "stream": true,
      "messages": [
        {"role": "user", "content": "Write a 20,000-word guide to SQL indexes."},
        {
          "role": "assistant",
          "content": [
            {"type": "thinking", "thinking": "", "signature": "EqQBCgIYAhIM..."}
          ]
        }
      ],
      "resumption": {"type": "enabled", "token": "Er0BCkYIBxgC..."}
    }'
  ```

  ```bash CLI
  # The CLI prints the stream events. If the turn pauses again, the new token is in the message_delta event.
  ant beta:messages create --beta resumption-2026-10-08 --stream <<'YAML'
  model: claude-opus-5-6
  max_tokens: 32768
  messages:
    - role: user
      content: Write a 20,000-word guide to SQL indexes.
    - role: assistant
      content:
        - type: thinking
          thinking: ""
          signature: EqQBCgIYAhIM...
  resumption:
    type: enabled
    token: Er0BCkYIBxgC...
  YAML
  ```

  ```python Python
  import anthropic
  from anthropic.types.beta import BetaMessageParam

  client = anthropic.Anthropic()

  messages: list[BetaMessageParam] = [
      {"role": "user", "content": "Write a 20,000-word guide to SQL indexes."}
  ]

  with client.beta.messages.stream(
      model="claude-opus-5-6",
      max_tokens=32768,
      messages=messages,
      resumption={"type": "enabled"},
      betas=["resumption-2026-10-08"],
  ) as stream:
      paused = stream.get_final_message()

  resumption = None
  if details := paused.stop_details:
      match details.type:
          case "max_tokens" | "server_timeout" | "pause_turn":
              resumption = details.resumption

  if resumption and resumption.type == "available":
      # Add the complete blocks, if any
      if paused.content:
          messages.append({"role": "assistant", "content": paused.content})

      # Send the same request with the token
      with client.beta.messages.stream(
          model="claude-opus-5-6",
          max_tokens=32768,
          messages=messages,
          resumption={"type": "enabled", "token": resumption.token},
          betas=["resumption-2026-10-08"],
      ) as stream:
          resumed = stream.get_final_message()
      print(resumed.stop_details)
  ```

  ```typescript TypeScript
  import Anthropic from "@anthropic-ai/sdk";

  const client = new Anthropic();

  const request: Anthropic.Beta.MessageCreateParams = {
    model: "claude-opus-5-6",
    max_tokens: 32768,
    messages: [{ role: "user", content: "Write a 20,000-word guide to SQL indexes." }],
    resumption: { type: "enabled" },
    betas: ["resumption-2026-10-08"]
  };

  const paused = await client.beta.messages.stream(request).finalMessage();

  let token: string | undefined;
  switch (paused.stop_details?.type) {
    case "max_tokens":
    case "server_timeout":
    case "pause_turn":
      if (paused.stop_details.resumption?.type === "available") {
        token = paused.stop_details.resumption.token;
      }
  }

  if (token) {
    // Add the complete blocks, if any
    if (paused.content.length > 0) {
      request.messages.push({ role: "assistant", content: paused.content });
    }

    // Send the same request with the token
    const resumed = await client.beta.messages
      .stream({ ...request, resumption: { type: "enabled", token } })
      .finalMessage();
    console.log(resumed.stop_details);
  }
  ```

  ```csharp C#
  using Anthropic;
  using Anthropic.Models.Beta;
  using Anthropic.Models.Beta.Messages;
  using Model = Anthropic.Models.Messages.Model;

  AnthropicClient client = new();

  var request = new MessageCreateParams
  {
      Model = Model.ClaudeOpus5_6,
      MaxTokens = 32768,
      Messages =
      [
          new BetaUserMessageParam { Content = "Write a 20,000-word guide to SQL indexes." },
      ],
      Resumption = new BetaResumptionEnabled(),
      Betas = [AnthropicBeta.Resumption2026_10_08],
  };

  var paused = await client.Beta.Messages.CreateStreaming(request).Aggregate();

  var resumption = paused.StopDetails?.Value switch
  {
      BetaMaxTokensStopDetails details => details.Resumption,
      BetaServerTimeoutStopDetails details => details.Resumption,
      BetaPauseStopDetails details => details.Resumption,
      _ => null,
  };

  if (resumption?.Value is BetaResumptionAvailable available)
  {
      // Add the complete blocks, if any
      List<BetaMessageParam> messages = [.. request.Messages];
      if (paused.Content.Count > 0)
      {
          messages.Add(
              new BetaAssistantMessageParam
              {
                  Content = paused.Content
                      .Select(block => new BetaContentBlockParam(block.Json))
                      .ToList(),
              }
          );
      }

      // Send the same request with the token
      var stream = client.Beta.Messages.CreateStreaming(
          request with
          {
              Messages = messages,
              Resumption = new BetaResumptionEnabled { Token = available.Token },
          }
      );
      var resumed = await stream.Aggregate();
      Console.WriteLine(resumed.StopDetails);
  }
  ```

  ```go Go
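  package main

  import (
  	"context"
  	"fmt"
  	"log"

  	"github.com/anthropics/anthropic-sdk-go/v2"
  )

  // streamMessage streams one request and returns the accumulated message.
  func streamMessage(ctx context.Context, client anthropic.Client, request anthropic.BetaMessageNewParams) anthropic.BetaMessage {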
  	stream := client.Beta.Messages.NewStreaming(ctx, request)
  	message := anthropic.BetaMessage{}
  	for stream.Next() {
  		if err := message.Accumulate(stream.Current()); err != nil {
  			log.Fatal(err)
  		}
  	}
  	if err := stream.Err(); err != nil {
  		log.Fatal(err)
  	}
  	return message
  }

  func main() {
  	client := anthropic.NewClient()
  	ctx := context.Background()

  	request := anthropic.BetaMessageNewParams{
  		Model:     anthropic.ModelClaudeOpus5_6,
  		MaxTokens: 32768,
  		Messages: []anthropic.BetaMessageParam{
  			anthropic.NewBetaUserMessage(anthropic.NewBetaTextBlock("Write a 20,000-word guide to SQL indexes.")),
  		},
  		Resumption: anthropic.BetaResumptionParamUnion{
  			OfEnabled: &anthropic.BetaResumptionEnabledParam{},
  		},
  		Betas: []anthropic.AnthropicBeta{anthropic.AnthropicBetaResumption2026_10_08},
  	}

  	paused := streamMessage(ctx, client, request)

  	var resumption anthropic.BetaStopDetailsResumptionUnion
  	switch details := paused.StopDetails.AsAny().(type) {
  	case anthropic.BetaMaxTokensStopDetails:
  		resumption = details.Resumption
  	case anthropic.BetaServerTimeoutStopDetails:
  		resumption = details.Resumption
  	case anthropic.BetaPauseStopDetails:
  		resumption = details.Resumption
  	}

  	if available, ok := resumption.AsAny().(anthropic.BetaResumptionAvailable); ok {
  		// Add the complete blocks, if any
  		if len(paused.Content) > 0 {
  			request.Messages = append(request.Messages, paused.ToParam())
  		}

  		// Send the same request with the token
  		request.Resumption.OfEnabled.Token = anthropic.String(available.Token)
  		resumed := streamMessage(ctx, client, request)
  		fmt.Println(resumed.StopDetails.RawJSON())
  	}
  }
  ```

  ```java Java
  import com.anthropic.client.AnthropicClient;
  import com.anthropic.client.okhttp.AnthropicOkHttpClient;
  import com.anthropic.helpers.BetaMessageAccumulator;
  import com.anthropic.models.beta.AnthropicBeta;
  import com.anthropic.models.beta.messages.BetaMessage;
  import com.anthropic.models.beta.messages.BetaResumptionEnabled;
  import com.anthropic.models.beta.messages.BetaStopDetailsResumption;
  import com.anthropic.models.beta.messages.MessageCreateParams;
  import com.anthropic.models.messages.Model;

  BetaMessage streamMessage(AnthropicClient client, MessageCreateParams request) {
      var accumulator = BetaMessageAccumulator.create();
      try (var stream = client.beta().messages().createStreaming(request)) {
          stream.stream().forEach(accumulator::accumulate);
      }
      return accumulator.message();
  }

  void main() {
      var client = AnthropicOkHttpClient.fromEnv();

      var request = MessageCreateParams.builder()
          .model(Model.CLAUDE_OPUS_5_6)
          .maxTokens(32768)
          .addUserMessage("Write a 20,000-word guide to SQL indexes.")
          .resumption(BetaResumptionEnabled.builder().build())
          .addBeta(AnthropicBeta.RESUMPTION_2026_10_08)
          .build();

      var paused = streamMessage(client, request);

      paused.stopDetails()
          .map(details -> switch (details.type().value()) {
              case MAX_TOKENS -> details.asMaxTokens().resumption();
              case SERVER_TIMEOUT -> details.asServerTimeout().resumption();
              case PAUSE_TURN -> details.asPauseTurn().resumption();
              default -> null;
          })
          .flatMap(BetaStopDetailsResumption::available)
          .ifPresent(available -> {
              // Add the complete blocks, if any
              var resumingRequest = request.toBuilder();
              if (!paused.content().isEmpty()) {
                  resumingRequest.addMessage(paused);
              }

              // Send the same request with the token
              resumingRequest.resumption(BetaResumptionEnabled.builder()
                  .token(available.token())
                  .build());
              var resumed = streamMessage(client, resumingRequest.build());
              resumed.stopDetails().ifPresent(IO::println);
          });
  }
  ```

  ```php PHP
  use Anthropic\Beta\AnthropicBeta;
  use Anthropic\Beta\Messages\BetaMaxTokensStopDetails;
  use Anthropic\Beta\Messages\BetaMessage;
  use Anthropic\Beta\Messages\BetaPauseStopDetails;
  use Anthropic\Beta\Messages\BetaResumptionAvailable;
  use Anthropic\Beta\Messages\BetaResumptionEnabled;
  use Anthropic\Beta\Messages\BetaServerTimeoutStopDetails;
  use Anthropic\Client;
  use Anthropic\Lib\Streaming\MessageAccumulator;
  use Anthropic\Messages\Model;

  function finalMessage(iterable $stream): BetaMessage
  {
      $accumulator = MessageAccumulator::forBetaMessages();
      foreach ($stream as $event) {
          $accumulator->accumulate($event);
      }

      return $accumulator->message();
  }

  $client = new Client();

  $messages = [['role' => 'user', 'content' => 'Write a 20,000-word guide to SQL indexes.']];

  $paused = finalMessage($client->beta->messages->createStream(
      maxTokens: 32768,
      messages: $messages,
      model: Model::CLAUDE_OPUS_5_6,
      resumption: BetaResumptionEnabled::with(),
      betas: [AnthropicBeta::RESUMPTION_2026_10_08],
  ));

  $details = $paused->stopDetails;
  $resumption = match (true) {
      $details instanceof BetaMaxTokensStopDetails,
      $details instanceof BetaServerTimeoutStopDetails,
      $details instanceof BetaPauseStopDetails => $details->resumption ?? null,
      default => null,
  };

  if ($resumption instanceof BetaResumptionAvailable) {
      // Add the complete blocks, if any
      if ($paused->content !== []) {
          $messages[] = ['role' => 'assistant', 'content' => $paused->content];
      }

      // Send the same request with the token
      $resumed = finalMessage($client->beta->messages->createStream(
          maxTokens: 32768,
          messages: $messages,
          model: Model::CLAUDE_OPUS_5_6,
          resumption: BetaResumptionEnabled::with(token: $resumption->token),
          betas: [AnthropicBeta::RESUMPTION_2026_10_08],
      ));
      echo json_encode($resumed->stopDetails), PHP_EOL;
  }
  ```

  ```ruby Ruby
  require "anthropic"

  client = Anthropic::Client.new

  request = {
    model: Anthropic::Model::CLAUDE_OPUS_5_6,
    max_tokens: 32768,
    messages: [{ role: "user", content: "Write a 20,000-word guide to SQL indexes." }],
    resumption: { type: :enabled },
    betas: [Anthropic::AnthropicBeta::RESUMPTION_2026_10_08]
  }

  paused = client.beta.messages.stream(**request).accumulated_message

  resumption =
    case (details = paused.stop_details)
    when Anthropic::Beta::BetaMaxTokensStopDetails,
         Anthropic::Beta::BetaServerTimeoutStopDetails,
         Anthropic::Beta::BetaPauseStopDetails
      details.resumption
    end

  if resumption.is_a?(Anthropic::Beta::BetaResumptionAvailable)
    # Add the complete blocks, if any
    unless paused.content.empty?
      request[:messages] << { role: "assistant", content: paused.content }
    end

    # Send the same request with the token
    resumed = client.beta.messages.stream(
      **request,
      resumption: { type: :enabled, token: resumption.token }
    ).accumulated_message
    puts resumed.stop_details
  end
  ```

  ```rust Rust
  use anthropic::types::beta::AnthropicBeta;
  use anthropic::types::beta::messages::{
      BetaMessageParam, BetaResumptionEnabled, BetaResumptionParam, BetaStopDetails,
      BetaStopDetailsResumption, MessageCreateParams,
  };
  use anthropic::types::messages::Model;

  let client = anthropic::Client::from_env()?;

  let question = BetaMessageParam::user("Write a 20,000-word guide to SQL indexes.");
  let mut params = MessageCreateParams::builder()
      .model(Model::ClaudeOpus5_6)
      .max_tokens(32_768)
      .add_message(question)
      .resumption(BetaResumptionParam::enabled())
      .add_beta(AnthropicBeta::Resumption2026_10_08)
      .build();

  let call = client.beta().messages().create_stream(&params);
  let paused = call.accumulate().await?.final_message().await?;

  let resumption = match &paused.stop_details {
      Some(BetaStopDetails::MaxTokens(details)) => Some(&details.resumption),
      Some(BetaStopDetails::ServerTimeout(details)) => Some(&details.resumption),
      Some(BetaStopDetails::PauseTurn(details)) => Some(&details.resumption),
      _ => None,
  };

  if let Some(BetaStopDetailsResumption::Available(available)) = resumption {
      // Add the complete blocks, if any
      if !paused.content.is_empty() {
          params = params.add_message(paused.clone());
      }

      // Send the same request with the token
      let params = params.resumption(BetaResumptionEnabled::new().token(&available.token));
      let call = client.beta().messages().create_stream(params);
      let resumed = call.accumulate().await?.final_message().await?;
      println!("{:?}", resumed.stop_details);
  }
  ```
</CodeGroup>

When a block completes, it arrives in `content` with all of its output from every request, so you never need to join two parts of a block yourself.
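Because blocks arrive whole, collecting them across several pauses only means extending one `assistant` message. The following is a minimal sketch on plain dictionaries. The helper name `add_complete_blocks` and the sample text are hypothetical, and it assumes that each response's `content` holds only the blocks that completed in that request.

```python
def add_complete_blocks(messages, content):
    """Hypothetical helper: add one response's complete blocks to the turn."""
    if not content:
        # No block completed in this request, so there is nothing to add
        return messages
    if messages and messages[-1]["role"] == "assistant":
        # A later pause of the same turn: extend the same assistant message
        messages[-1]["content"].extend(content)
    else:
        # The first complete blocks of the turn: start the assistant message
        messages.append({"role": "assistant", "content": list(content)})
    return messages


messages = [{"role": "user", "content": "Write a 20,000-word guide to SQL indexes."}]

# Assumed content of three responses; the first paused before any block completed
contents = [
    [],
    [{"type": "text", "text": "First complete block."}],
    [{"type": "text", "text": "Second complete block."}],
]
for content in contents:
    add_complete_blocks(messages, content)
```

The blocks stay separate items in the list, and no text is concatenated.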

## Handle the last response

Stop resuming when `stop_details` has no `available` token. At a stop such as `end_turn` or `tool_use`, `stop_details` has no `resumption` field at all.
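One way to cover both cases is a check that tolerates missing fields. This sketch assumes that the response is parsed JSON and that an available resumption looks like `{"type": "available", "token": ...}`. The helper name `available_token` and the token value are hypothetical.

```python
def available_token(response):
    """Hypothetical helper: return the resumption token, or None to stop."""
    # stop_details may be absent or null, and may have no resumption field
    details = response.get("stop_details") or {}
    resumption = details.get("resumption") or {}
    # Assumption: the available case is marked with type "available"
    if resumption.get("type") == "available":
        return resumption["token"]
    return None


paused = {
    "stop_reason": "max_tokens",
    "stop_details": {"resumption": {"type": "available", "token": "example-token"}},
}
finished = {"stop_reason": "end_turn", "stop_details": None}

print(available_token(paused))    # example-token
print(available_token(finished))  # None
```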

Then check `stop_reason`. If it is `tool_use`, `refusal`, `model_context_window_exceeded`, `max_tokens`, `server_timeout`, or `pause_turn`, follow [Stop reasons](https://platform.claude.com/docs/en/build-with-claude/resumption-responses#stop-reasons). Don’t run the tool calls of a refused response.

A value such as `end_turn` means that the turn is over. Add this response’s `content` to the same `assistant` message, and send the next `user` message with no token. In the rare case of [`schema_enforcement_failed`](https://platform.claude.com/docs/en/build-with-claude/structured-outputs/troubleshooting#schema-enforcement-failed), discard the response instead, and don’t run its tool calls.
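These rules can be sketched as a small dispatch on the last response. The function name and the action labels are hypothetical, and the sketch assumes that `schema_enforcement_failed` arrives as a `stop_reason` value.

```python
# Stops that have their own rules under "Stop reasons"
SEE_STOP_REASONS = {
    "tool_use",
    "refusal",
    "model_context_window_exceeded",
    "max_tokens",
    "server_timeout",
    "pause_turn",
}

# Stops whose tool calls must not run
BLOCK_TOOL_CALLS = {"refusal", "schema_enforcement_failed"}


def plan_last_response(stop_reason):
    """Hypothetical helper: choose the next step when there is no token."""
    if stop_reason == "schema_enforcement_failed":
        # Assumption: this value arrives as the stop_reason
        action = "discard"
    elif stop_reason in SEE_STOP_REASONS:
        action = "follow_stop_reasons"
    else:
        # A value such as end_turn: keep the content, then send the next user message
        action = "append_and_continue"
    return {"action": action, "block_tool_calls": stop_reason in BLOCK_TOOL_CALLS}
```

Keeping `block_tool_calls` separate from the action means that a refusal can follow its own rules and still never reach your tool runner.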

If the response stops inside a block, `content` leaves that block out and can be empty. Unless the stop is a `refusal`, you can still show the partial output of that block. Read it from [`incomplete_content`](https://platform.claude.com/docs/en/build-with-claude/resumption-responses#response-fields), or from the block’s [stream events](https://platform.claude.com/docs/en/build-with-claude/resumption-responses#stream-events).
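As a rough sketch, the following code picks the partial text that is safe to show. `incomplete_content` is a top-level list, and an incomplete text block appears in it as an item with the type `incomplete_text`. The helper name `partial_text` and the sample text are hypothetical.

```python
def partial_text(response):
    """Hypothetical helper: return partial text to show, or an empty string."""
    if response["stop_reason"] == "refusal":
        # Don't show the incomplete output of a refused response
        return ""
    # incomplete_content is a top-level list of items such as incomplete_text
    blocks = response.get("incomplete_content") or []
    return "".join(
        block["text"] for block in blocks if block.get("type") == "incomplete_text"
    )


response = {
    "stop_reason": "max_tokens",
    "content": [],
    "incomplete_content": [{"type": "incomplete_text", "text": "A B-tree index stores"}],
}
print(partial_text(response))  # A B-tree index stores
```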

## Show a resumed stream

The stream of a resuming request sends the incomplete block again from its start and marks the repeated output with `replayed: true`. In your display only, skip the output that you already showed. Build the block itself from every delta, replayed or not, as [Stream events](https://platform.claude.com/docs/en/build-with-claude/resumption-responses#stream-events) shows.
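The following sketch keeps the display and the block text apart, for text deltas only. `replayed` sits at the top level of each `content_block_delta` event. The names `consume_text` and `show` and the sample events are hypothetical.

```python
def consume_text(events, show):
    """Hypothetical helper: build text blocks and show only the new output."""
    blocks = {}
    for event in events:
        if event["type"] != "content_block_delta":
            continue
        if event["delta"]["type"] != "text_delta":
            continue
        text = event["delta"]["text"]
        # Build the block from every delta, replayed or not
        blocks[event["index"]] = blocks.get(event["index"], "") + text
        # replayed is a top-level field of the event
        if not event.get("replayed"):
            show(text)
    return blocks


events = [
    {"type": "content_block_delta", "index": 0, "replayed": True,
     "delta": {"type": "text_delta", "text": "An index speeds up "}},
    {"type": "content_block_delta", "index": 0, "replayed": False,
     "delta": {"type": "text_delta", "text": "lookups."}},
]
shown = []
blocks = consume_text(events, shown.append)
print(shown)      # ['lookups.']
print(blocks[0])  # An index speeds up lookups.
```

If your display never showed the earlier output, such as after a page reload, show the replayed deltas too.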

## Best practices

* **Set a limit for the turn:** A turn can pause many times, so stop at [your own limit](https://platform.claude.com/docs/en/build-with-claude/resumption-pricing#controlling-spend).
* **Keep what a later request needs:** To resume later, keep the request, the complete blocks, the latest `container` ID if there is one, and the last token, which [expires after 24 hours](https://platform.claude.com/docs/en/build-with-claude/resumption-requests#token-lifetime-scope-and-size). Keep any incomplete text too, in case you have to [continue without a token](https://platform.claude.com/docs/en/build-with-claude/resumption-troubleshooting#the-response-has-no-token).
* **Pause sooner when you need to:** Shorten the [server timeout](https://platform.claude.com/docs/en/build-with-claude/resumption-requests#server-timeout) if you can’t let a request run for 60 minutes.
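The first two practices can be sketched as one record that you store between requests, plus a check before each resume. The `PausedTurn` type, its field names, and the request-count limit are hypothetical.

```python
import json
from dataclasses import asdict, dataclass
from typing import Optional


@dataclass
class PausedTurn:
    """Hypothetical record of what a later request needs."""

    request: dict  # The original request
    blocks: list  # The complete blocks so far
    token: str  # The last resumption token
    requests_sent: int  # Requests in this turn so far
    container_id: Optional[str] = None  # The latest container ID, if any
    incomplete_text: str = ""  # For continuing without a token


def can_resume(turn, max_requests):
    """Return True if the turn is under your limit."""
    return turn.requests_sent < max_requests


turn = PausedTurn(
    request={"max_tokens": 32768},
    blocks=[],
    token="example-token",
    requests_sent=2,
)

# Serialize the record for storage, then load it in a later process
stored = json.dumps(asdict(turn))
loaded = PausedTurn(**json.loads(stored))
```

A request count is only one possible limit. You could track tokens or elapsed time in the same record instead.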

## Considerations

* **Cost:** Each resuming request counts the earlier output as input, as [Resumable Messages pricing](https://platform.claude.com/docs/en/build-with-claude/resumption-pricing) describes.
* **Stops with no token:** Some requests, such as those with a strict tool or an output format, [pause at fewer points](https://platform.claude.com/docs/en/build-with-claude/resumption-requests#stops-with-no-token).
* **Other features:** [Resumable Messages with other features](https://platform.claude.com/docs/en/build-with-claude/resumption-special-cases) has the rules for tools, message threads, and the Message Batches API. [Refusals and fallback with Resumable Messages](https://platform.claude.com/docs/en/build-with-claude/resumption-refusals) has the rules for a refusal and for server-side fallback.
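To see how the cost rule adds up over a turn, the following simplified estimate counts the input of each request as the prompt plus all earlier output. The function name and the token counts are made up for illustration, and the sketch ignores any other billing rule, so treat the pricing page as the source of truth.

```python
def estimate_input_tokens(prompt_tokens, output_tokens_per_request):
    """Hypothetical estimate of the input tokens of each request in a turn."""
    estimates = []
    earlier_output = 0
    for output_tokens in output_tokens_per_request:
        # Simplification: input is the prompt plus all earlier output
        estimates.append(prompt_tokens + earlier_output)
        earlier_output += output_tokens
    return estimates


# Made-up counts: a 1,000-token prompt and a turn that spans three requests
print(estimate_input_tokens(1000, [32768, 32768, 10000]))  # [1000, 33768, 66536]
```

Each pause makes the input of the next request larger, which is one reason to set a limit for the turn.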

## More on Resumable Messages

<CardGroup cols={2}>
  <Card title="Resumable Messages pricing" icon="coins" href="https://platform.claude.com/docs/en/build-with-claude/resumption-pricing">
    See how the requests of a turn are billed.
  </Card>

  <Card title="Resumable Messages troubleshooting" icon="tool" href="https://platform.claude.com/docs/en/build-with-claude/resumption-troubleshooting">
    Continue a turn that has no token, or fix a request that fails.
  </Card>
</CardGroup>

## Reference

<CardGroup cols={2}>
  <Card title="Resumable Messages requests and limits" icon="settings" href="https://platform.claude.com/docs/en/build-with-claude/resumption-requests">
    Fields that can change, token lifetime and size, and stops with no token.
  </Card>

  <Card title="Resumable Messages responses and streams" icon="code" href="https://platform.claude.com/docs/en/build-with-claude/resumption-responses">
    Response fields, stop reasons, and stream events.
  </Card>

  <Card title="Resumable Messages with other features" icon="link" href="https://platform.claude.com/docs/en/build-with-claude/resumption-special-cases">
    Rules for the SDK, tools, message threads, and the Message Batches API.
  </Card>

  <Card title="Refusals and fallback with Resumable Messages" icon="shield" href="https://platform.claude.com/docs/en/build-with-claude/resumption-refusals">
    How another model takes over a refused turn.
  </Card>
</CardGroup>

## Related topics

<CardGroup cols={2}>
  <Card title="Streaming messages" icon="lightning" href="https://platform.claude.com/docs/en/build-with-claude/streaming">
    Read every event type of a stream.
  </Card>

  <Card title="Handling stop reasons" icon="list" href="https://platform.claude.com/docs/en/build-with-claude/handling-stop-reasons">
    Handle each reason that a response stops.
  </Card>
</CardGroup>

## Availability

Resumable Messages are in beta on the models and platforms listed in this section.

### API support

On the Claude API, Claude Opus 4.8 and Claude 5 and later models support Resumable Messages. Earlier models accept the request, but they [can pause only directly after a server tool call or result](https://platform.claude.com/docs/en/build-with-claude/resumption-requests#stops-with-no-token). A cloud platform might support fewer models.

#### Claude API, [Claude Models on Google Cloud (Anthropic managed)](https://platform.claude.com/docs/en/build-with-claude/claude-models-on-google-cloud/anthropic-managed), [Claude Models on Google Cloud (Google managed)](https://platform.claude.com/docs/en/build-with-claude/claude-models-on-google-cloud/google-managed), [Microsoft Foundry (hosted on Anthropic)](https://platform.claude.com/docs/en/build-with-claude/claude-in-microsoft-foundry)

| API | Status | Models |
| ----- | ----- | ----- |
| [Messages API](https://platform.claude.com/docs/en/build-with-claude/working-with-messages) | Beta | [Claude Fable 5.2](https://platform.claude.com/docs/en/models/fable-5-2/overview), [Claude Mythos 5.2](https://platform.claude.com/docs/en/models/mythos-5-2/overview), [Claude Fable 5.1](https://platform.claude.com/docs/en/models/fable-5-1/overview), [Claude Mythos 5.1](https://platform.claude.com/docs/en/models/mythos-5-1/overview), [Claude Fable 5](https://platform.claude.com/docs/en/models/fable-5/overview), [Claude Mythos 5](https://platform.claude.com/docs/en/models/mythos-5/overview), [Claude Opus 5.6](https://platform.claude.com/docs/en/models/opus-5-6/overview), [Claude Opus 5.5](https://platform.claude.com/docs/en/models/opus-5-5/overview), [Claude Opus 5](https://platform.claude.com/docs/en/models/opus-5/overview), [Claude Opus 4.8](https://platform.claude.com/docs/en/models/opus-4-8/overview), [Claude Sonnet 5.6](https://platform.claude.com/docs/en/models/sonnet-5-6/overview), [Claude Sonnet 5.5](https://platform.claude.com/docs/en/models/sonnet-5-5/overview), [Claude Sonnet 5](https://platform.claude.com/docs/en/models/sonnet-5/overview), [Claude Haiku 5.5](https://platform.claude.com/docs/en/models/haiku-5-5/overview) |

#### [Amazon Bedrock](https://platform.claude.com/docs/en/build-with-claude/claude-in-amazon-bedrock)

| API | Status | Models |
| ----- | ----- | ----- |
| [Messages API](https://platform.claude.com/docs/en/build-with-claude/working-with-messages) | Beta<sup>1</sup> | Claude Fable 5.1, Claude Mythos 5.1, Claude Fable 5, Claude Mythos 5, Claude Opus 5.5, Claude Opus 5, Claude Opus 4.8, Claude Sonnet 5.5, Claude Sonnet 5, Claude Haiku 5.5 |

1. Not available in AWS GovCloud.

#### [Amazon Bedrock (bedrock-runtime)](https://platform.claude.com/docs/en/build-with-claude/claude-on-amazon-bedrock-legacy)

| API | Status | Models |
| ----- | ----- | ----- |
| [Messages API](https://platform.claude.com/docs/en/build-with-claude/working-with-messages) | Beta<sup>1</sup> | Claude Fable 5.2, Claude Mythos 5.2, Claude Fable 5.1, Claude Mythos 5.1, Claude Fable 5, Claude Opus 5.5, Claude Opus 5, Claude Opus 4.8, Claude Sonnet 5.5, Claude Sonnet 5, Claude Haiku 5.5 |

1. Through InvokeModel only (not Converse). Not available in AWS GovCloud.

#### [Claude Platform on AWS](https://platform.claude.com/docs/en/build-with-claude/claude-platform-on-aws)

| API | Status | Models |
| ----- | ----- | ----- |
| [Messages API](https://platform.claude.com/docs/en/build-with-claude/working-with-messages) | Beta | Claude Fable 5.2, Claude Fable 5.1, Claude Fable 5, Claude Opus 5.6, Claude Opus 5.5, Claude Opus 5, Claude Opus 4.8, Claude Sonnet 5.6, Claude Sonnet 5.5, Claude Sonnet 5, Claude Haiku 5.5 |

#### [Microsoft Foundry (hosted on Azure)](https://platform.claude.com/docs/en/build-with-claude/claude-in-microsoft-foundry)

| API | Status | Models |
| ----- | ----- | ----- |
| [Messages API](https://platform.claude.com/docs/en/build-with-claude/working-with-messages) | Beta | Claude Opus 5.5, Claude Opus 5, Claude Opus 4.8, Claude Sonnet 5.6, Claude Sonnet 5.5, Claude Sonnet 5, Claude Haiku 5.5 |

### Required beta headers

Beta headers allow you to access experimental features and new model capabilities before they become part of the standard API. For details, see the [Beta headers overview](https://platform.claude.com/docs/en/api/beta-headers). Resumable Messages require this beta header value:

* `resumption-2026-10-08`
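If you call the Claude API without an SDK, you send this value yourself. The following sketch builds such a request but doesn't send it. The endpoint URL and the `Authorization`, `anthropic-version`, and `anthropic-beta` headers follow the cURL examples on this page, and `build_request` is a hypothetical helper.

```python
import json
import urllib.request


def build_request(api_key, body):
    """Hypothetical helper: build a Messages API request with the beta header."""
    return urllib.request.Request(
        "https://api.anthropic.com/v1/messages",
        data=json.dumps(body).encode("utf-8"),
        headers={
            "content-type": "application/json",
            "Authorization": f"Bearer {api_key}",
            "anthropic-version": "2026-10-21",
            "anthropic-beta": "resumption-2026-10-08",
        },
        method="POST",
    )


request = build_request(
    "YOUR_API_KEY",  # Placeholder
    {
        "model": "claude-opus-5-6",
        "max_tokens": 32768,
        "stream": True,
        "messages": [
            {"role": "user", "content": "Write a 20,000-word guide to SQL indexes."}
        ],
        "resumption": {"type": "enabled"},
    },
)
```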

### Data handling

Resumable Messages are eligible for [zero data retention (ZDR)](https://platform.claude.com/docs/en/manage-claude/api-and-data-retention). A model’s own [data retention requirements](https://platform.claude.com/docs/en/manage-claude/api-and-data-retention#model-specific-data-retention-requirements) still apply. Under ZDR, a pause adds no retention, because you hold the token. The token is opaque, and its holder can’t read the output in it. Message threads and Message Batches aren’t eligible for ZDR, with or without Resumable Messages.