---
title: Resumable Messages pricing
url: https://platform.claude.com/docs/en/build-with-claude/resumption-pricing
description: See how the API bills the requests of a resumed turn, and how to limit what a turn costs.
featureMetadata:
  status: beta
  betaHeader: resumption-2026-10-08
  supportedModels:
    - claude-fable-5-2
    - claude-mythos-5-2
    - claude-fable-5-1
    - claude-mythos-5-1
    - claude-fable-5
    - claude-mythos-5
    - claude-opus-5-6
    - claude-opus-5-5
    - claude-opus-5
    - claude-sonnet-5-6
    - claude-sonnet-5-5
    - claude-sonnet-5
    - claude-haiku-5-5
    - claude-opus-4-8
  supportedPlatforms:
    Claude API: beta
    Amazon Bedrock:
      availability: beta
      note: Not available in AWS GovCloud.
    Amazon Bedrock (bedrock-runtime):
      availability: beta
      note: Through InvokeModel only (not Converse). Not available in AWS GovCloud.
    Claude Platform on AWS: beta
    Claude Models on Google Cloud (Anthropic managed): beta
    Claude Models on Google Cloud (Google managed): beta
    Microsoft Foundry: beta
---

## Rates

With [Resumable Messages](https://platform.claude.com/docs/en/build-with-claude/resumption), the API bills every request that it serves for a turn, including retries. [Model pricing](https://platform.claude.com/docs/en/about-claude/pricing#model-pricing) lists the rates for each model. For a cloud platform, see [Cloud platform pricing](https://platform.claude.com/docs/en/about-claude/pricing#cloud-platform-pricing).
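
Because each served request is billed, you can estimate the cost of a turn by pricing each request's `usage` and adding the results. The following is a minimal sketch. The `Rates` class, the helper functions, the rates, and the token counts are all hypothetical. It assumes one set of rates for the whole turn, so it ignores long context pricing, different cache durations, and a fallback model with other rates.

```python
from dataclasses import dataclass
from decimal import Decimal


@dataclass(frozen=True)
class Rates:
    """Hypothetical container for USD rates per million tokens."""

    input: Decimal
    output: Decimal
    cache_write: Decimal
    cache_read: Decimal


def request_cost(usage: dict[str, int], rates: Rates) -> Decimal:
    """Price one request. A missing usage field counts as zero tokens."""
    total = (
        usage.get("input_tokens", 0) * rates.input
        + usage.get("output_tokens", 0) * rates.output
        + usage.get("cache_creation_input_tokens", 0) * rates.cache_write
        + usage.get("cache_read_input_tokens", 0) * rates.cache_read
    )
    return total / 1_000_000


def turn_cost(usages: list[dict[str, int]], rates: Rates) -> Decimal:
    """Add up every served request. Assumes one set of rates for the turn."""
    return sum((request_cost(usage, rates) for usage in usages), Decimal(0))


# Made-up rates: replace them with the published rates for your model.
rates = Rates(Decimal("2"), Decimal("10"), Decimal("2.5"), Decimal("0.2"))

# Made-up usage for three served requests of one turn.
usages = [
    {"input_tokens": 10_000, "output_tokens": 20_000},  # first request
    {"input_tokens": 30_000, "output_tokens": 0},  # attempt that was retried
    {"input_tokens": 30_000, "output_tokens": 5_000},  # the retry
]

cost = turn_cost(usages, rates)
print(f"${cost:.2f}")  # $0.39
```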

Resumable Messages is a beta feature, provided under your agreement with Anthropic, such as the [Commercial Terms of Service](https://www.anthropic.com/legal/commercial-terms), and the Beta Services section of the [Service Specific Terms](https://www.anthropic.com/legal/service-specific-terms).

## How usage is counted

* **Output:** No output counts toward `output_tokens` twice. If another model [restarts refused text](https://platform.claude.com/docs/en/build-with-claude/resumption-refusals#fallback-blocks), you pay for the output of both models.
* **Input:** On a resuming request, the earlier output that the model sees is billed as input. The incomplete block counts toward `input_tokens`.
* **Prompt caching:** With [prompt caching](https://platform.claude.com/docs/en/build-with-claude/prompt-caching), complete blocks up to a cache breakpoint count as cache writes or cache reads. A 5-minute cache can expire during a long response, and the resuming request then writes the prompt to the cache again.
* **A growing prompt:** Earlier output lengthens the prompt. This can trigger [long context pricing](https://platform.claude.com/docs/en/about-claude/pricing#long-context-pricing) on some models, or leave the last cache write outside the [lookback window](https://platform.claude.com/docs/en/build-with-claude/prompt-caching#how-automatic-prefix-checking-works) and cause another write.
* **Refusals:** If a resuming request is refused after the API has begun to replay the incomplete block, you pay for the request’s input and any new output. The [rates for a refusal partway through the response](https://platform.claude.com/docs/en/build-with-claude/refusals-and-fallback/pricing#rates) apply, whatever the [refusal category](https://platform.claude.com/docs/en/build-with-claude/refusals-and-fallback/reference/categories).
* **Platform differences:** On Claude Models on Google Cloud (Google managed), the [order of a request’s JSON fields](https://platform.claude.com/docs/en/build-with-claude/resumption-requests#claude-models-on-google-cloud-google-managed) or a change to `max_tokens` (PHP: `maxTokens`; Java: `.maxTokens()`; C# and Go: `MaxTokens`) can cause another cache write.
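
The output, input, and prompt caching rules can be sketched for the first resuming request of a turn. This is a simplified model, not the API's billing logic: the `resume_usage` function, the cache states, and the token counts are hypothetical. It assumes that the model sees all earlier output, that the first request cached the prompt, and that the resuming request has a cache breakpoint after the last complete block.

```python
from typing import Literal

# Hypothetical labels for the state of the prompt cache at resume time.
CacheState = Literal["off", "warm", "expired"]


def resume_usage(
    prompt: int, complete: int, incomplete: int, new_output: int, cache: CacheState
) -> dict[str, int]:
    """Estimate usage for the first resuming request (hypothetical helper).

    Assumes the model sees all earlier output and, when caching is on, that a
    breakpoint follows the last complete block.
    """
    if cache == "off":
        # The prompt and all earlier output are billed as regular input.
        uncached, written, read = prompt + complete + incomplete, 0, 0
    elif cache == "warm":
        # The cached prompt is read, and the new complete blocks are written.
        uncached, written, read = incomplete, complete, prompt
    else:
        # The cache expired, so the prompt is written again with the blocks.
        uncached, written, read = incomplete, prompt + complete, 0
    return {
        "input_tokens": uncached,  # always includes the incomplete block
        "cache_creation_input_tokens": written,
        "cache_read_input_tokens": read,
        "output_tokens": new_output,  # earlier output is not counted again
    }


# Made-up token counts for the same turn under each cache state.
estimates = {
    state: resume_usage(10_000, 15_000, 5_000, 4_000, state)
    for state in ("off", "warm", "expired")
}
for state, usage in estimates.items():
    print(state, usage)
```

In this model, all three cases bill 30,000 tokens on the input side and 4,000 output tokens. Only the split between regular input, cache writes, and cache reads changes.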

## Controlling spend

If you resume every pause, add up `usage` across the turn’s requests and stop at your own limit for the turn. `max_tokens`, `server_timeout_minutes`, and a server tool’s `max_uses` each limit a single request, not the whole turn. If the SDK [resumes automatically](https://platform.claude.com/docs/en/build-with-claude/resumption#resume-automatically), set its limit on the number of resuming requests.
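
A minimal sketch of a limit for the whole turn follows. `Reply`, `paused`, `start`, `resume`, `token_budget`, and `max_resumes` are the sketch's own names: they stand in for your own code that sends a request and detects a pause. For simplicity, the budget counts all token types equally, although their rates differ.

```python
from collections.abc import Callable
from dataclasses import dataclass

USAGE_FIELDS = (
    "input_tokens",
    "output_tokens",
    "cache_creation_input_tokens",
    "cache_read_input_tokens",
)


@dataclass(frozen=True)
class Reply:
    """Hypothetical wrapper around one response."""

    paused: bool
    usage: dict[str, int]


def tokens(reply: Reply) -> int:
    """Count all token types equally (a simplifying assumption)."""
    return sum(reply.usage.get(field, 0) for field in USAGE_FIELDS)


def run_turn(
    start: Callable[[], Reply],  # hypothetical: sends the first request
    resume: Callable[[Reply], Reply],  # hypothetical: sends a resuming request
    token_budget: int,
    max_resumes: int,
) -> tuple[Reply, int]:
    """Resume until the turn ends or reaches a limit. Return the last reply and total."""
    reply = start()
    spent = tokens(reply)
    resumes = 0
    while reply.paused and spent < token_budget and resumes < max_resumes:
        reply = resume(reply)
        spent += tokens(reply)
        resumes += 1
    return reply, spent


# Stub with made-up usage: every request pauses and uses 40,000 tokens.
stub = Reply(paused=True, usage={"input_tokens": 30_000, "output_tokens": 10_000})
last, spent = run_turn(lambda: stub, lambda _: stub, token_budget=100_000, max_resumes=10)
print(last.paused, spent)  # True 120000
```

The check runs between requests, so the total can exceed the budget by up to one request. The sketch also counts only the replies that `start` and `resume` return, so it misses any retries that happen inside them.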

## More on Resumable Messages

<CardGroup cols={2}>
  <Card title="Resumable Messages" icon="book" href="https://platform.claude.com/docs/en/build-with-claude/resumption">
    Decide whether to use Resumable Messages, and resume a turn.
  </Card>

  <Card title="Resumable Messages troubleshooting" icon="tool" href="https://platform.claude.com/docs/en/build-with-claude/resumption-troubleshooting">
    Continue a turn that has no token, or fix a request that fails.
  </Card>
</CardGroup>

## Reference

<CardGroup cols={2}>
  <Card title="Resumable Messages requests and limits" icon="settings" href="https://platform.claude.com/docs/en/build-with-claude/resumption-requests">
    Fields that can change, token lifetime and size, and stops with no token.
  </Card>

  <Card title="Resumable Messages responses and streams" icon="code" href="https://platform.claude.com/docs/en/build-with-claude/resumption-responses">
    Response fields, stop reasons, and stream events.
  </Card>

  <Card title="Resumable Messages with other features" icon="link" href="https://platform.claude.com/docs/en/build-with-claude/resumption-special-cases">
    Rules for the SDK, tools, message threads, and the Message Batches API.
  </Card>

  <Card title="Refusals and fallback with Resumable Messages" icon="shield" href="https://platform.claude.com/docs/en/build-with-claude/resumption-refusals">
    How another model takes over a refused turn.
  </Card>
</CardGroup>