---
title: Resumable Messages requests and limits
url: https://platform.claude.com/docs/en/build-with-claude/resumption-requests
description: Look up what a resuming request can change, the limits of a token, the server timeout, and the stops that have no token.
featureMetadata:
  status: beta
  betaHeader: resumption-2026-10-08
  supportedModels:
    - claude-fable-5-2
    - claude-mythos-5-2
    - claude-fable-5-1
    - claude-mythos-5-1
    - claude-fable-5
    - claude-mythos-5
    - claude-opus-5-6
    - claude-opus-5-5
    - claude-opus-5
    - claude-sonnet-5-6
    - claude-sonnet-5-5
    - claude-sonnet-5
    - claude-haiku-5-5
    - claude-opus-4-8
  supportedPlatforms:
    Claude API: beta
    Amazon Bedrock:
      availability: beta
      note: Not available in AWS GovCloud.
    Amazon Bedrock (bedrock-runtime):
      availability: beta
      note: Through InvokeModel only (not Converse). Not available in AWS GovCloud.
    Claude Platform on AWS: beta
    Claude Models on Google Cloud (Anthropic managed): beta
    Claude Models on Google Cloud (Google managed): beta
    Microsoft Foundry: beta
---

These rules apply to a request that enables [Resumable Messages](https://platform.claude.com/docs/en/build-with-claude/resumption). Where another feature’s page gives steps for handling the same stop, follow these rules instead.

Resumable Messages are a beta feature, provided under your agreement with Anthropic, such as the [Commercial Terms of Service](https://www.anthropic.com/legal/commercial-terms), and the Beta Services section of the [Service Specific Terms](https://www.anthropic.com/legal/service-specific-terms).

## Fields that can change

Apart from appending blocks and sending the token, a resuming request can change only these fields:

* `max_tokens`, `stream`, [`server_timeout_minutes`](https://platform.claude.com/docs/en/build-with-claude/resumption-requests#server-timeout), `service_tier`, and `thread`
* `cache_control`, except the top-level value on a thread continue request
* The [`thinking.block_binding` setting](https://platform.claude.com/docs/en/build-with-claude/preserved-thinking/prefix-checks#preserved-thinking-controls)
* The authorization tokens in `mcp_servers`

Keep every other field, the beta headers, the [user profile](https://platform.claude.com/docs/en/manage-claude/user-profiles), and the complete blocks the same. The exceptions are the latest `container` ID and the changes that [Resumable Messages with other features](https://platform.claude.com/docs/en/build-with-claude/resumption-special-cases) and [Refusals and fallback with Resumable Messages](https://platform.claude.com/docs/en/build-with-claude/resumption-refusals) describe.
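
As a rough client-side check, you can compare the two request bodies before you send the resuming one. The following is a minimal sketch, not the API’s own validation. The helper names are hypothetical. The appended blocks go in `messages`, the token goes in the `token` key of the top-level `resumption` field, and each MCP server keeps its token in `authorization_token`. It doesn’t check headers, the user profile, the complete blocks, or the exceptions on the linked pages.

```python
# Top-level fields that can differ. Appended blocks go in `messages`.
FREE_FIELDS = {
    "max_tokens", "stream", "server_timeout_minutes", "service_tier",
    "thread", "messages",
}


def _without_cache_control(value):
    """Return a copy of value with every nested `cache_control` key removed."""
    if isinstance(value, dict):
        return {
            key: _without_cache_control(item)
            for key, item in value.items()
            if key != "cache_control"
        }
    if isinstance(value, list):
        return [_without_cache_control(item) for item in value]
    return value


def _fixed_part(body, thread_continue):
    """Keep only the parts of a request body that must stay the same."""
    # The top-level `cache_control` is fixed on a thread continue request.
    skip = FREE_FIELDS if thread_continue else FREE_FIELDS | {"cache_control"}
    fixed = {k: _without_cache_control(v) for k, v in body.items() if k not in skip}
    if isinstance(fixed.get("thinking"), dict):
        fixed["thinking"].pop("block_binding", None)
    if isinstance(fixed.get("resumption"), dict):
        fixed["resumption"].pop("token", None)
    for server in fixed.get("mcp_servers", []):
        server.pop("authorization_token", None)
    # Only the `container` ID can change.
    container = fixed.pop("container", None)
    if isinstance(container, dict):
        container.pop("id", None)
        if container:
            fixed["container"] = container
    return fixed


def unexpected_changes(original, resuming, thread_continue=False):
    """Hypothetical helper: list the top-level fields that changed but shouldn't."""
    before = _fixed_part(original, thread_continue)
    after = _fixed_part(resuming, thread_continue)
    return sorted(
        key
        for key in before.keys() | after.keys()
        if key not in before or key not in after or before[key] != after[key]
    )


first = {"model": "claude-opus-5", "max_tokens": 1024, "system": "Be brief.", "messages": []}
print(unexpected_changes(first, {**first, "max_tokens": 4096}))      # []
print(unexpected_changes(first, {**first, "system": "Be formal."}))  # ['system']
```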

Also keep the JSON keys in `tools` and `output_config` in the same order. Some JSON libraries and databases reorder keys, which can cause the request to return `resumption_request_changed`.
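
Key order is easy to miss because an equality check on parsed JSON usually ignores it. This minimal sketch compares the serialized text instead. The helper name and the sample tool are hypothetical, and `sort_keys=True` stands in for a library or database that reorders keys.

```python
import json


def key_order_matches(original, resuming):
    """Hypothetical helper: compare the fields as JSON text, so key order counts."""
    return all(
        json.dumps(original.get(field)) == json.dumps(resuming.get(field))
        for field in ("tools", "output_config")
    )


# Hypothetical tool definition, for illustration only.
original = {
    "tools": [
        {"name": "lookup", "description": "Find a record.", "input_schema": {"type": "object"}}
    ]
}
kept = json.loads(json.dumps(original))                       # Order survives.
reordered = json.loads(json.dumps(original, sort_keys=True))  # Keys are sorted.

print(original == reordered)                   # True: dict equality ignores order
print(key_order_matches(original, kept))       # True
print(key_order_matches(original, reordered))  # False
```

One way to avoid the problem is to store the original request body as plain text rather than in a column type that normalizes JSON.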

A change to an allowed field such as `thinking.block_binding` can still change the blocks that Claude sees. If it does, and the token came from a stop at `max_tokens` or at the server timeout, the request returns `resumption_request_changed`.

## Token lifetime, scope, and size

* **Lifetime:** A resumption token expires 24 hours after the response that returned it. An [`available_on_other_model` token](https://platform.claude.com/docs/en/build-with-claude/resumption-refusals#retry-on-another-model) expires after 5 minutes.
* **Scope:** Only the organization and workspace that received a token can use it. An `available_on_other_model` token is also bound to the platform.
* **Size:** A token grows with the incomplete block and counts toward the [request size limit](https://platform.claude.com/docs/en/api/overview#request-size-limits). Don’t store it in a column or header with a size limit.
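
The lifetime and scope rules can be sketched as a local check before you send a stored token. The record type, its fields, and the 30-second safety margin are assumptions for illustration. The sketch treats the token as an opaque string and uses the time your client received the response as an approximation of when the lifetime starts.

```python
from dataclasses import dataclass
from datetime import datetime, timedelta, timezone

DEFAULT_LIFETIME = timedelta(hours=24)
OTHER_MODEL_LIFETIME = timedelta(minutes=5)
SAFETY_MARGIN = timedelta(seconds=30)  # Assumption: allows for latency and clock drift.


@dataclass(frozen=True)
class StoredToken:
    """Hypothetical record of a token and where it came from."""
    value: str  # Opaque, and can be large.
    received_at: datetime
    organization: str
    workspace: str
    platform: str
    on_other_model: bool = False  # True for an `available_on_other_model` token.

    def usable(self, now, organization, workspace, platform):
        lifetime = OTHER_MODEL_LIFETIME if self.on_other_model else DEFAULT_LIFETIME
        if now >= self.received_at + lifetime - SAFETY_MARGIN:
            return False  # Expired, or about to expire.
        if (organization, workspace) != (self.organization, self.workspace):
            return False  # Outside the token's scope.
        # Only an `available_on_other_model` token is checked against the platform.
        return not self.on_other_model or platform == self.platform


start = datetime(2026, 10, 8, 12, 0, tzinfo=timezone.utc)
later = start + timedelta(minutes=10)
regular = StoredToken("opaque", start, "org-a", "ws-1", "claude-api")
fallback = StoredToken("opaque", start, "org-a", "ws-1", "claude-api", on_other_model=True)

print(regular.usable(later, "org-a", "ws-1", "claude-api"))   # True
print(fallback.usable(later, "org-a", "ws-1", "claude-api"))  # False
```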

## Server timeout

The server timeout is the longest the API works on one request. It’s 60 minutes by default. To shorten it, send the `resumption-2026-10-08` beta header and set the top-level `server_timeout_minutes` field to an integer from 15 to 60.
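
The following minimal sketch adds the field and the beta header to a request without sending it. The helper name is hypothetical, and it assumes the Claude API’s `anthropic-beta` header with comma-separated values. It covers only the timeout, not the other settings that enable Resumable Messages.

```python
BETA = "resumption-2026-10-08"


def with_server_timeout(headers, body, minutes):
    """Hypothetical helper: return new headers and body with a shorter timeout."""
    # bool is a subclass of int in Python, so check the exact type.
    if type(minutes) is not int or not 15 <= minutes <= 60:
        raise ValueError("server_timeout_minutes must be an integer from 15 to 60")
    # Assumption: beta names are sent as one comma-separated `anthropic-beta` header.
    betas = [name.strip() for name in headers.get("anthropic-beta", "").split(",") if name.strip()]
    if BETA not in betas:
        betas.append(BETA)
    return (
        {**headers, "anthropic-beta": ",".join(betas)},
        {**body, "server_timeout_minutes": minutes},
    )


headers, body = with_server_timeout({}, {"model": "claude-opus-5", "max_tokens": 1024}, 20)
print(headers["anthropic-beta"])       # resumption-2026-10-08
print(body["server_timeout_minutes"])  # 20
```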

With Resumable Messages enabled, a request that reaches the server timeout ends in a 200 response with `stop_reason: "server_timeout"`, sometimes before the full timeout has passed. If the response has a token, resume the turn the same way you resume a `max_tokens` stop. The request ends in a [`timeout_error` response](https://platform.claude.com/docs/en/api/errors#http-errors) only when it has no new output or the API can’t stop it cleanly.
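
A timeout can therefore reach your client in two forms. This sketch tells them apart from the status code and the parsed body. The helper name and its return labels are hypothetical, and it assumes that an error body carries its type in `error.type`.

```python
def timeout_outcome(status, body):
    """Hypothetical helper: classify how a request ended with respect to the timeout."""
    if status == 200 and body.get("stop_reason") == "server_timeout":
        return "stopped"  # The response has output and might have a token.
    # Assumption: error bodies look like {"error": {"type": "..."}}.
    if status != 200 and body.get("error", {}).get("type") == "timeout_error":
        return "failed"  # No new output, or the API couldn't stop cleanly.
    return "not_a_timeout"


print(timeout_outcome(200, {"stop_reason": "server_timeout"}))     # stopped
print(timeout_outcome(504, {"error": {"type": "timeout_error"}}))  # failed
print(timeout_outcome(200, {"stop_reason": "end_turn"}))           # not_a_timeout
```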

## Stops with no token

When a response stops at `max_tokens`, `server_timeout`, or `pause_turn` with no token, its `stop_details` (`stopDetails` in Java and PHP, `StopDetails` in C# and Go) has a `resumption` field (`Resumption` in C# and Go) of type `unavailable`.
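
A minimal sketch of that check on a parsed JSON response follows. The helper name is hypothetical, and it reads the `type` key inside `stop_details.resumption`.

```python
PAUSING_STOPS = {"max_tokens", "server_timeout", "pause_turn"}


def stopped_without_token(response):
    """Hypothetical helper: True when a paused turn reports that it has no token."""
    if response.get("stop_reason") not in PAUSING_STOPS:
        return False
    # `or {}` handles fields that are missing or null.
    resumption = (response.get("stop_details") or {}).get("resumption") or {}
    return resumption.get("type") == "unavailable"


paused = {"stop_reason": "max_tokens", "stop_details": {"resumption": {"type": "unavailable"}}}
finished = {"stop_reason": "end_turn", "stop_details": {}}  # No `resumption` field at this stop.
print(stopped_without_token(paused))    # True
print(stopped_without_token(finished))  # False
```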

The following requests can pause only directly after a server tool call or result:

* Requests to a [model that can’t continue an incomplete block](https://platform.claude.com/docs/en/build-with-claude/resumption#feature-availability)
* Requests with a [strict tool](https://platform.claude.com/docs/en/agents-and-tools/tool-use/strict-tool-use)
* Requests with an [output format](https://platform.claude.com/docs/en/build-with-claude/structured-outputs)
* Some requests with `stop_sequences`
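
The list above can be sketched as a check that flags a request before you send it. The helper name is hypothetical. It assumes that a strict tool sets `strict` to `true` and that an output format is in `output_config.format`. You supply the set of limited models from the feature availability page.

```python
def pause_limits(body, limited_models=frozenset()):
    """Hypothetical helper: list the reasons a request might have fewer pause points."""
    reasons = []
    if body.get("model") in limited_models:
        reasons.append("model")
    if any(tool.get("strict") for tool in body.get("tools", [])):  # Assumed key.
        reasons.append("strict tool")
    if "format" in body.get("output_config", {}):  # Assumed location.
        reasons.append("output format")
    if body.get("stop_sequences"):
        reasons.append("stop_sequences")  # Applies to some requests only.
    return reasons


# Hypothetical request with one strict tool.
request = {"model": "claude-opus-5", "tools": [{"name": "lookup", "strict": True}]}
print(pause_limits(request))  # ['strict tool']
```

An empty result doesn’t guarantee a token.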

A [compaction request](https://platform.claude.com/docs/en/build-with-claude/compaction-on-demand) never gets a token. Neither does a response whose resuming request wouldn’t fit in the request size limit or the context window. A short response might not get a token. Other conditions can also prevent a token.

To continue a turn that has no token, see [The response has no token](https://platform.claude.com/docs/en/build-with-claude/resumption-troubleshooting#the-response-has-no-token).

## Cloud platforms

On a [cloud platform that supports Resumable Messages](https://platform.claude.com/docs/en/build-with-claude/resumption#feature-availability), send the beta header as [Beta features on other platforms](https://platform.claude.com/docs/en/api/beta-headers#beta-features-on-other-platforms) describes. The token counts toward the platform’s [request size limit](https://platform.claude.com/docs/en/api/overview#request-size-limits).

### Amazon Bedrock (`bedrock-mantle` and `bedrock-runtime`)

* The AWS account takes the place of the organization and the workspace in the [token’s scope](https://platform.claude.com/docs/en/build-with-claude/resumption-requests#token-lifetime-scope-and-size).
* On [Amazon Bedrock (`bedrock-runtime`)](https://platform.claude.com/docs/en/build-with-claude/claude-on-amazon-bedrock-legacy), use the InvokeModel API, with or without streaming, and not the Converse API.
* A request in an Amazon Bedrock batch inference job doesn’t get a resumption token and can’t send one.
* [Message threads](https://platform.claude.com/docs/en/build-with-claude/message-threads) are not available, with or without Resumable Messages.
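
For `bedrock-runtime`, the following sketch adapts a Messages request body for InvokeModel without sending it. The helper name is hypothetical. It assumes that InvokeModel takes the beta name in an `anthropic_beta` list and the version in `anthropic_version`, both in the body, and that the model ID and the streaming choice belong to the API call rather than the body. Confirm these details on the beta headers page.

```python
import json

BETA = "resumption-2026-10-08"


def invoke_model_body(request):
    """Hypothetical helper: build the JSON body for an InvokeModel call."""
    if "thread" in request:
        raise ValueError("Message threads are not available on Amazon Bedrock")
    # Assumption: `model` and `stream` are set by the API call, not by the body.
    body = {k: v for k, v in request.items() if k not in ("model", "stream")}
    body["anthropic_version"] = "bedrock-2023-05-31"  # Assumed version string.
    body["anthropic_beta"] = [BETA]                   # Assumed field name.
    return json.dumps(body)


payload = invoke_model_body(
    {
        "model": "claude-opus-5",
        "max_tokens": 1024,
        "messages": [{"role": "user", "content": "Hello"}],
    }
)
print(list(json.loads(payload)))
# ['max_tokens', 'messages', 'anthropic_version', 'anthropic_beta']
```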

### Claude Models on Google Cloud (Anthropic managed)

* A request can end after 30 minutes, before the default 60-minute server timeout. A request that ends this way has no resumption token.
* Set `server_timeout_minutes` to a value from 15 to 29 so that the turn can pause before the 30-minute limit.
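
If the same code targets several platforms, one option is to clamp the timeout for this one. A minimal sketch follows. The helper name is hypothetical.

```python
def clamp_timeout(body):
    """Hypothetical helper: keep the server timeout under the 30-minute limit."""
    requested = body.get("server_timeout_minutes", 60)  # 60 is the default.
    return {**body, "server_timeout_minutes": max(15, min(requested, 29))}


print(clamp_timeout({})["server_timeout_minutes"])                              # 29
print(clamp_timeout({"server_timeout_minutes": 20})["server_timeout_minutes"])  # 20
```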

### Claude Models on Google Cloud (Google managed)

* If you use [prompt caching](https://platform.claude.com/docs/en/build-with-claude/prompt-caching), order every request body so that `messages` comes before `resumption` and any other top-level [field that changes](https://platform.claude.com/docs/en/build-with-claude/resumption-requests#fields-that-can-change) during the turn.
* If you use prompt caching with the Python, Go, Java, or PHP SDK, keep `max_tokens` (`maxTokens` in PHP, `.maxTokens()` in Java, `MaxTokens` in C# and Go) the same for the whole turn instead of ordering the fields.
* The Google Cloud project takes the place of the organization and the workspace in the [token’s scope](https://platform.claude.com/docs/en/build-with-claude/resumption-requests#token-lifetime-scope-and-size).
* A request in a Google Cloud batch prediction job doesn’t get a resumption token and can’t send one.
* [Message threads](https://platform.claude.com/docs/en/build-with-claude/message-threads) are not available, with or without Resumable Messages.
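
If you build the request body yourself instead of using an SDK, the ordering rule for prompt caching can be sketched as moving the changing fields to the end. The helper name is hypothetical, and the set of changing fields is based on this page.

```python
import json

# Top-level fields that might change during a turn.
CHANGING = {
    "resumption", "max_tokens", "stream", "server_timeout_minutes", "service_tier",
    "cache_control", "thinking", "mcp_servers", "container",
}


def ordered_body(body):
    """Hypothetical helper: serialize body with the changing fields after `messages`."""
    stable = {k: v for k, v in body.items() if k not in CHANGING}
    changing = {k: v for k, v in body.items() if k in CHANGING}
    # Only top-level keys move. Nested key order, such as in `tools`, is kept.
    return json.dumps({**stable, **changing})


request = {
    "max_tokens": 1024,
    "resumption": {"type": "enabled"},
    "system": "Be brief.",
    "messages": [{"role": "user", "content": "Hello"}],
}
print(list(json.loads(ordered_body(request))))
# ['system', 'messages', 'max_tokens', 'resumption']
```

Apply the same ordering to the first request of the turn and to every resuming request.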

## More on Resumable Messages

<CardGroup cols={3}>
  <Card title="Resumable Messages" icon="book" href="https://platform.claude.com/docs/en/build-with-claude/resumption">
    Decide whether to use Resumable Messages, and resume a turn.
  </Card>

  <Card title="Resumable Messages pricing" icon="coins" href="https://platform.claude.com/docs/en/build-with-claude/resumption-pricing">
    See how the requests of a turn are billed.
  </Card>

  <Card title="Resumable Messages troubleshooting" icon="tool" href="https://platform.claude.com/docs/en/build-with-claude/resumption-troubleshooting">
    Continue a turn that has no token, or fix a request that fails.
  </Card>
</CardGroup>

## More reference

<CardGroup cols={3}>
  <Card title="Resumable Messages responses and streams" icon="code" href="https://platform.claude.com/docs/en/build-with-claude/resumption-responses">
    Response fields, stop reasons, and stream events.
  </Card>

  <Card title="Resumable Messages with other features" icon="link" href="https://platform.claude.com/docs/en/build-with-claude/resumption-special-cases">
    Rules for the SDK, tools, message threads, and the Message Batches API.
  </Card>

  <Card title="Refusals and fallback with Resumable Messages" icon="shield" href="https://platform.claude.com/docs/en/build-with-claude/resumption-refusals">
    How another model takes over a refused turn.
  </Card>
</CardGroup>