---
title: Resumable Messages responses and streams
url: https://platform.claude.com/docs/en/build-with-claude/resumption-responses
description: Look up the fields of a paused response, the stop reasons of the last response, and the stream events.
featureMetadata:
  status: beta
  betaHeader: resumption-2026-10-08
  supportedModels:
    - claude-fable-5-2
    - claude-mythos-5-2
    - claude-fable-5-1
    - claude-mythos-5-1
    - claude-fable-5
    - claude-mythos-5
    - claude-opus-5-6
    - claude-opus-5-5
    - claude-opus-5
    - claude-sonnet-5-6
    - claude-sonnet-5-5
    - claude-sonnet-5
    - claude-haiku-5-5
    - claude-opus-4-8
  supportedPlatforms:
    Claude API: beta
    Amazon Bedrock:
      availability: beta
      note: Not available in AWS GovCloud.
    Amazon Bedrock (bedrock-runtime):
      availability: beta
      note: Through InvokeModel only (not Converse). Not available in AWS GovCloud.
    Claude Platform on AWS: beta
    Claude Models on Google Cloud (Anthropic managed): beta
    Claude Models on Google Cloud (Google managed): beta
    Microsoft Foundry: beta
---

A request that enables [Resumable Messages](https://platform.claude.com/docs/en/build-with-claude/resumption) can pause with or without streaming.

Resumable Messages is a beta feature, provided under your agreement with Anthropic, such as the [Commercial Terms of Service](https://www.anthropic.com/legal/commercial-terms), and the Beta Services section of the [Service Specific Terms](https://www.anthropic.com/legal/service-specific-terms).

## Response fields

| Field | What it holds at `max_tokens` or the server timeout |
| ----- | ----- |
| `content` | The complete blocks. It’s empty when no block completed. |
| `incomplete_content` | A list that holds the incomplete block from its start. The item’s type is `incomplete_` followed by the block’s type, such as `incomplete_text`. The list is empty when the response stops between blocks. |
| `stop_details.resumption` | `{"type": "available", "token": "..."}` when you can resume. The other types are [`unavailable`](https://platform.claude.com/docs/en/build-with-claude/resumption-requests#stops-with-no-token) and, at a refusal, [`available_on_other_model`](https://platform.claude.com/docs/en/build-with-claude/resumption-refusals#retry-on-another-model). New types can be added, so check that the type is `available` instead of ruling out the other types. |

`incomplete_content` is for information only, and you can ignore it when you resume. Don’t send its items back in `messages`.
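The following minimal sketch shows one way to read these fields from a response that you parsed from JSON. The `read_paused_response` helper and the sample values are hypothetical.

```python
from typing import Any, Optional


def read_paused_response(
    response: dict[str, Any],
) -> tuple[list[dict[str, Any]], Optional[str]]:
    """Hypothetical helper: return the complete blocks and the token, if any."""
    # At a stop such as `end_turn` or `tool_use`, there is no `resumption` field.
    resumption = (response.get("stop_details") or {}).get("resumption") or {}
    # Match `available` exactly, because new types can be added.
    token = resumption["token"] if resumption.get("type") == "available" else None
    # Return only `content`, so `incomplete_content` never reaches `messages`.
    return list(response["content"]), token


# Hypothetical sample. The incomplete item shows only its type.
paused = {
    "content": [{"type": "text", "text": "A complete block."}],
    "incomplete_content": [{"type": "incomplete_text"}],
    "stop_reason": "max_tokens",
    "stop_details": {
        "type": "max_tokens",
        "resumption": {"type": "available", "token": "example-token"},
    },
}

blocks, token = read_paused_response(paused)
print(len(blocks), token)  # prints: 1 example-token
```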

## Incomplete block types

An item of `incomplete_content` has one of these types, and new types can be added:

* `incomplete_text`
* `incomplete_thinking`
* `incomplete_connector_text`
* `incomplete_tool_use`
* `incomplete_server_tool_use`
* `incomplete_mcp_tool_use`

A `redacted_thinking` block has no `incomplete_` type, so `incomplete_content` is empty when the response stops inside one.
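If you log which kind of block was cut off, you can remove the prefix instead of matching a fixed list of types. This sketch relies on an item's type being `incomplete_` and the block's type. The `interrupted_block_types` name is hypothetical.

```python
from typing import Any


def interrupted_block_types(incomplete_content: list[dict[str, Any]]) -> list[str]:
    """Hypothetical helper: name the block types that were cut off."""
    # An item's type is `incomplete_` + the block's type.
    # `removeprefix` (Python 3.9+) leaves a type without the prefix unchanged.
    return [item["type"].removeprefix("incomplete_") for item in incomplete_content]


print(interrupted_block_types([{"type": "incomplete_tool_use"}]))  # prints: ['tool_use']
print(interrupted_block_types([]))  # prints: []
```

An empty result can mean that the response stopped between blocks, or that it stopped inside a `redacted_thinking` block. Also, a stream doesn’t fill `incomplete_content`.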

## Stop reasons

With Resumable Messages enabled, every response has `stop_details`. When it has no `resumption` of type `available`, check `stop_reason`:

* **A value such as `end_turn`:** The turn ends. Follow [Handle the last response](https://platform.claude.com/docs/en/build-with-claude/resumption#handle-the-last-response).
* **`tool_use`:** Add this response’s `content` to the turn’s `assistant` message. Then, follow [Client tools](https://platform.claude.com/docs/en/build-with-claude/resumption-special-cases#client-tools), because earlier responses can have tool calls too.
* **`refusal`:** Don’t run the response’s tool calls. Follow [Refusals and fallback with Resumable Messages](https://platform.claude.com/docs/en/build-with-claude/resumption-refusals).
* **`schema_enforcement_failed`:** In this rare case, discard the response, and don’t run its tool calls. See [Troubleshooting structured outputs](https://platform.claude.com/docs/en/build-with-claude/structured-outputs/troubleshooting#schema-enforcement-failed).
* **`model_context_window_exceeded`:** See [The response has no token](https://platform.claude.com/docs/en/build-with-claude/resumption-troubleshooting#the-response-has-no-token).
* **`max_tokens`, `server_timeout`, or `pause_turn`:** `stop_details.resumption` has a type other than `available`, such as `unavailable`. See [Stops with no token](https://platform.claude.com/docs/en/build-with-claude/resumption-requests#stops-with-no-token) and [The response has no token](https://platform.claude.com/docs/en/build-with-claude/resumption-troubleshooting#the-response-has-no-token).
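These checks can be sketched as one function that looks for a token first and then reads `stop_reason`. The `next_step` name and the labels it returns are hypothetical. Treating any unlisted stop reason like `end_turn` is an assumption.

```python
from typing import Any

# Hypothetical labels for the branch of your code that handles each case.
STEP_BY_STOP_REASON = {
    "tool_use": "handle_client_tools",
    "refusal": "handle_refusal",  # Don't run the response's tool calls.
    "schema_enforcement_failed": "discard",  # Don't run its tool calls either.
    "model_context_window_exceeded": "no_token",
    "max_tokens": "no_token",
    "server_timeout": "no_token",
    "pause_turn": "no_token",
}


def next_step(response: dict[str, Any]) -> str:
    """Hypothetical helper: choose what to do after a response."""
    resumption = response["stop_details"].get("resumption") or {}
    # An `available` token means you can resume, so check it first.
    if resumption.get("type") == "available":
        return "resume"
    # Assumption: an unlisted value ends the turn, as `end_turn` does.
    return STEP_BY_STOP_REASON.get(response["stop_reason"], "handle_last_response")


stopped = {
    "stop_reason": "max_tokens",
    "stop_details": {"type": "max_tokens", "resumption": {"type": "unavailable"}},
}
print(next_step(stopped))  # prints: no_token
```

The order matters because `max_tokens` can come with or without a token, so `stop_reason` alone doesn’t tell you whether you can resume.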

## Stream events

Two event fields tell you what to keep:

* **`incomplete` on `content_block_stop`:** `true` when the block is incomplete. Leave that block out of `content`. A stream doesn’t fill `incomplete_content`.
* **`replayed` on `content_block_delta`:** `true` when the paused response already returned this output.

The SDK’s streaming helpers move an incomplete block from `content` to `incomplete_content`.
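If you read raw events without those helpers, you can make a similar split yourself. This sketch isn’t the SDK’s code. The `split_blocks` name is hypothetical.

```python
from typing import Any

Block = dict[str, Any]


def split_blocks(
    blocks: list[Block], stop_events: list[dict[str, Any]]
) -> tuple[list[Block], list[Block]]:
    """Hypothetical helper: separate complete blocks from incomplete ones.

    `blocks` is in stream order, so a block's position equals its `index`.
    """
    cut_off = {event["index"] for event in stop_events if event.get("incomplete")}
    content: list[Block] = []
    incomplete: list[Block] = []
    for index, block in enumerate(blocks):
        if index not in cut_off:
            content.append(block)
        else:
            # Leave an incomplete block out of `content`.
            incomplete.append(block)
    return content, incomplete


content, incomplete = split_blocks(
    [{"type": "text", "text": "Done."}, {"type": "text", "text": "An ind"}],
    [
        {"type": "content_block_stop", "index": 0, "incomplete": False},
        {"type": "content_block_stop", "index": 1, "incomplete": True},
    ],
)
print(incomplete)  # prints: [{'type': 'text', 'text': 'An ind'}]
```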

The paused stream ends with these events. The token is in `message_delta`:

```sse Paused stream
event: content_block_delta
data: {"type": "content_block_delta", "index": 1, "replayed": false, "delta": {"type": "text_delta", "text": "An ind"}}

event: content_block_stop
data: {"type": "content_block_stop", "index": 1, "incomplete": true}

event: message_delta
data: {"type": "message_delta", "delta": {"stop_reason": "max_tokens", "stop_sequence": null, "stop_details": {"type": "max_tokens", "resumption": {"type": "available", "token": "Er0BCkYIBxgC..."}}}, "usage": {"output_tokens": 32768}}

event: message_stop
data: {"type": "message_stop"}
```
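A minimal sketch of reading the token from raw stream lines follows. It assumes that each event’s JSON fits on one `data:` line, as in these events, so it isn’t a full server-sent events parser. The `token_from_stream` name and the token value are hypothetical.

```python
import json
from collections.abc import Iterable
from typing import Optional


def token_from_stream(lines: Iterable[str]) -> Optional[str]:
    """Hypothetical helper: find the resumption token in a stream, if any."""
    for line in lines:
        # Assumption: one complete JSON object per `data:` line.
        if not line.startswith("data:"):
            continue
        event = json.loads(line[len("data:"):])
        if event["type"] != "message_delta":
            continue
        details = event["delta"].get("stop_details") or {}
        resumption = details.get("resumption") or {}
        if resumption.get("type") == "available":
            return resumption["token"]
    return None


# Shortened sample with a placeholder token.
stream_lines = [
    "event: message_delta",
    'data: {"type": "message_delta", "delta": {"stop_reason": "max_tokens", '
    '"stop_details": {"type": "max_tokens", "resumption": '
    '{"type": "available", "token": "example-token"}}}}',
    "",
    "event: message_stop",
    'data: {"type": "message_stop"}',
]
print(token_from_stream(stream_lines))  # prints: example-token
```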

The stream of the resuming request sends the incomplete block again from its start:

```sse Stream of the resuming request
event: content_block_start
data: {"type": "content_block_start", "index": 0, "content_block": {"type": "text", "text": ""}}

event: content_block_delta
data: {"type": "content_block_delta", "index": 0, "replayed": true, "delta": {"type": "text_delta", "text": "An ind"}}

event: content_block_delta
data: {"type": "content_block_delta", "index": 0, "replayed": false, "delta": {"type": "text_delta", "text": "ex speeds up"}}
```

Each response starts at `index` 0, so build each response’s blocks separately, from every delta, including replayed ones. In your display, skip a replayed delta if you already showed that output.
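The following sketch keeps what you store separate from what you show. It handles only `text_delta` events, and it simplifies the paused stream to a single block at `index` 0. The `consume_stream` helper, its parameters, and the closing event of the resumed stream are assumptions for illustration.

```python
from collections.abc import Callable, Iterable
from typing import Any


def consume_stream(
    events: Iterable[dict[str, Any]],
    show: Callable[[str], None],
    skip_replayed: bool = True,
) -> list[dict[str, Any]]:
    """Hypothetical helper: build one response's complete blocks from text deltas."""
    blocks: dict[int, dict[str, Any]] = {}  # New per response: indexes restart at 0.
    for event in events:
        if event["type"] == "content_block_start":
            blocks[event["index"]] = dict(event["content_block"])
        elif event["type"] == "content_block_delta":
            if event["delta"]["type"] != "text_delta":
                continue  # Other delta types are out of scope for this sketch.
            text = event["delta"]["text"]
            blocks[event["index"]]["text"] += text  # Store replayed text too.
            if not (skip_replayed and event.get("replayed")):
                show(text)
        elif event["type"] == "content_block_stop" and event.get("incomplete"):
            del blocks[event["index"]]  # Leave the incomplete block out.
    return [blocks[index] for index in sorted(blocks)]


def text_delta(text: str, replayed: bool) -> dict[str, Any]:
    """Hypothetical helper: build a sample delta event for block 0."""
    delta = {"type": "text_delta", "text": text}
    return {"type": "content_block_delta", "index": 0, "replayed": replayed, "delta": delta}


start = {"type": "content_block_start", "index": 0, "content_block": {"type": "text", "text": ""}}
paused_events = [
    start,
    text_delta("An ind", False),
    {"type": "content_block_stop", "index": 0, "incomplete": True},
]
resumed_events = [
    start,
    text_delta("An ind", True),
    text_delta("ex speeds up", False),
    {"type": "content_block_stop", "index": 0, "incomplete": False},  # Assumed ending.
]

screen: list[str] = []
paused_content = consume_stream(paused_events, screen.append)
resumed_content = consume_stream(resumed_events, screen.append)
print(paused_content)  # prints: []
print(resumed_content)  # prints: [{'type': 'text', 'text': 'An index speeds up'}]
print("".join(screen))  # prints: An index speeds up
```

Pass `skip_replayed=False` when the display hasn’t shown the paused output, such as after it was cleared.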

## More on Resumable Messages

<CardGroup cols={3}>
  <Card title="Resumable Messages" icon="book" href="https://platform.claude.com/docs/en/build-with-claude/resumption">
    Decide whether to use Resumable Messages, and resume a turn.
  </Card>

  <Card title="Resumable Messages pricing" icon="coins" href="https://platform.claude.com/docs/en/build-with-claude/resumption-pricing">
    See how the requests of a turn are billed.
  </Card>

  <Card title="Resumable Messages troubleshooting" icon="tool" href="https://platform.claude.com/docs/en/build-with-claude/resumption-troubleshooting">
    Continue a turn that has no token, or fix a request that fails.
  </Card>
</CardGroup>

## More reference

<CardGroup cols={3}>
  <Card title="Resumable Messages requests and limits" icon="settings" href="https://platform.claude.com/docs/en/build-with-claude/resumption-requests">
    Fields that can change, token lifetime and size, and stops with no token.
  </Card>

  <Card title="Resumable Messages with other features" icon="link" href="https://platform.claude.com/docs/en/build-with-claude/resumption-special-cases">
    Rules for the SDK, tools, message threads, and the Message Batches API.
  </Card>

  <Card title="Refusals and fallback with Resumable Messages" icon="shield" href="https://platform.claude.com/docs/en/build-with-claude/resumption-refusals">
    How another model takes over a refused turn.
  </Card>
</CardGroup>