---
title: Resumable Messages troubleshooting
url: https://platform.claude.com/docs/en/build-with-claude/resumption-troubleshooting
description: Continue a turn that has no resumption token, and fix a resuming request that fails.
featureMetadata:
  status: beta
  betaHeader: resumption-2026-10-08
  supportedModels:
    - claude-fable-5-2
    - claude-mythos-5-2
    - claude-fable-5-1
    - claude-mythos-5-1
    - claude-fable-5
    - claude-mythos-5
    - claude-opus-5-6
    - claude-opus-5-5
    - claude-opus-5
    - claude-sonnet-5-6
    - claude-sonnet-5-5
    - claude-sonnet-5
    - claude-haiku-5-5
    - claude-opus-4-8
  supportedPlatforms:
    Claude API: beta
    Amazon Bedrock:
      availability: beta
      note: Not available in AWS GovCloud.
    Amazon Bedrock (bedrock-runtime):
      availability: beta
      note: Through InvokeModel only (not Converse). Not available in AWS GovCloud.
    Claude Platform on AWS: beta
    Claude Models on Google Cloud (Anthropic managed): beta
    Claude Models on Google Cloud (Google managed): beta
    Microsoft Foundry: beta
---

These fixes apply to a request that enables [Resumable Messages](https://platform.claude.com/docs/en/build-with-claude/resumption). If another feature’s page gives steps for the same stop, use these fixes instead.

Resumable Messages are a beta feature, provided under your agreement with Anthropic, such as the [Commercial Terms of Service](https://www.anthropic.com/legal/commercial-terms), and the Beta Services section of the [Service Specific Terms](https://www.anthropic.com/legal/service-specific-terms).

## The response has no token

When a turn is unfinished and you have no usable token, retry, start again, or ask Claude to continue. An `end_turn` or `tool_use` stop has its own steps in [Stop reasons](https://platform.claude.com/docs/en/build-with-claude/resumption-responses#stop-reasons).

If the context window is full, shorten the conversation and start again.

On a message thread, send the full conversation in a new create request unless you only add a `user` message. If a request that only adds a `user` message returns `thread_not_found`, send the full conversation in a new create request as well.
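
The thread rule can be sketched as follows. This is a minimal sketch, not SDK code: `send_on_thread`, `ThreadNotFound`, `continue_thread`, and `create` are hypothetical names that stand in for your own request code.

```python
from typing import Any, Callable

Message = dict[str, Any]


class ThreadNotFound(Exception):
    """Hypothetical exception for a `thread_not_found` error."""


def send_on_thread(
    stored: list[Message],
    conversation: list[Message],
    continue_thread: Callable[[list[Message]], Any],  # hypothetical sender
    create: Callable[[list[Message]], Any],  # hypothetical sender
) -> Any:
    """Continue the thread when possible, otherwise send a new create request."""
    added = conversation[len(stored):]
    only_adds_user = (
        conversation[: len(stored)] == stored  # earlier messages are unchanged
        and len(added) == 1
        and added[0]["role"] == "user"
    )
    if only_adds_user:
        try:
            return continue_thread(added)
        except ThreadNotFound:
            pass  # fall through to a new create request
    return create(conversation)
```

Comparing against a local copy of the thread’s messages catches the case where you removed or edited blocks, which needs the full conversation.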

Choose one of these options:

* **Retry:** Send an earlier resuming request again, with its token and its blocks, and discard the later responses. This works only until that token expires. Server tools can run again.
* **Start again:** Send the request with no token and without the blocks of the turn. Remove the turn’s output from your display.
* **Ask Claude to continue:** Send a `user` message after the complete blocks. First, follow [Prepare the turn for a new message](https://platform.claude.com/docs/en/build-with-claude/resumption-troubleshooting#prepare-the-turn-for-a-new-message).
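
The three options differ in which messages and which token you send. The following sketch shows that difference. `Attempt` and the three function names are hypothetical, and the sketch leaves out where the token goes in the request body.

```python
import copy
from dataclasses import dataclass
from typing import Any, Optional

Message = dict[str, Any]


@dataclass
class Attempt:
    """Hypothetical container for what the next request sends."""

    messages: list[Message]
    token: Optional[str] = None


def retry(earlier: Attempt) -> Attempt:
    """Resend an earlier resuming request with its token and its blocks."""
    return copy.deepcopy(earlier)


def start_again(before_turn: list[Message]) -> Attempt:
    """Send no token and none of the turn's blocks."""
    return Attempt(messages=list(before_turn))


def ask_to_continue(
    before_turn: list[Message], complete_blocks: list[dict], user_content: Any
) -> Attempt:
    """Add a user message after the complete (already prepared) blocks."""
    return Attempt(
        messages=[
            *before_turn,
            {"role": "assistant", "content": complete_blocks},
            {"role": "user", "content": user_content},
        ]
    )
```

Only the retry carries a token, so it is the only option that depends on the token’s expiry.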

For common causes, see [Stops with no token](https://platform.claude.com/docs/en/build-with-claude/resumption-requests#stops-with-no-token). On a cloud platform, see [Cloud platforms](https://platform.claude.com/docs/en/build-with-claude/resumption-requests#cloud-platforms) too.

### Prepare the turn for a new message

Claude doesn’t see the incomplete block unless you copy its text, as the last step describes. Prepare the turn before you send the request:

1. At the start of the `user` message, put a `tool_result` for each `tool_use` block, except for [skipped calls](https://platform.claude.com/docs/en/build-with-claude/resumption-refusals#fallback-blocks). After a refusal, send error results instead of running the calls.
2. Remove each `server_tool_use` or `mcp_tool_use` block that has no result and isn’t skipped.
3. Remove each `connector_text` block that no tool call or `fallback` block follows.
4. To let Claude see the incomplete text, copy it into a `text` block at the end of the `assistant` message.
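
The four steps can be sketched as one function over the turn’s complete blocks. `prepare_turn`, `run_tool`, `skipped`, and the error text are hypothetical. The sketch assumes that result blocks point to their call through `tool_use_id`, and it reads “follows” in step 3 as “appears anywhere later in the turn”.

```python
from typing import Any, Callable

Block = dict[str, Any]
SERVER_CALLS = {"server_tool_use", "mcp_tool_use"}
ANCHORS = SERVER_CALLS | {"tool_use", "fallback"}


def prepare_turn(
    blocks: list[Block],
    run_tool: Callable[[Block], str],  # hypothetical client-side tool runner
    prompt: str,
    skipped: frozenset = frozenset(),  # IDs of skipped calls
    refused: bool = False,
    partial_text: str = "",
) -> tuple[Block, Block]:
    """Return the assistant and user messages to append to the conversation."""
    # Step 1: one tool_result per tool_use block that isn't skipped.
    results = []
    for block in blocks:
        if block["type"] != "tool_use" or block["id"] in skipped:
            continue
        result = {"type": "tool_result", "tool_use_id": block["id"]}
        if refused:
            result.update(content="Not run.", is_error=True)  # don't run the call
        else:
            result["content"] = run_tool(block)
        results.append(result)

    # Step 2: drop server or MCP calls with no result, unless skipped.
    # Assumption: result blocks carry a `tool_use_id` field.
    answered = {b["tool_use_id"] for b in blocks if "tool_use_id" in b}
    with_results = [
        b for b in blocks
        if b["type"] not in SERVER_CALLS or b["id"] in answered or b["id"] in skipped
    ]

    # Step 3: drop connector_text with no tool call or fallback after it.
    # Assumption: "follows" means anywhere later in the turn.
    kept = [
        b for i, b in enumerate(with_results)
        if b["type"] != "connector_text"
        or any(later["type"] in ANCHORS for later in with_results[i + 1:])
    ]

    # Step 4: optionally let Claude see the incomplete text.
    if partial_text:
        kept.append({"type": "text", "text": partial_text})

    user_content = [*results, {"type": "text", "text": prompt}]
    return (
        {"role": "assistant", "content": kept},
        {"role": "user", "content": user_content},
    )
```

Step 3 runs on the output of step 2, because removing a call can leave a `connector_text` block with no tool call after it.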

## A resuming request fails or never returns

The API bills each retry that it serves, and a retry can run server tools again. The fix depends on how the resuming request fails:

* **429 error, 5xx error, stream `error` event, or no response:** Send the request again with the same token. This includes a 529 error with the code `resumption_token_check_unavailable`.
* **400 error with a `resumption_` code:** Use the fix in [Resumable Messages errors](https://platform.claude.com/docs/en/build-with-claude/resumption-troubleshooting#errors).
* **`thread_` code:** Follow [Thread errors](https://platform.claude.com/docs/en/build-with-claude/resumption-special-cases#thread-errors).

Each retry that the API serves generates new output. Remove the new output of a failed stream from your display.
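
A minimal retry loop might look like the following sketch. `RequestFailed`, `send`, and `discard_output` are hypothetical, and the attempt limit and exponential backoff are illustrative choices, not API requirements.

```python
import time
from typing import Any, Callable, Optional


class RequestFailed(Exception):
    """Hypothetical error. `status` is None for a stream `error` event or no response."""

    def __init__(self, status: Optional[int] = None) -> None:
        super().__init__(f"request failed: {status}")
        self.status = status


def is_retryable(status: Optional[int]) -> bool:
    """429, any 5xx (including 529), a stream error, or no response."""
    return status is None or status == 429 or 500 <= status <= 599


def resume_with_retries(
    send: Callable[[dict], Any],  # hypothetical sender
    request: dict,  # the resuming request, token included
    discard_output: Callable[[], None],  # clears the failed attempt's output
    max_attempts: int = 3,  # assumption: cap retries, since served ones are billed
    sleep: Callable[[float], None] = time.sleep,
) -> Any:
    attempt = 1
    while True:
        try:
            return send(request)  # same request and same token every time
        except RequestFailed as err:
            discard_output()
            if not is_retryable(err.status) or attempt >= max_attempts:
                raise
            sleep(2 ** attempt)  # assumption: simple exponential backoff
            attempt += 1
```

A 400 error is raised on the first attempt, because sending the same request again doesn’t fix it.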

A token arrives only at the end of a response, so you can’t resume a turn’s first request if its connection drops. Follow [Error recovery](https://platform.claude.com/docs/en/build-with-claude/streaming#error-recovery) in Streaming messages instead.

## A request on a message thread returns a `thread_` error code

Follow [Thread errors](https://platform.claude.com/docs/en/build-with-claude/resumption-special-cases#thread-errors) in Resumable Messages with other features.

## Your display shows the same output twice

In your display, skip a delta with `replayed: true` if you already showed that output. Still build the block from every delta, including replayed ones. [Stream events](https://platform.claude.com/docs/en/build-with-claude/resumption-responses#stream-events) explains why the output repeats.
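
The following sketch separates building a block from displaying it. It assumes text deltas only and that `replayed` sits on the delta object. `apply_text_deltas`, `show`, and `already_shown` are hypothetical names.

```python
from typing import Any, Callable, Iterable


def apply_text_deltas(
    deltas: Iterable[dict[str, Any]],
    show: Callable[[str], None],  # hypothetical display callback
    already_shown: bool,  # True if the display still holds the earlier output
) -> dict[str, str]:
    """Build one text block from every delta, but display repeats only once."""
    parts = []
    for delta in deltas:
        parts.append(delta["text"])  # every delta goes into the block
        # Assumption: `replayed` is a field of the delta object.
        if delta.get("replayed") and already_shown:
            continue
        show(delta["text"])
    return {"type": "text", "text": "".join(parts)}
```

Pass `already_shown=False` when the display is empty, such as after a page reload, so that the replayed output appears once.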

## Errors

If the API can’t resume the turn, it returns an error and doesn’t start the turn over. These 400 `invalid_request_error` responses have a code in `error.details.error_code`:

| Code | Cause | Fix |
| ----- | ----- | ----- |
| `resumption_request_changed` | A field, a beta header, the user profile, or a block differs from what the token allows, or `max_tokens` is too low. A [change in key order](https://platform.claude.com/docs/en/build-with-claude/resumption-requests#fields-that-can-change) can count as a difference. | Correct it and send the same token. |
| `resumption_token_invalid` | The token is malformed, or Anthropic didn’t issue it. | Send the token unchanged. |
| `resumption_token_unusable` | The token expired, the request is outside the [token’s scope](https://platform.claude.com/docs/en/build-with-claude/resumption-requests#token-lifetime-scope-and-size), or the API can’t use the token. | If the request is outside the scope, send it again from inside the scope. Otherwise, [continue without a token](https://platform.claude.com/docs/en/build-with-claude/resumption-troubleshooting#the-response-has-no-token). |
| `resumption_token_required` | The request has no token, and `messages` ends in a server tool call, a server tool result, or an incomplete `thinking` block. Or, on a message thread, a continue request from a paused response has no token and empty `messages`. | Send the token. If you have none, [continue without a token](https://platform.claude.com/docs/en/build-with-claude/resumption-troubleshooting#the-response-has-no-token). |
| `resumption_token_required` | The request has a [fallback credit](https://platform.claude.com/docs/en/build-with-claude/fallback-credit) token and no resumption token. | A fallback credit token comes from a request without Resumable Messages. Send its retry without `resumption` too. |
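
The table can be sketched as a lookup on `error.details.error_code`. `next_step`, its flags, and the returned labels are hypothetical, and the sketch assumes that you already parsed the error body as JSON.

```python
from typing import Any


def next_step(
    body: dict[str, Any],  # parsed JSON body of the 400 response
    has_token: bool,  # hypothetical flag: you hold a resumption token
    out_of_scope: bool = False,  # hypothetical flag: sent outside the token's scope
    has_fallback_credit: bool = False,  # hypothetical flag
) -> str:
    """Map a resumption error code to a hypothetical action label."""
    code = body.get("error", {}).get("details", {}).get("error_code")
    if code == "resumption_request_changed":
        return "correct_request_and_send_same_token"
    if code == "resumption_token_invalid":
        return "send_token_unchanged"
    if code == "resumption_token_unusable":
        return "resend_in_scope" if out_of_scope else "continue_without_token"
    if code == "resumption_token_required":
        # This code has two rows in the table, so check the fallback case first.
        if has_fallback_credit:
            return "retry_without_resumption"
        return "send_token" if has_token else "continue_without_token"
    return "unhandled"  # for example, a `thread_` code
```

The flags come from your own state, because the code alone doesn’t select the fix for `resumption_token_unusable` or `resumption_token_required`.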

## Debugging tips

* **Report an unexpected response:** Send its [request ID](https://platform.claude.com/docs/en/api/errors#request-id) to support.
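
A minimal sketch for reading the ID, assuming that it arrives in the `request-id` response header. `find_request_id` is a hypothetical helper.

```python
from typing import Mapping, Optional


def find_request_id(headers: Mapping[str, str]) -> Optional[str]:
    """Hypothetical helper: return the `request-id` header value, if present."""
    for name, value in headers.items():
        if name.lower() == "request-id":  # HTTP header names are case-insensitive
            return value
    return None
```

A turn can span several requests, so it can help to log the ID of each one.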

## More on Resumable Messages

<CardGroup cols={2}>
  <Card title="Resumable Messages" icon="book" href="https://platform.claude.com/docs/en/build-with-claude/resumption">
    Decide whether to use Resumable Messages, and resume a turn.
  </Card>

  <Card title="Resumable Messages pricing" icon="coins" href="https://platform.claude.com/docs/en/build-with-claude/resumption-pricing">
    See how the requests of a turn are billed.
  </Card>
</CardGroup>

## Reference

<CardGroup cols={2}>
  <Card title="Resumable Messages requests and limits" icon="settings" href="https://platform.claude.com/docs/en/build-with-claude/resumption-requests">
    Fields that can change, token lifetime and size, and stops with no token.
  </Card>

  <Card title="Resumable Messages responses and streams" icon="code" href="https://platform.claude.com/docs/en/build-with-claude/resumption-responses">
    Response fields, stop reasons, and stream events.
  </Card>

  <Card title="Resumable Messages with other features" icon="link" href="https://platform.claude.com/docs/en/build-with-claude/resumption-special-cases">
    Rules for the SDK, tools, message threads, and the Message Batches API.
  </Card>

  <Card title="Refusals and fallback with Resumable Messages" icon="shield" href="https://platform.claude.com/docs/en/build-with-claude/resumption-refusals">
    How another model takes over a refused turn.
  </Card>
</CardGroup>