---
title: Resumable Messages with other features
url: https://platform.claude.com/docs/en/build-with-claude/resumption-special-cases
description: Look up the rules for the SDK, tools, message threads, Message Batches, and other features when a request enables Resumable Messages.
featureMetadata:
  status: beta
  betaHeader: resumption-2026-10-08
  supportedModels:
    - claude-fable-5-2
    - claude-mythos-5-2
    - claude-fable-5-1
    - claude-mythos-5-1
    - claude-fable-5
    - claude-mythos-5
    - claude-opus-5-6
    - claude-opus-5-5
    - claude-opus-5
    - claude-sonnet-5-6
    - claude-sonnet-5-5
    - claude-sonnet-5
    - claude-haiku-5-5
    - claude-opus-4-8
  supportedPlatforms:
    Claude API: beta
    Amazon Bedrock:
      availability: beta
      note: Not available in AWS GovCloud.
    Amazon Bedrock (bedrock-runtime):
      availability: beta
      note: Through InvokeModel only (not Converse). Not available in AWS GovCloud.
    Claude Platform on AWS: beta
    Claude Models on Google Cloud (Anthropic managed): beta
    Claude Models on Google Cloud (Google managed): beta
    Microsoft Foundry: beta
---

These rules apply to a request that enables [Resumable Messages](https://platform.claude.com/docs/en/build-with-claude/resumption). Where another feature’s page gives steps for the same stop, follow these rules instead.

Resumable Messages are a beta feature, provided under your agreement with Anthropic, such as the [Commercial Terms of Service](https://www.anthropic.com/legal/commercial-terms), and the Beta Services section of the [Service Specific Terms](https://www.anthropic.com/legal/service-specific-terms).

## SDK helpers

The SDK accepts `resumption` in its beta Messages methods. These rules apply when you [resume a turn](https://platform.claude.com/docs/en/build-with-claude/resumption#resume-a-turn) with the SDK:

* Without automatic resuming, a [tool runner](https://platform.claude.com/docs/en/agents-and-tools/tool-use/tool-runner) stops at `max_tokens` or the server timeout.
* To resume on the [thread helper](https://platform.claude.com/docs/en/build-with-claude/message-threads#sdk-helper-handles), create a new tool runner on the thread or send a request with no messages. The helper sends the token for you.
* The [fallback middleware](https://platform.claude.com/docs/en/build-with-claude/refusals-and-fallback/client-side-fallback) returns an error for a request that enables Resumable Messages. Use [server-side fallback](https://platform.claude.com/docs/en/build-with-claude/refusals-and-fallback/server-side-fallback) where it is available.

These rules apply when the SDK [resumes automatically](https://platform.claude.com/docs/en/build-with-claude/resumption#resume-automatically):

* The tool runner and the thread helper resume a turn for you.
* When a turn reaches your limit or has no token, you get the turn as it is. An incomplete block is in [`incomplete_content`](https://platform.claude.com/docs/en/build-with-claude/resumption-responses#response-fields), and `content` can be empty.
* If a resuming request fails, the call returns its error and no token, so start the turn again.
* `usage` is the total of the turn. If more than one model served the turn, `usage` covers the last one, and `usage.iterations` covers them all.
* Automatic resuming doesn’t apply to token counting, the Message Batches API, or requests where you set `thread` (csharp, go: `Thread`) without the thread helper.
* Automatic resuming doesn’t work with the fallback middleware.
* Only the first request of a turn can [fall back on the server](https://platform.claude.com/docs/en/build-with-claude/resumption-refusals#server-side-fallback).
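
Because a turn can come back with empty `content`, code that reads the first block can fail. The following is a minimal sketch of a safer read. It reads the message as a plain dictionary. `incomplete_content` is a list that is empty when the response stops between blocks or inside a `redacted_thinking` block. The `read_turn` helper is hypothetical, not part of the SDK.

```python
def read_turn(message: dict) -> tuple[str, bool]:
    """Hypothetical helper: return the complete text and whether an incomplete block is shown."""
    # `content` can be empty, so iterate over it instead of indexing content[0].
    text = "".join(
        block["text"]
        for block in message.get("content") or []
        if block["type"] == "text"
    )
    # `incomplete_content` is empty between blocks or inside a `redacted_thinking` block.
    has_incomplete = bool(message.get("incomplete_content"))
    return text, has_incomplete
```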

## Client tools

A turn can pause inside a tool call. Don’t parse or run an incomplete call.

1. Each time the turn pauses, send each complete `tool_use` block back with the other complete blocks, without a `tool_result`.
2. When `stop_reason` is `tool_use`, run the calls from every response of the turn, apart from [skipped calls](https://platform.claude.com/docs/en/build-with-claude/resumption-refusals#fallback-blocks). The last response might hold no `tool_use` block.
3. In a new `user` message, send one `tool_result` for each call that you ran. Keep `resumption` enabled, and leave the token out.
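
Steps 2 and 3 can be sketched as follows, with requests and responses as plain dictionaries. The names `build_tool_result_request` and `run_tool` are hypothetical. The sketch covers a turn that has no skipped calls.

```python
from collections.abc import Callable


def build_tool_result_request(
    first_request: dict,
    responses: list[dict],
    run_tool: Callable[[str, dict], str],
) -> dict:
    """Hypothetical helper: run the turn's tool calls and build the next request."""
    if responses[-1]["stop_reason"] != "tool_use":
        raise ValueError("Run the calls only when stop_reason is tool_use.")

    # Read every response of the turn: the last one might hold no tool_use block.
    blocks = [block for response in responses for block in response["content"]]

    # One tool_result for each call that runs.
    results = [
        {
            "type": "tool_result",
            "tool_use_id": block["id"],
            "content": run_tool(block["name"], block["input"]),
        }
        for block in blocks
        if block["type"] == "tool_use"
    ]

    return {
        **first_request,
        "messages": [
            *first_request["messages"],
            {"role": "assistant", "content": blocks},
            {"role": "user", "content": results},
        ],
        # Keep resumption enabled, and leave the token out.
        "resumption": {"type": "enabled"},
    }
```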

## Server tools

A [`pause_turn` response](https://platform.claude.com/docs/en/agents-and-tools/tool-use/server-tools#the-server-side-loop-and-pause-turn) has `stop_details.resumption` and no incomplete block. When you [resume it with its token](https://platform.claude.com/docs/en/build-with-claude/resumption#resume-a-turn), the API runs each server tool call that has no result, apart from [skipped calls](https://platform.claude.com/docs/en/build-with-claude/resumption-refusals#fallback-blocks). If there is no token, see [The response has no token](https://platform.claude.com/docs/en/build-with-claude/resumption-troubleshooting#the-response-has-no-token).

If a response of the turn returned a [`container` object](https://platform.claude.com/docs/en/agents-and-tools/tool-use/code-execution-tool#container-reuse), send the latest container ID on each resuming request.

## Message threads

A [message thread](https://platform.claude.com/docs/en/build-with-claude/message-threads) stores the complete blocks, and you keep the token. A thread’s server storage expires long before the token does, so keep the conversation and the complete blocks too. If a turn ends with no complete block and you don’t resume it, keep its `assistant` message with empty `content` in your copy of the conversation. Send the `message-threads-2026-08-12` and `resumption-2026-10-08` beta headers on every request of the thread.

To resume, send a continue request from the latest paused response, with empty `messages` and the token. Leave `system` and `tools` out:

```json Resuming request on a thread
{
  "model": "claude-opus-5-6",
  "max_tokens": 32768,
  "messages": [],
  "thread": { "type": "continue", "previous_message_id": "msg_01XFDUDYJgAACzvnptvVoYEL" },
  "resumption": { "type": "enabled", "token": "Er0BCkYIBxgC..." }
}
```

A response on a thread might not include a token. In that case, see [The response has no token](https://platform.claude.com/docs/en/build-with-claude/resumption-troubleshooting#the-response-has-no-token).
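
The client-side bookkeeping for a thread might look like this minimal sketch. It builds the continue request from the latest paused response and keeps your own copy of each finished turn. It assumes plain dictionaries, and that a response’s `id` is the value to send as `previous_message_id`. Both function names are hypothetical.

```python
# Send both beta headers on every request of the thread.
THREAD_HEADERS = {
    "anthropic-beta": "message-threads-2026-08-12,resumption-2026-10-08",
}


def continue_request(model: str, max_tokens: int, paused: dict) -> dict:
    """Hypothetical helper: call it only for a paused response that has a token."""
    # No `system` or `tools` keys, and `messages` stays empty.
    return {
        "model": model,
        "max_tokens": max_tokens,
        "messages": [],
        # Assumption: the response `id` is the previous message ID.
        "thread": {"type": "continue", "previous_message_id": paused["id"]},
        "resumption": {
            "type": "enabled",
            "token": paused["stop_details"]["resumption"]["token"],
        },
    }


def record_turn(conversation: list[dict], responses: list[dict]) -> None:
    """Hypothetical helper: add a finished turn to your copy of the conversation."""
    blocks = [block for response in responses for block in response["content"]]
    # Keep the message even when the turn ended with no complete block.
    conversation.append({"role": "assistant", "content": blocks})
```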

### Thread errors

If the continue request returns an `error_code` that starts with `thread_`, follow the [thread error table](https://platform.claude.com/docs/en/build-with-claude/message-threads#errors), with these additions:

* To resume with the full conversation, in a new thread or without `thread`, include `system`, `tools`, the earlier turns, the complete blocks, the same token, and the same beta headers.
* The limit on [fields that can change](https://platform.claude.com/docs/en/build-with-claude/resumption-requests#fields-that-can-change) applies in a new thread too.
* If you receive a newer response, handle it as the next response of the turn. If it paused, use its token from then on.

For a `resumption_` code, a 429 error, or a 5xx error, see [Resumable Messages troubleshooting](https://platform.claude.com/docs/en/build-with-claude/resumption-troubleshooting).
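
As one way to resume with the full conversation, this minimal sketch turns a failed continue request into a request without `thread`. The `without_thread` helper and its `saved` dictionary (your copy of `system`, `tools`, the earlier turns, and the complete blocks) are hypothetical. It assumes that, as in a batch, you add no `assistant` message when no block is complete. Send the result with the same beta headers.

```python
def without_thread(failed_request: dict, saved: dict) -> dict:
    """Hypothetical helper: rebuild a continue request from your saved copy."""
    # Copy every field except `thread`, so `resumption` keeps the same token.
    request = {key: value for key, value in failed_request.items() if key != "thread"}

    # The continue request left these out, so restore them if the thread used them.
    for field in ("system", "tools"):
        if field in saved:
            request[field] = saved[field]

    messages = list(saved["messages"])
    # Assumption: skip the assistant message when no block is complete yet.
    if saved["blocks"]:
        messages.append({"role": "assistant", "content": saved["blocks"]})
    request["messages"] = messages
    return request
```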

## Message Batches

In a [Message Batch](https://platform.claude.com/docs/en/build-with-claude/batch-processing), a request that enables Resumable Messages [can pause](https://platform.claude.com/docs/en/build-with-claude/resumption#how-resumable-messages-work) before Claude finishes its turn. The batch itself doesn’t pause. You can resume the turn in a later batch:

1. Send the `resumption-2026-10-08` beta header when you create each batch. With the SDK, use the beta batch methods.

2. Add `"resumption": {"type": "enabled"}` to the `params` of each request that you might want to resume.

3. When the batch ends, look for `resumption` (csharp, go: `Resumption`) in the `stop_details` (java, php: `stopDetails`; csharp, go: `StopDetails`) of each `succeeded` result’s message. If it’s present and its `type` is `available`, the request paused, and `token` (csharp, go: `Token`) holds the resumption token.

4. As soon as you have the results, [send the token back](https://platform.claude.com/docs/en/build-with-claude/resumption#send-the-token-back) in a new batch. Don’t stream the request, because batches don’t support streaming.

   Claude needs its earlier output to continue, so end the request with one `assistant` message that holds the `content` (csharp, go: `Content`) blocks from every response in the turn. If no block is complete yet, leave that message out.

   A [token’s 24-hour lifetime](https://platform.claude.com/docs/en/build-with-claude/resumption-requests#token-lifetime-scope-and-size) starts when its response completes, not when the batch ends, so the token can expire soon after the batch ends. The token only has to be valid when you create the new batch.

5. Repeat steps 3 and 4 until the turn ends.
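
Steps 3 and 4 can be sketched as a function that turns one batch’s results into the requests for the next batch. It assumes raw result dictionaries with `custom_id` and `result`, and it reuses each `custom_id` to match a turn across batches. The names `next_batch_requests`, `first_params`, and `turn_blocks` are hypothetical.

```python
def next_batch_requests(
    results: list[dict],
    first_params: dict[str, dict],
    turn_blocks: dict[str, list[dict]],
) -> list[dict]:
    """Hypothetical helper: return one resuming request for each paused turn.

    first_params maps custom_id to the params of the turn's first request.
    turn_blocks collects each turn's blocks and is updated in place.
    """
    requests = []
    for entry in results:
        result = entry["result"]
        if result["type"] != "succeeded":
            continue  # Only a succeeded result has a message to inspect.

        custom_id = entry["custom_id"]
        message = result["message"]
        blocks = turn_blocks.setdefault(custom_id, [])
        blocks.extend(message["content"])

        resumption = (message.get("stop_details") or {}).get("resumption") or {}
        if resumption.get("type") != "available":
            continue  # The turn ended, or it stopped without a token.

        params = first_params[custom_id]
        messages = list(params["messages"])
        if blocks:  # Add no assistant message until a block is complete.
            messages.append({"role": "assistant", "content": list(blocks)})

        requests.append({
            "custom_id": custom_id,
            "params": {
                **params,
                "messages": messages,
                "resumption": {"type": "enabled", "token": resumption["token"]},
            },
        })
    return requests
```

Create a new batch from the returned list, and stop when the list is empty. Building each request from the first `params` keeps the turn’s output in a single `assistant` message, however many batches the turn spans.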

These rules also apply to batches:

* **No token:** A request can stop early without a token. See [The response has no token](https://platform.claude.com/docs/en/build-with-claude/resumption-troubleshooting#the-response-has-no-token).

* **Server timeout:** A batch request can’t set `server_timeout_minutes` (java, php: `serverTimeoutMinutes`; csharp, go: `ServerTimeoutMinutes`). At the default [server timeout](https://platform.claude.com/docs/en/build-with-claude/resumption-requests#server-timeout), it might keep running instead of stopping. If it pauses, resume it as you resume any other pause.

* **Refusals:** A refusal in a batch has no resumption token. To retry it, see [Retrying refused batch requests](https://platform.claude.com/docs/en/build-with-claude/refusals-and-fallback/examples/retrying-refused-batch-requests).

* **Retries on another model:** A batch doesn’t accept the [`available_on_other_model` token](https://platform.claude.com/docs/en/build-with-claude/resumption-refusals#retry-on-another-model) that a refusal on `/v1/messages` can return. Send that token to `/v1/messages`.

* **Changing endpoints:** Resume a turn on the endpoint where it paused.

  * If you move it between a batch and `/v1/messages`, the request might fail with [`resumption_token_unusable`](https://platform.claude.com/docs/en/build-with-claude/resumption-troubleshooting#errors).
  * A turn that sets `fallbacks` (csharp, go: `Fallbacks`) or `speed` (csharp, go: `Speed`) can’t move to a batch.
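
To catch these cases before you create a batch, you can check each resuming request first. In this minimal sketch, `batch_problems` and its arguments are hypothetical. It assumes that `available_on_other_model` is a `type` value in `stop_details.resumption` and that `fallbacks` and `speed` are top-level fields. It looks for `server_timeout_minutes` at the top level.

```python
def batch_problems(params: dict, token_type: str, paused_in_batch: bool) -> list[str]:
    """Hypothetical check: list the reasons to keep this request out of a batch."""
    problems = []
    if params.get("stream"):
        problems.append("batches don't support streaming")

    # server_timeout_minutes is a top-level request field.
    if "server_timeout_minutes" in params:
        problems.append("a batch request can't set server_timeout_minutes")

    # Assumption: this is a `type` value in stop_details.resumption.
    if token_type == "available_on_other_model":
        problems.append("send this token to /v1/messages")

    if not paused_in_batch:
        problems.append("resume on the endpoint where the turn paused")
        # Assumption: both fields are top-level request fields.
        problems.extend(
            f"a turn that sets {field} can't move to a batch"
            for field in ("fallbacks", "speed")
            if field in params
        )
    return problems
```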

## Other features

| Feature | With Resumable Messages enabled |
| ----- | ----- |
| [Thinking](https://platform.claude.com/docs/en/build-with-claude/thinking) | An incomplete `thinking` block has no signature. The signature arrives when the block completes. |
| [Forced tool use](https://platform.claude.com/docs/en/agents-and-tools/tool-use/define-tools#forcing-tool-use) | `tool_choice` applies to the whole turn, so the model that paused isn’t forced to make another call when the turn resumes. |
| [Context editing](https://platform.claude.com/docs/en/build-with-claude/context-editing) | A request with an `available` token repeats the earlier edits. It makes new edits only after a server tool result. |
| [Server-side fallback](https://platform.claude.com/docs/en/build-with-claude/refusals-and-fallback/server-side-fallback) | See [Server-side fallback rules](https://platform.claude.com/docs/en/build-with-claude/resumption-refusals#server-side-fallback) in Refusals and fallback with Resumable Messages. |
| [Token counting](https://platform.claude.com/docs/en/build-with-claude/token-counting) | The endpoint accepts `resumption`. The count includes the incomplete block, and the token stays usable. |
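
Because counting leaves the token usable, you can count a resuming request before you send it. This minimal sketch derives the token counting body from that request. The `count_tokens_body` helper is hypothetical, and the field list is an assumption apart from `resumption`, so check it against the fields that the endpoint accepts.

```python
# Assumption: a partial list of fields that the token counting endpoint accepts.
COUNT_FIELDS = (
    "model",
    "messages",
    "system",
    "tools",
    "tool_choice",
    "thinking",
    "resumption",
)


def count_tokens_body(request: dict) -> dict:
    """Hypothetical helper: keep only the listed fields, including the token."""
    return {field: request[field] for field in COUNT_FIELDS if field in request}
```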

## More on Resumable Messages

<CardGroup cols={3}>
  <Card title="Resumable Messages" icon="book" href="https://platform.claude.com/docs/en/build-with-claude/resumption">
    Decide whether to use Resumable Messages, and resume a turn.
  </Card>

  <Card title="Resumable Messages pricing" icon="coins" href="https://platform.claude.com/docs/en/build-with-claude/resumption-pricing">
    See how the requests of a turn are billed.
  </Card>

  <Card title="Resumable Messages troubleshooting" icon="tool" href="https://platform.claude.com/docs/en/build-with-claude/resumption-troubleshooting">
    Continue a turn that has no token, or fix a request that fails.
  </Card>
</CardGroup>

## More reference

<CardGroup cols={3}>
  <Card title="Resumable Messages requests and limits" icon="settings" href="https://platform.claude.com/docs/en/build-with-claude/resumption-requests">
    Fields that can change, token lifetime and size, and stops with no token.
  </Card>

  <Card title="Resumable Messages responses and streams" icon="code" href="https://platform.claude.com/docs/en/build-with-claude/resumption-responses">
    Response fields, stop reasons, and stream events.
  </Card>

  <Card title="Refusals and fallback with Resumable Messages" icon="shield" href="https://platform.claude.com/docs/en/build-with-claude/resumption-refusals">
    How another model takes over a refused turn.
  </Card>
</CardGroup>
