---
title: Batch processing
url: https://platform.claude.com/docs/en/build-with-claude/batch-processing
description: Process large volumes of Messages requests asynchronously with the Message Batches API, cutting costs by 50 percent and increasing throughput.
featureMetadata:
  status: stable
  zdr:
    eligibility: not-eligible
    note: 29-day retention; async storage required.
  supportedModels:
    - claude-fable-5-2
    - claude-mythos-5-2
    - claude-fable-5-1
    - claude-mythos-5-1
    - claude-fable-5
    - claude-mythos-5
    - claude-mythos-preview
    - claude-opus-5-6
    - claude-opus-5-5
    - claude-opus-5
    - claude-sonnet-5-6
    - claude-sonnet-5-5
    - claude-sonnet-5
    - claude-haiku-5-5
    - claude-haiku-4-5-20251001
    - claude-opus-4-8
    - claude-opus-4-7
    - claude-opus-4-6
    - claude-sonnet-4-6
    - claude-opus-4-5-20251101
  supportedPlatforms:
    Claude API: stable
    Claude Platform on AWS: stable
    Claude Models on Google Cloud (Anthropic managed): stable
---

Batch processing handles large volumes of requests efficiently. Instead of sending requests one at a time and waiting for each response, you submit many requests together and they are processed asynchronously. This pattern is particularly useful when:

* You need to process large volumes of data
* Immediate responses are not required
* You want to optimize for cost efficiency
* You’re running large-scale evaluations or analyses

The Message Batches API implements this pattern.

# Message Batches API

The Message Batches API processes large volumes of [Messages](https://platform.claude.com/docs/en/api/messages/create) requests asynchronously. It suits tasks that do not require immediate responses: most batches finish in less than 1 hour, costs are 50 percent lower, and throughput is higher.

In addition to this guide, you can [explore the API reference directly](https://platform.claude.com/docs/en/api/messages/batches/create).

## How the Message Batches API works

When you send a request to the Message Batches API:

1. The system creates a new Message Batch with the provided Messages requests.
2. The batch is then processed asynchronously, with each request handled independently.
3. You can poll for the status of the batch and retrieve results when processing has ended for all requests.
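The three steps above can be sketched as a single function. This is a minimal sketch: it assumes `client` is a Python SDK client exposing the `create`, `retrieve`, and `results` methods used later in this guide, and `run_batch`, `poll_seconds`, and `sleep` are hypothetical names introduced for illustration.

```python
import time


def run_batch(client, requests, poll_seconds=60, sleep=time.sleep):
    """Hypothetical helper: create a batch, wait for it to end, collect results."""
    # Step 1: submit all requests as one Message Batch.
    batch = client.messages.batches.create(requests=requests)

    # Step 2: processing is asynchronous, so re-check the status periodically.
    while batch.processing_status != "ended":
        sleep(poll_seconds)
        batch = client.messages.batches.retrieve(batch.id)

    # Step 3: key each result by custom_id to match it to its request.
    return {
        item.custom_id: item.result
        for item in client.messages.batches.results(batch.id)
    }
```

Collecting results into a dictionary keeps the sketch short, but it holds every result in memory; for very large batches, handle each result as it streams in.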

Batching is especially useful for bulk operations that don’t require immediate results, such as:

* Large-scale evaluations: Process thousands of test cases efficiently.
* Content moderation: Analyze large volumes of user-generated content asynchronously.
* Data analysis: Generate insights or summaries for large datasets.
* Bulk content generation: Create large amounts of text for various purposes (for example, product descriptions, article summaries).

### Batch limitations

* A Message Batch is limited to either 100,000 Message requests or 256 MB in size, whichever is reached first.
* The system processes each batch as fast as possible, and most batches complete within 1 hour. You can access batch results when all requests have completed or after 24 hours, whichever comes first. Batches expire if processing does not complete within 24 hours.
* Batch results are available for 29 days after creation. After that, you can still view the batch, but its results are no longer available for download.
* Batches are scoped to a [Workspace in the Claude Console](https://platform.claude.com/settings/workspaces). You can view all batches (and their results) that were created within the Workspace your request runs in.
* Rate limits apply to both Batches API HTTP requests and the number of requests within a batch waiting to be processed. See [Message Batches API rate limits](https://platform.claude.com/docs/en/api/rate-limits#message-batches-api). Processing might also slow down based on current demand and your request volume, in which case more requests might expire after 24 hours.
* Because of high throughput and concurrent processing, batches might go slightly over the [spend limit](https://platform.claude.com/docs/en/manage-claude/workspaces#setting-workspace-limits) configured in the Claude Console for your Workspace.
* Each batched request must have [`max_tokens`](https://platform.claude.com/docs/en/api/messages/create#create.max_tokens) of at least `1`. `max_tokens: 0` ([cache pre-warming](https://platform.claude.com/docs/en/build-with-claude/prompt-caching#pre-warming-the-cache)) is not supported inside a batch, because an ephemeral cache entry written during batch processing would likely expire before the follow-up request runs.
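If your workload exceeds the request-count or size limit, you need to split it across several batches. The following is a minimal sketch of one way to do that. It assumes that the size limit applies to the JSON request body and that 256 MB means 256,000,000 bytes (the smaller reading); `split_into_batches` is a hypothetical helper, not part of the SDK.

```python
import json

MAX_REQUESTS = 100_000
# Assumption: decimal megabytes, the more conservative reading of "256 MB".
MAX_BYTES = 256 * 1000 * 1000
# Size of the surrounding {"requests": []} wrapper.
ENVELOPE_BYTES = len(json.dumps({"requests": []}))


def split_into_batches(requests, max_requests=MAX_REQUESTS, max_bytes=MAX_BYTES):
    """Hypothetical helper: yield lists of requests that fit within both limits."""
    batch, size = [], ENVELOPE_BYTES
    for request in requests:
        # Add 2 bytes for the ", " separator between list items.
        request_size = len(json.dumps(request).encode("utf-8")) + 2
        if ENVELOPE_BYTES + request_size > max_bytes:
            raise ValueError(f"Request {request['custom_id']} is too large for a batch")
        # Start a new batch when adding this request would exceed either limit.
        if len(batch) >= max_requests or size + request_size > max_bytes:
            yield batch
            batch, size = [], ENVELOPE_BYTES
        batch.append(request)
        size += request_size
    if batch:
        yield batch
```

Because the function is a generator, only one batch is held in memory at a time when `requests` is itself a generator.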

### Supported models

All [active models](https://platform.claude.com/docs/en/models/overview) support the Message Batches API.

### What can be batched

Almost any request you can make to the Messages API can be included in a batch. This includes:

* Vision
* Tool use, including all [server tools](https://platform.claude.com/docs/en/agents-and-tools/tool-use/server-tools) (web search, web fetch, code execution, MCP connectors, advisor, and tool search)
* System messages
* Multi-turn conversations
* Extended thinking
* [Resumable Messages](https://platform.claude.com/docs/en/build-with-claude/resumption), which are in beta, to continue a long response in a later request
* Most beta features

Because each request in the batch is processed independently, you can mix different types of requests within a single batch.
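As a sketch of what mixing looks like, the list below combines a system message, a multi-turn conversation, and tool use in one batch. The `custom_id` values, the prompts, and the `get_weather` tool are hypothetical, and the tool definition assumes the usual `name`, `description`, and `input_schema` fields of the Messages API.

```python
MODEL = "claude-opus-5-6"

requests = [
    {
        # A request with a system message.
        "custom_id": "with-system",
        "params": {
            "model": MODEL,
            "max_tokens": 256,
            "system": "Answer in one sentence.",
            "messages": [{"role": "user", "content": "What is batch processing?"}],
        },
    },
    {
        # A multi-turn conversation.
        "custom_id": "multi-turn",
        "params": {
            "model": MODEL,
            "max_tokens": 256,
            "messages": [
                {"role": "user", "content": "Name a prime number."},
                {"role": "assistant", "content": "7"},
                {"role": "user", "content": "Name a larger one."},
            ],
        },
    },
    {
        # Tool use with a hypothetical tool definition.
        "custom_id": "with-tool",
        "params": {
            "model": MODEL,
            "max_tokens": 1024,
            "tools": [
                {
                    "name": "get_weather",
                    "description": "Get the current weather for a city.",
                    "input_schema": {
                        "type": "object",
                        "properties": {"city": {"type": "string"}},
                        "required": ["city"],
                    },
                }
            ],
            "messages": [{"role": "user", "content": "What is the weather in Paris?"}],
        },
    },
]
```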

A small number of Messages API parameters are **not** supported in batch requests. Including any of these returns a validation error:

| Parameter | Why |
| ----- | ----- |
| `stream: true` | Batch results come back as a single file, not a stream. |
| `speed` ([Fast mode](https://platform.claude.com/docs/en/build-with-claude/fast-mode)) | Fast mode tunes synchronous latency, which doesn’t apply to asynchronous batch processing. |
| `fallbacks` ([Server-side fallback](https://platform.claude.com/docs/en/build-with-claude/refusals-and-fallback/server-side-fallback)) | Server-side fallback doesn’t apply to batches. To retry refused requests, see [Retrying refused batch requests](https://platform.claude.com/docs/en/build-with-claude/refusals-and-fallback/examples/retrying-refused-batch-requests). |
| `max_tokens: 0` | See [Batch limitations](https://platform.claude.com/docs/en/build-with-claude/batch-processing#batch-limitations). |
| `status` on a `tool_result` block and the `wait_20261101` tool ([Async tools](https://platform.claude.com/docs/en/agents-and-tools/tool-use/async-tools)) | Async tools aren’t available in batch requests. |
| `server_timeout_minutes` ([Server timeout](https://platform.claude.com/docs/en/build-with-claude/resumption-requests#server-timeout), beta) | A batch request uses the default server timeout. |
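You can check for these parameters locally before you submit a batch. This is a minimal sketch that covers only the rows in the table above. It assumes that `speed`, `fallbacks`, and `server_timeout_minutes` are top-level keys of `params` and that the `wait_20261101` tool is identified by its `type` field; `find_unsupported` is a hypothetical helper.

```python
# Assumption: these parameters appear as top-level keys of params.
UNSUPPORTED_KEYS = ("speed", "fallbacks", "server_timeout_minutes")


def find_unsupported(params):
    """Hypothetical helper: list settings in params that batches reject."""
    problems = [key for key in UNSUPPORTED_KEYS if key in params]
    if params.get("stream") is True:
        problems.append("stream: true")
    if params.get("max_tokens") == 0:
        problems.append("max_tokens: 0")

    # Assumption: the async wait tool is identified by its "type" field.
    if any(tool.get("type") == "wait_20261101" for tool in params.get("tools", [])):
        problems.append("wait_20261101 tool")

    # Message content is either a string or a list of blocks; check only lists.
    for message in params.get("messages", []):
        content = message.get("content")
        if isinstance(content, list) and any(
            block.get("type") == "tool_result" and "status" in block
            for block in content
        ):
            problems.append("status on tool_result")
            break
    return problems


print(find_unsupported({"max_tokens": 0, "stream": True, "messages": []}))
# ['stream: true', 'max_tokens: 0']
```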

Batches can take longer than 5 minutes to process. If the requests in a batch share context and you use prompt caching, consider the [1-hour cache duration](https://platform.claude.com/docs/en/build-with-claude/prompt-caching#1-hour-cache-duration) for better cache hit rates.
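A minimal sketch of this pattern places the shared context in an identical system block on every request. It assumes the 1-hour duration is set with `"ttl": "1h"` inside `cache_control` (confirm the syntax on the prompt caching page); `build_requests`, the questions, and the placeholder text are hypothetical.

```python
def build_requests(shared_context, questions, model="claude-opus-5-6"):
    """Hypothetical helper: one request per question, all sharing a cached prefix."""
    system = [
        {
            "type": "text",
            "text": shared_context,
            # Assumption: "ttl": "1h" selects the 1-hour cache duration.
            "cache_control": {"type": "ephemeral", "ttl": "1h"},
        }
    ]
    return [
        {
            "custom_id": f"question-{index}",
            "params": {
                "model": model,
                "max_tokens": 1024,
                # The prefix must be identical across requests to be reused.
                "system": system,
                "messages": [{"role": "user", "content": question}],
            },
        }
        for index, question in enumerate(questions)
    ]


requests = build_requests(
    "<long shared document>",
    ["Summarize the document.", "List its main risks."],
)
```

Only the question varies between requests, and it comes after the cached block, so the shared prefix stays the same.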

## Pricing

All Message Batches API usage is charged at 50 percent of the standard API prices.

| Model | Batch input | Batch output |
| :---- | :---- | :---- |
| Claude Fable 5.2 | $4 / MTok | $20 / MTok |
| Claude Mythos 5.2 ([limited availability](https://support.claude.com/articles/14604842)) | $4 / MTok | $20 / MTok |
| Claude Fable 5.1 | $5 / MTok | $25 / MTok |
| Claude Mythos 5.1 ([limited availability](https://support.claude.com/articles/14604842)) | $5 / MTok | $25 / MTok |
| Claude Fable 5 | $5 / MTok | $25 / MTok |
| Claude Mythos 5 ([limited availability](https://support.claude.com/articles/14604842)) | $5 / MTok | $25 / MTok |
| Claude Opus 5.6 | $2 / MTok | $10 / MTok |
| Claude Opus 5.5 | $2 / MTok | $10 / MTok |
| Claude Opus 5 | $2.50 / MTok | $12.50 / MTok |
| Claude Opus 4.8 | $2.50 / MTok | $12.50 / MTok |
| Claude Opus 4.7 | $2.50 / MTok | $12.50 / MTok |
| Claude Opus 4.6 | $2.50 / MTok | $12.50 / MTok |
| Claude Opus 4.5 | $2.50 / MTok | $12.50 / MTok |
| Claude Opus 4.1 ([retired, except on Claude Models on Google Cloud (Google managed) and Bedrock](https://platform.claude.com/docs/en/about-claude/model-deprecations)) | $7.50 / MTok | $37.50 / MTok |
| Claude Opus 4 ([retired, except on Claude Models on Google Cloud (Google managed)](https://platform.claude.com/docs/en/about-claude/model-deprecations)) | $7.50 / MTok | $37.50 / MTok |
| Claude Sonnet 5.6 | $1 / MTok | $5 / MTok |
| Claude Sonnet 5.5 | $1 / MTok | $5 / MTok |
| Claude Sonnet 5 | $1 / MTok | $5 / MTok |
| Claude Sonnet 4.6 | $1.50 / MTok | $7.50 / MTok |
| Claude Sonnet 4.5 ([retired, except on Amazon Bedrock (bedrock-runtime)](https://platform.claude.com/docs/en/about-claude/model-deprecations)) | $1.50 / MTok | $7.50 / MTok |
| Claude Sonnet 4 ([retired, except on Claude Models on Google Cloud (Google managed)](https://platform.claude.com/docs/en/about-claude/model-deprecations)) | $1.50 / MTok | $7.50 / MTok |
| Claude Haiku 5.5 (for prompts up to 100,000 tokens) | $0.05 / MTok | $0.25 / MTok |
| Claude Haiku 5.5 (for prompts over 100,000 tokens) | $0.25 / MTok | $1.25 / MTok |
| Claude Haiku 4.5 | $0.50 / MTok | $2.50 / MTok |

* **MTok:** Million tokens. $5 / MTok is $5 for every million tokens.
* **Limited availability:** Available only to organizations verified through Anthropic’s verification programs, such as the [Cyber Verification Program](https://support.claude.com/articles/14604842). To request access, apply to the program that covers your use case.
* **Retired:** May still be available on other cloud platforms. See [Model deprecations](https://platform.claude.com/docs/en/about-claude/model-deprecations) for more.
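To estimate the cost of a batch, multiply input and output tokens by the matching per-MTok rate. The sketch below uses the Claude Opus 5.6 row of the table; the request count and token averages are hypothetical, and prompt caching is ignored.

```python
def estimate_cost(input_tokens, output_tokens, input_rate, output_rate):
    """Hypothetical helper: return the cost in dollars, given rates in $ / MTok."""
    return (
        input_tokens / 1_000_000 * input_rate
        + output_tokens / 1_000_000 * output_rate
    )


# Hypothetical workload: 10,000 requests averaging 2,000 input and 500 output tokens.
request_count = 10_000
batch_cost = estimate_cost(
    input_tokens=request_count * 2_000,
    output_tokens=request_count * 500,
    input_rate=2,    # Claude Opus 5.6 batch input
    output_rate=10,  # Claude Opus 5.6 batch output
)
# Batch prices are 50 percent of standard prices, so standard cost is double.
standard_cost = batch_cost * 2

print(f"Batch: ${batch_cost:.2f}, standard: ${standard_cost:.2f}")
# Batch: $90.00, standard: $180.00
```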

## How to use the Message Batches API

### Prepare and create your batch

A Message Batch is a list of requests to create a Message. Each request contains:

* A unique [`custom_id`](https://platform.claude.com/docs/en/api/messages/batches/create#create.requests.custom_id) that identifies the Messages request. It must be 1 to 64 characters long and contain only alphanumeric characters, hyphens, and underscores (matching `^[a-zA-Z0-9_-]{1,64}$`).
* A [`params`](https://platform.claude.com/docs/en/api/messages/batches/create#create.requests.params) object with the standard [Messages API](https://platform.claude.com/docs/en/api/messages/create) parameters.

You can [create a batch](https://platform.claude.com/docs/en/api/messages/batches/create) by passing this list into the `requests` parameter:

<CodeGroup>
  ```bash cURL
  curl https://api.anthropic.com/v1/messages/batches \
    -H "x-api-key: $ANTHROPIC_API_KEY" \
    -H "anthropic-version: 2026-10-21" \
    -H "content-type: application/json" \
    -d '{
      "requests": [
        {
          "custom_id": "my-first-request",
          "params": {
            "model": "claude-opus-5-6",
            "max_tokens": 1024,
            "messages": [
              {"role": "user", "content": "Hello, world"}
            ]
          }
        },
        {
          "custom_id": "my-second-request",
          "params": {
            "model": "claude-opus-5-6",
            "max_tokens": 1024,
            "messages": [
              {"role": "user", "content": "Hi again, friend"}
            ]
          }
        }
      ]
    }'
  ```

  ```bash CLI
  ant messages:batches create <<'YAML'
  requests:
    - custom_id: my-first-request
      params:
        model: claude-opus-5-6
        max_tokens: 1024
        messages:
          - role: user
            content: Hello, world
    - custom_id: my-second-request
      params:
        model: claude-opus-5-6
        max_tokens: 1024
        messages:
          - role: user
            content: Hi again, friend
  YAML
  ```

  ```python Python
  import anthropic
  from anthropic.types.message_create_params import MessageCreateParamsNonStreaming
  from anthropic.types.messages.batch_create_params import Request

  client = anthropic.Anthropic()

  message_batch = client.messages.batches.create(
      requests=[
          Request(
              custom_id="my-first-request",
              params=MessageCreateParamsNonStreaming(
                  model="claude-opus-5-6",
                  max_tokens=1024,
                  messages=[
                      {
                          "role": "user",
                          "content": "Hello, world",
                      }
                  ],
              ),
          ),
          Request(
              custom_id="my-second-request",
              params=MessageCreateParamsNonStreaming(
                  model="claude-opus-5-6",
                  max_tokens=1024,
                  messages=[
                      {
                          "role": "user",
                          "content": "Hi again, friend",
                      }
                  ],
              ),
          ),
      ]
  )

  print(message_batch)
  ```

  ```typescript TypeScript
  import Anthropic from "@anthropic-ai/sdk";

  const client = new Anthropic();

  const messageBatch = await client.messages.batches.create({
    requests: [
      {
        custom_id: "my-first-request",
        params: {
          model: "claude-opus-5-6",
          max_tokens: 1024,
          messages: [{ role: "user", content: "Hello, world" }]
        }
      },
      {
        custom_id: "my-second-request",
        params: {
          model: "claude-opus-5-6",
          max_tokens: 1024,
          messages: [{ role: "user", content: "Hi again, friend" }]
        }
      }
    ]
  });

  console.log(messageBatch);
  ```

  ```csharp C#
  using Anthropic;
  using Anthropic.Models.Messages;
  using Anthropic.Models.Messages.Batches;

  AnthropicClient client = new();

  var batch = await client.Messages.Batches.Create(new BatchCreateParams
  {
      Requests =
      [
          new()
          {
              CustomID = "my-first-request",
              Params = new()
              {
                  Model = Model.ClaudeOpus5_6,
                  MaxTokens = 1024,
                  Messages = [new UserMessageParam { Content = "Hello, world" }]
              }
          },
          new()
          {
              CustomID = "my-second-request",
              Params = new()
              {
                  Model = Model.ClaudeOpus5_6,
                  MaxTokens = 1024,
                  Messages = [new UserMessageParam { Content = "Hi again, friend" }]
              }
          }
      ]
  });

  Console.WriteLine(batch);
  ```

  ```go Go
  client := anthropic.NewClient()

  batch, _ := client.Messages.Batches.New(context.Background(),
  	anthropic.MessageBatchNewParams{
  		Requests: []anthropic.MessageBatchNewParamsRequest{
  			{
  				CustomID: "my-first-request",
  				Params: anthropic.MessageBatchNewParamsRequestParams{
  					Model:     anthropic.ModelClaudeOpus5_6,
  					MaxTokens: 1024,
  					Messages: []anthropic.MessageParam{
  						anthropic.NewUserMessage(
  							anthropic.NewTextBlock("Hello, world"),
  						),
  					},
  				},
  			},
  			{
  				CustomID: "my-second-request",
  				Params: anthropic.MessageBatchNewParamsRequestParams{
  					Model:     anthropic.ModelClaudeOpus5_6,
  					MaxTokens: 1024,
  					Messages: []anthropic.MessageParam{
  						anthropic.NewUserMessage(
  							anthropic.NewTextBlock("Hi again, friend"),
  						),
  					},
  				},
  			},
  		},
  	})

  fmt.Println(batch.ID)
  ```

  ```java Java
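  import com.anthropic.client.AnthropicClient;
  import com.anthropic.client.okhttp.AnthropicOkHttpClient;
  import com.anthropic.models.messages.Model;
  import com.anthropic.models.messages.batches.BatchCreateParams;
  import com.anthropic.models.messages.batches.MessageBatch;
  // ...
  AnthropicClient client = AnthropicOkHttpClient.fromEnv();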

  BatchCreateParams params = BatchCreateParams.builder()
      .addRequest(
          BatchCreateParams.Request.builder()
              .customId("my-first-request")
              .params(
                  BatchCreateParams.Request.Params.builder()
                      .model(Model.CLAUDE_OPUS_5_6)
                      .maxTokens(1024)
                      .addUserMessage("Hello, world")
                      .build()
              )
              .build()
      )
      .addRequest(
          BatchCreateParams.Request.builder()
              .customId("my-second-request")
              .params(
                  BatchCreateParams.Request.Params.builder()
                      .model(Model.CLAUDE_OPUS_5_6)
                      .maxTokens(1024)
                      .addUserMessage("Hi again, friend")
                      .build()
              )
              .build()
      )
      .build();

  MessageBatch messageBatch = client.messages().batches().create(params);

  System.out.println(messageBatch);
  ```

  ```php PHP
  use Anthropic\Client;

  $client = new Client();

  $batch = $client->messages->batches->create(
      requests: [
          [
              'custom_id' => 'my-first-request',
              'params' => [
                  'model' => 'claude-opus-5-6',
                  'max_tokens' => 1024,
                  'messages' => [
                      ['role' => 'user', 'content' => 'Hello, world']
                  ]
              ]
          ],
          [
              'custom_id' => 'my-second-request',
              'params' => [
                  'model' => 'claude-opus-5-6',
                  'max_tokens' => 1024,
                  'messages' => [
                      ['role' => 'user', 'content' => 'Hi again, friend']
                  ]
              ]
          ]
      ],
  );

  echo $batch->id;
  ```

  ```ruby Ruby
  require "anthropic"

  client = Anthropic::Client.new

  batch = client.messages.batches.create(
    requests: [
      {
        custom_id: "my-first-request",
        params: {
          model: Anthropic::Model::CLAUDE_OPUS_5_6,
          max_tokens: 1024,
          messages: [
            { role: "user", content: "Hello, world" }
          ]
        }
      },
      {
        custom_id: "my-second-request",
        params: {
          model: Anthropic::Model::CLAUDE_OPUS_5_6,
          max_tokens: 1024,
          messages: [
            { role: "user", content: "Hi again, friend" }
          ]
        }
      }
    ]
  )

  puts batch
  ```

  ```rust Rust
  use anthropic::types::messages::{
      MessageParam, Model,
      batches::{BatchCreateRequest, BatchCreateRequestParams},
  };

  let client = anthropic::Client::from_env()?;

  let prompts = [
      ("my-first-request", "Hello, world"),
      ("my-second-request", "Hi again, friend"),
  ];
  let requests = prompts.map(|(custom_id, prompt)| {
      let question = MessageParam::user(prompt);
      let params = BatchCreateRequestParams::new(Model::ClaudeOpus5_6, [question], 1024);
      BatchCreateRequest::builder()
          .custom_id(custom_id)
          .params(params)
          .build()
  });

  let message_batch = client.messages().batches().create(requests).await?;
  println!("{message_batch:#?}");
  ```
</CodeGroup>

In this example, two separate requests are batched together for asynchronous processing. Each request has a unique `custom_id` and contains the standard parameters you’d use for a Messages API call.
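When you generate `custom_id` values programmatically, it can help to check the format and uniqueness rules before submitting. This is a minimal sketch using the pattern given above; `check_custom_ids` is a hypothetical helper, not an SDK function.

```python
import re

CUSTOM_ID_PATTERN = re.compile(r"[a-zA-Z0-9_-]{1,64}")


def check_custom_ids(requests):
    """Hypothetical helper: raise ValueError on a malformed or duplicate custom_id."""
    seen = set()
    for request in requests:
        custom_id = request["custom_id"]
        # fullmatch requires the whole string to match the pattern.
        if not CUSTOM_ID_PATTERN.fullmatch(custom_id):
            raise ValueError(f"Invalid custom_id: {custom_id!r}")
        if custom_id in seen:
            raise ValueError(f"Duplicate custom_id: {custom_id!r}")
        seen.add(custom_id)


check_custom_ids([{"custom_id": "my-first-request"}, {"custom_id": "my-second-request"}])
```

The sketch uses `fullmatch` because in Python a trailing `$` also matches just before a final newline, which would let an ID ending in a newline pass.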

<Tip>
  **Test your batch requests with the Messages API**

  The API validates the `params` object of each request asynchronously and returns validation errors only after the entire batch has finished processing. To catch mistakes earlier, verify your request shape with the [Messages API](https://platform.claude.com/docs/en/api/messages/create) first.
</Tip>
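One way to apply this tip is to send a small sample of your `params` objects synchronously before creating the batch. In this minimal sketch, `find_rejected_samples` and its arguments are hypothetical: `send` is any callable that makes a Messages API call, and `error_type` is the exception it raises for an invalid request.

```python
def find_rejected_samples(requests, send, error_type, sample_size=3):
    """Hypothetical helper: map custom_id to the error for each rejected sample."""
    rejected = {}
    for request in requests[:sample_size]:
        try:
            # Send the same params through the synchronous Messages API.
            send(**request["params"])
        except error_type as error:
            rejected[request["custom_id"]] = str(error)
    return rejected
```

With the Python SDK, you might pass `client.messages.create` as `send` and `anthropic.BadRequestError` as `error_type`. These sample calls are regular Messages API calls at standard prices, and they don’t catch parameters that only batches reject.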

When a batch is first created, the response has a processing status of `in_progress`.

```json Output
{
  "id": "msgbatch_01HkcTjaV5uDC8jWR4ZsDV8d",
  "type": "message_batch",
  "processing_status": "in_progress",
  "request_counts": {
    "processing": 2,
    "succeeded": 0,
    "errored": 0,
    "canceled": 0,
    "expired": 0
  },
  "ended_at": null,
  "created_at": "2024-09-24T18:37:24.100435Z",
  "expires_at": "2024-09-25T18:37:24.100435Z",
  "cancel_initiated_at": null,
  "results_url": null
}
```
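The timestamps in this response determine two deadlines: when the batch expires and when its results stop being downloadable. The sketch below derives both from the sample output. It assumes the 29-day retention window is counted from `created_at`; `parse_timestamp` is a hypothetical helper.

```python
from datetime import datetime, timedelta


def parse_timestamp(value):
    """Hypothetical helper: parse a UTC timestamp that ends in "Z"."""
    # Python versions before 3.11 don't accept the "Z" suffix in fromisoformat.
    return datetime.fromisoformat(value.replace("Z", "+00:00"))


created_at = parse_timestamp("2024-09-24T18:37:24.100435Z")
expires_at = parse_timestamp("2024-09-25T18:37:24.100435Z")

processing_window = expires_at - created_at
# Assumption: the 29-day retention window starts at created_at.
results_deadline = created_at + timedelta(days=29)

print(processing_window)        # 1 day, 0:00:00
print(results_deadline.date())  # 2024-10-23
```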

### Tracking your batch

The Message Batch’s [`processing_status`](https://platform.claude.com/docs/en/api/messages/batches/retrieve#message_batch.processing_status) field indicates the batch’s current processing stage. It starts as `in_progress` and updates to `ended` once all requests in the batch have finished processing and results are ready. You can monitor your batch in the [Console](https://platform.claude.com/workspaces/default/messages/batches) or with the [retrieval endpoint](https://platform.claude.com/docs/en/api/messages/batches/retrieve) (`messages/batches/retrieve`).

#### Polling for Message Batch completion

To poll a Message Batch, you need its `id`, which is returned when you create the batch and when you list batches. Check the batch status periodically until processing has ended:

<CodeGroup>
  ```bash cURL
  # Check the status; repeat until processing_status is "ended"
  curl "https://api.anthropic.com/v1/messages/batches/$MESSAGE_BATCH_ID" \
    -H "x-api-key: $ANTHROPIC_API_KEY" \
    -H "anthropic-version: 2026-10-21"
  ```

  ```bash CLI
  # Check the status; repeat until processing_status is "ended"
  ant messages:batches retrieve --message-batch-id "$MESSAGE_BATCH_ID"
  ```

  ```python Python
  import time

  import anthropic

  client = anthropic.Anthropic()

  MESSAGE_BATCH_ID = "msgbatch_01HkcTjaV5uDC8jWR4ZsDV8d"

  message_batch = None
  while True:
      message_batch = client.messages.batches.retrieve(MESSAGE_BATCH_ID)
      if message_batch.processing_status == "ended":
          break

      print(f"Batch {MESSAGE_BATCH_ID} is still processing...")
      time.sleep(60)
  print(message_batch)
  ```

  ```typescript TypeScript
  import Anthropic from "@anthropic-ai/sdk";

  const client = new Anthropic();

  const messageBatchId = "msgbatch_01HkcTjaV5uDC8jWR4ZsDV8d";

  let messageBatch;
  while (true) {
    messageBatch = await client.messages.batches.retrieve(messageBatchId);
    if (messageBatch.processing_status === "ended") {
      break;
    }

    console.log(`Batch ${messageBatchId} is still processing... waiting`);
    await new Promise((resolve) => setTimeout(resolve, 60_000));
  }
  console.log(messageBatch);
  ```

  ```csharp C#
  using Anthropic;
  using Anthropic.Models.Messages.Batches;

  AnthropicClient client = new();
  string messageBatchId = Environment.GetEnvironmentVariable("MESSAGE_BATCH_ID");

  MessageBatch messageBatch = null;
  while (true)
  {
      messageBatch = await client.Messages.Batches.Retrieve(messageBatchId);
      if (messageBatch.ProcessingStatus == "ended")
      {
          break;
      }

      Console.WriteLine($"Batch {messageBatchId} is still processing...");
      await Task.Delay(60000);
  }
  Console.WriteLine(messageBatch);
  ```

  ```go Go
  client := anthropic.NewClient()
  messageBatchID := os.Getenv("MESSAGE_BATCH_ID")

  var messageBatch *anthropic.MessageBatch
  for {
  	var err error
  	messageBatch, err = client.Messages.Batches.Get(context.TODO(), messageBatchID, anthropic.MessageBatchGetParams{})
  	if err != nil {
  		log.Fatal(err)
  	}
  	if messageBatch.ProcessingStatus == "ended" {
  		break
  	}

  	fmt.Printf("Batch %s is still processing...\n", messageBatchID)
  	time.Sleep(60 * time.Second)
  }
  fmt.Println(messageBatch)
  ```

  ```java Java
  import com.anthropic.client.AnthropicClient;
  import com.anthropic.client.okhttp.AnthropicOkHttpClient;
  import com.anthropic.models.messages.batches.MessageBatch;
  // ...
  AnthropicClient client = AnthropicOkHttpClient.fromEnv();
  String messageBatchId = "msgbatch_01HkcTjaV5uDC8jWR4ZsDV8d";

  MessageBatch messageBatch = null;
  while (true) {
      messageBatch = client.messages().batches().retrieve(messageBatchId);
      if (messageBatch.processingStatus().equals(MessageBatch.ProcessingStatus.ENDED)) {
          break;
      }

      System.out.println("Batch " + messageBatchId + " is still processing...");
      Thread.sleep(60000);
  }
  System.out.println(messageBatch);
  ```

  ```php PHP
  use Anthropic\Client;

  $client = new Client();
  $messageBatchId = getenv('MESSAGE_BATCH_ID');

  $messageBatch = null;
  while (true) {
      $messageBatch = $client->messages->batches->retrieve(
          messageBatchID: $messageBatchId,
      );
      if ($messageBatch->processingStatus === 'ended') {
          break;
      }

      echo "Batch {$messageBatchId} is still processing...\n";
      sleep(60);
  }
  echo json_encode($messageBatch, JSON_PRETTY_PRINT);
  ```

  ```ruby Ruby
  require "anthropic"

  client = Anthropic::Client.new

  message_batch_id = ENV["MESSAGE_BATCH_ID"]
  message_batch = nil
  loop do
    message_batch = client.messages.batches.retrieve(message_batch_id)
    break if message_batch.processing_status == :ended

    puts "Batch #{message_batch_id} is still processing..."
    sleep 60
  end
  puts message_batch
  ```

  ```rust Rust
  let client = anthropic::Client::from_env()?;

  let batch_id = "msgbatch_01HkcTjaV5uDC8jWR4ZsDV8d";

  let message_batch = loop {
      let batch = client.messages().batches().retrieve(batch_id).await?;
      if batch.processing_status == MessageBatchProcessingStatus::Ended {
          break batch;
      }

      println!("Batch {batch_id} is still processing...");
      tokio::time::sleep(Duration::from_secs(60)).await;
  };
  println!("{message_batch:#?}");
  ```
</CodeGroup>
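The SDK loops above poll at a fixed 60-second interval with no time limit. As a variation, the sketch below uses capped exponential backoff and a timeout, so small batches are picked up sooner and the loop can’t run forever. `wait_for_batch` and its defaults are hypothetical, including the 25-hour timeout (the 24-hour expiration plus an assumed margin); `retrieve` is any callable that returns the batch for a given `id`.

```python
import time


def wait_for_batch(
    retrieve,
    batch_id,
    timeout=25 * 60 * 60,  # Assumption: 24-hour expiration plus a 1-hour margin.
    first_delay=5,
    max_delay=60,
    sleep=time.sleep,
):
    """Hypothetical helper: poll until the batch ends or the timeout is reached."""
    deadline = time.monotonic() + timeout
    delay = first_delay
    while True:
        batch = retrieve(batch_id)
        if batch.processing_status == "ended":
            return batch
        # Stop if the next wait would go past the deadline.
        if time.monotonic() + delay > deadline:
            raise TimeoutError(f"Batch {batch_id} did not end within {timeout} seconds")
        sleep(delay)
        # Double the delay after each check, up to max_delay.
        delay = min(delay * 2, max_delay)
```

With the Python SDK, you might call `wait_for_batch(client.messages.batches.retrieve, MESSAGE_BATCH_ID)`.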

### Listing all Message Batches

You can list all Message Batches in your Workspace using the [list endpoint](https://platform.claude.com/docs/en/api/messages/batches/list). Results are paginated. The SDKs and the CLI fetch additional pages as needed:

<CodeGroup>
  ```bash cURL
  # Fetches one page. While the response's has_more is true, pass its
  # last_id as after_id to fetch the next page. (The SDKs and the CLI
  # perform automatic pagination.)
  curl -s "https://api.anthropic.com/v1/messages/batches?limit=20" \
    -H "x-api-key: $ANTHROPIC_API_KEY" \
    -H "anthropic-version: 2026-10-21"
  ```

  ```bash CLI
  # Automatically fetches more pages as needed
  ant messages:batches list --limit 20
  ```

  ```python Python
  import anthropic

  client = anthropic.Anthropic()

  # Automatically fetches more pages as needed.
  for message_batch in client.messages.batches.list(limit=20):
      print(message_batch)
  ```

  ```typescript TypeScript
  import Anthropic from "@anthropic-ai/sdk";

  const client = new Anthropic();

  // Automatically fetches more pages as needed.
  for await (const messageBatch of client.messages.batches.list({
    limit: 20
  })) {
    console.log(messageBatch);
  }
  ```

  ```csharp C#
  using Anthropic;
  using Anthropic.Models.Messages.Batches;

  AnthropicClient client = new();

  var parameters = new BatchListParams
  {
      Limit = 20
  };

  // Automatically fetches more pages as needed
  var page = await client.Messages.Batches.List(parameters);
  await foreach (var messageBatch in page.Paginate())
  {
      Console.WriteLine(messageBatch);
  }
  ```

  ```go Go
  client := anthropic.NewClient()

  // Automatically fetches more pages as needed
  iter := client.Messages.Batches.ListAutoPaging(context.TODO(), anthropic.MessageBatchListParams{
  	Limit: anthropic.Int(20),
  })

  for iter.Next() {
  	messageBatch := iter.Current()
  	fmt.Println(messageBatch)
  }

  if err := iter.Err(); err != nil {
  	log.Fatal(err)
  }
  ```

  ```java Java
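  import com.anthropic.client.AnthropicClient;
  import com.anthropic.client.okhttp.AnthropicOkHttpClient;
  import com.anthropic.models.messages.batches.BatchListParams;
  import com.anthropic.models.messages.batches.MessageBatch;
  // ...
  AnthropicClient client = AnthropicOkHttpClient.fromEnv();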

  // Automatically fetches more pages as needed
  for (MessageBatch messageBatch : client
      .messages()
      .batches()
      .list(BatchListParams.builder()
          .limit(20)
          .build())
      .autoPager()) {
      System.out.println(messageBatch);
  }
  ```

  ```php PHP
  use Anthropic\Client;

  $client = new Client();

  // Automatically fetches more pages as needed
  foreach ($client->messages->batches->list(limit: 20)->pagingEachItem() as $messageBatch) {
      echo $messageBatch->id . "\n";
  }
  ```

  ```ruby Ruby
  require "anthropic"

  client = Anthropic::Client.new

  # Automatically fetches more pages as needed
  client.messages.batches.list(limit: 20).auto_paging_each do |message_batch|
    puts message_batch
  end
  ```

  ```rust Rust
  let client = anthropic::Client::from_env()?;

  // Automatically fetches more pages as needed.
  let params = BatchListParams::new().limit(20);
  let mut batches = client.messages().batches().list(params).auto_pager();
  while let Some(message_batch) = batches.try_next().await? {
      println!("{message_batch:#?}");
  }
  ```
</CodeGroup>
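If you call the HTTP API without an SDK, you follow the cursor yourself, as described in the cURL tab: while `has_more` is true, pass `last_id` as `after_id`. This minimal sketch assumes each page lists its batches under a `data` key; `fetch_page` and `list_all_batches` are hypothetical helpers.

```python
import json
import os
from urllib.parse import urlencode
from urllib.request import Request, urlopen


def fetch_page(query):
    """Hypothetical helper: fetch one page from the list endpoint."""
    request = Request(
        "https://api.anthropic.com/v1/messages/batches?" + urlencode(query),
        headers={
            "x-api-key": os.environ["ANTHROPIC_API_KEY"],
            "anthropic-version": "2026-10-21",
        },
    )
    with urlopen(request) as response:
        return json.load(response)


def list_all_batches(fetch=fetch_page, limit=20):
    """Hypothetical helper: yield every batch, one page at a time."""
    query = {"limit": limit}
    while True:
        page = fetch(query)
        # Assumption: the batches on each page are under the "data" key.
        yield from page["data"]
        if not page["has_more"]:
            return
        # Continue after the last batch on the current page.
        query = {"limit": limit, "after_id": page["last_id"]}
```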

### Retrieving batch results

Once batch processing has ended, each Messages request in the batch has a result. There are four result types:

| Result type | Description |
| ----- | ----- |
| `succeeded` | Request was successful. Includes the message result. |
| `errored` | Request encountered an error and a message was not created. Possible errors include invalid requests and internal server errors. You aren’t billed for these requests. |
| `canceled` | User canceled the batch before this request could be sent to the model. You aren’t billed for these requests. |
| `expired` | Batch reached its 24-hour expiration before this request could be sent to the model. You aren’t billed for these requests. |
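These result types suggest different follow-up actions. The sketch below sorts lines of a `.jsonl` results file into groups. It assumes the raw JSON nests the error type at `result.error.error.type`, as the SDK examples in this section do; `triage_results`, the group names, and the retry policy are hypothetical.

```python
import json


def triage_results(lines):
    """Hypothetical helper: group custom_ids by the follow-up action they need."""
    groups = {"succeeded": [], "fix": [], "retry": [], "canceled": []}
    for line in lines:
        if not line.strip():
            continue  # Skip blank lines.
        item = json.loads(line)
        result = item["result"]
        if result["type"] == "succeeded":
            group = "succeeded"
        elif result["type"] == "canceled":
            # Resubmit only if the cancellation no longer applies.
            group = "canceled"
        elif (
            result["type"] == "errored"
            # Assumption: the error type is nested at result.error.error.type.
            and result["error"]["error"]["type"] == "invalid_request_error"
        ):
            # The request body must be fixed before it is sent again.
            group = "fix"
        else:
            # Other errors and expired requests can be resubmitted as they are.
            group = "retry"
        groups[group].append(item["custom_id"])
    return groups
```

Passing an open file object as `lines` reads the results one line at a time, and only the IDs are kept in memory.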

If you use [structured outputs](https://platform.claude.com/docs/en/build-with-claude/structured-outputs), check the stop reason before you use a `succeeded` result. In rare cases, the result might not match your schema. On models later than Claude 5.5, the stop reason can indicate when this happens. To learn more, see [Troubleshooting structured outputs](https://platform.claude.com/docs/en/build-with-claude/structured-outputs/troubleshooting#schema-enforcement-failed).
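A conservative way to do this check is to accept only an expected stop reason and set everything else aside for review. This minimal sketch assumes a `succeeded` result holds its message under `message`, with `stop_reason` and `content` fields, and that `end_turn` marks a normal completion; `parse_structured_result` is a hypothetical helper.

```python
import json


def parse_structured_result(result):
    """Hypothetical helper: return parsed JSON, or None if the result needs review."""
    if result["type"] != "succeeded":
        return None
    message = result["message"]
    # Assumption: "end_turn" is the only stop reason treated as a normal completion.
    if message["stop_reason"] != "end_turn":
        return None
    # Join the text blocks and ignore any other block types.
    text = "".join(
        block["text"] for block in message["content"] if block["type"] == "text"
    )
    try:
        return json.loads(text)
    except json.JSONDecodeError:
        return None
```

The function checks only that the output is valid JSON; validating it against your schema is a separate step.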

If you use Resumable Messages, a `succeeded` result can be a paused turn. [Check for a pause and resume the turn](https://platform.claude.com/docs/en/build-with-claude/resumption-special-cases#message-batches) promptly, because its resumption token can expire soon after the batch ends.

The batch’s [`request_counts`](https://platform.claude.com/docs/en/api/messages/batches/retrieve#message_batch.request_counts) object reports how many requests are still processing and how many ended with each result type.
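After processing ends, these counts give a quick summary before you download any results. The sketch below assumes the five counts add up to the total number of requests in the batch; `summarize_counts` and the sample numbers are hypothetical.

```python
def summarize_counts(request_counts):
    """Hypothetical helper: summarize request_counts for an ended batch."""
    # Assumption: the five counts add up to the number of requests in the batch.
    total = sum(request_counts.values())
    # Errored, canceled, and expired requests aren't billed.
    unbilled = sum(request_counts[key] for key in ("errored", "canceled", "expired"))
    success_rate = request_counts["succeeded"] / total if total else 0.0
    return {"total": total, "unbilled": unbilled, "success_rate": success_rate}


# Hypothetical counts for a batch of 100 requests.
summary = summarize_counts(
    {"processing": 0, "succeeded": 95, "errored": 3, "canceled": 0, "expired": 2}
)
print(summary)  # {'total': 100, 'unbilled': 5, 'success_rate': 0.95}
```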

You can download batch results from the [`results_url`](https://platform.claude.com/docs/en/api/messages/batches/retrieve#message_batch.results_url) property on the Message Batch and, if your organization’s permissions allow, from the Console. Because the results can be large, [stream them](https://platform.claude.com/docs/en/api/messages/batches/results) rather than downloading them all at once.

<CodeGroup>
  ```bash cURL
  # Streams the batch's .jsonl results, one result on each line.
  # For per-result handling (retries, validation errors), use the Anthropic SDK.
  curl "https://api.anthropic.com/v1/messages/batches/msgbatch_01HkcTjaV5uDC8jWR4ZsDV8d/results" \
    -H "anthropic-version: 2026-10-21" \
    -H "x-api-key: $ANTHROPIC_API_KEY"
  ```

  ```bash CLI
  # Prints one result on each line, for example `{"custom_id":"test-1","result":{"type":"succeeded",…}}`.
  # For per-result handling (retries, validation errors), use the Anthropic SDK
  # examples in the other tabs.
  ant messages:batches results \
    --message-batch-id msgbatch_01HkcTjaV5uDC8jWR4ZsDV8d \
    --format jsonl
  ```

  ```python Python
  import anthropic

  client = anthropic.Anthropic()

  # Stream results file in memory-efficient chunks, processing one at a time
  for result in client.messages.batches.results(
      "msgbatch_01HkcTjaV5uDC8jWR4ZsDV8d",
  ):
      outcome = result.result
      match outcome.type:
          case "succeeded":
              print(f"Success! {result.custom_id}")
          case "errored":
              if outcome.error.error.type == "invalid_request_error":
                  # Request body must be fixed before re-sending request
                  print(f"Validation error {result.custom_id}")
              else:
                  # Request can be retried directly
                  print(f"Server error {result.custom_id}")
          case "canceled":
              print(f"Request canceled {result.custom_id}")
          case "expired":
              print(f"Request expired {result.custom_id}")
  ```

  ```typescript TypeScript
  import Anthropic from "@anthropic-ai/sdk";

  const client = new Anthropic();

  // Stream results file in memory-efficient chunks, processing one at a time
  for await (const result of await client.messages.batches.results(
    "msgbatch_01HkcTjaV5uDC8jWR4ZsDV8d"
  )) {
    switch (result.result.type) {
      case "succeeded":
        console.log(`Success! ${result.custom_id}`);
        break;
      case "errored":
        if (result.result.error.error.type === "invalid_request_error") {
          // Request body must be fixed before re-sending request
          console.log(`Validation error: ${result.custom_id}`);
        } else {
          // Request can be retried directly
          console.log(`Server error: ${result.custom_id}`);
        }
        break;
      case "canceled":
        console.log(`Request canceled: ${result.custom_id}`);
        break;
      case "expired":
        console.log(`Request expired: ${result.custom_id}`);
        break;
    }
  }
  ```

  ```csharp C#
  AnthropicClient client = new();

  await foreach (var result in client.Messages.Batches.ResultsStreaming("msgbatch_01HkcTjaV5uDC8jWR4ZsDV8d"))
  {
      switch (result.Result.Type.Raw())
      {
          case "succeeded":
              Console.WriteLine($"Success! {result.CustomID}");
              break;
          case "errored":
              if (result.Result.TryPickErrored(out var errored)
                  && errored.Error.Error.Type.Raw() == "invalid_request_error")
              {
                  Console.WriteLine($"Validation error: {result.CustomID}");
              }
              else
              {
                  Console.WriteLine($"Server error: {result.CustomID}");
              }
              break;
          case "canceled":
              Console.WriteLine($"Request canceled: {result.CustomID}");
              break;
          case "expired":
              Console.WriteLine($"Request expired: {result.CustomID}");
              break;
      }
  }
  ```

  ```go Go
  client := anthropic.NewClient()

  stream := client.Messages.Batches.ResultsStreaming(context.TODO(), "msgbatch_01HkcTjaV5uDC8jWR4ZsDV8d", anthropic.MessageBatchResultsParams{})

  for stream.Next() {
  	result := stream.Current()

  	switch variant := result.Result.AsAny().(type) {
  	case anthropic.MessageBatchSucceededResult:
  		fmt.Printf("Success! %s\n", result.CustomID)
  	case anthropic.MessageBatchErroredResult:
  		fmt.Printf("Error: %s - %s\n", result.CustomID, variant.Error.Error.Message)
  	case anthropic.MessageBatchCanceledResult:
  		fmt.Printf("Request canceled: %s\n", result.CustomID)
  	case anthropic.MessageBatchExpiredResult:
  		fmt.Printf("Request expired: %s\n", result.CustomID)
  	}
  }

  if err := stream.Err(); err != nil {
  	log.Fatal(err)
  }
  ```

  ```java Java
  import com.anthropic.core.http.StreamResponse;
  import com.anthropic.models.messages.batches.BatchResultsParams;
  import com.anthropic.models.messages.batches.MessageBatchIndividualResponse;
  // ...
          AnthropicClient client = AnthropicOkHttpClient.fromEnv();

          // Stream results file in memory-efficient chunks, processing one at a time
          try (
              StreamResponse<MessageBatchIndividualResponse> streamResponse = client
                  .messages()
                  .batches()
                  .resultsStreaming(
                      BatchResultsParams.builder()
                          .messageBatchId("msgbatch_01HkcTjaV5uDC8jWR4ZsDV8d")
                          .build()
                  )
          ) {
              streamResponse
                  .stream()
                  .forEach(result -> {
                      switch (result.result().type().value()) {
                          case SUCCEEDED -> System.out.println("Success! " + result.customId());
                          case ERRORED -> {
                              if (result.result().asErrored().error().error().isInvalidRequestError()) {
                                  // Request body must be fixed before re-sending request
                                  System.out.println("Validation error: " + result.customId());
                              } else {
                                  // Request can be retried directly
                                  System.out.println("Server error: " + result.customId());
                              }
                          }
                          case CANCELED -> System.out.println("Request canceled: " + result.customId());
                          case EXPIRED -> System.out.println("Request expired: " + result.customId());
                      }
                  });
          }
  ```

  ```php PHP
  use Anthropic\Client;
  use Anthropic\Messages\Batches\MessageBatchCanceledResult;
  use Anthropic\Messages\Batches\MessageBatchErroredResult;
  use Anthropic\Messages\Batches\MessageBatchExpiredResult;
  use Anthropic\Messages\Batches\MessageBatchSucceededResult;

  $client = new Client();

  foreach ($client->messages->batches->resultsStream(messageBatchID: 'msgbatch_01HkcTjaV5uDC8jWR4ZsDV8d') as $result) {
      switch (true) {
          case $result->result instanceof MessageBatchSucceededResult:
              echo "Success! {$result->customID}\n";
              break;
          case $result->result instanceof MessageBatchErroredResult:
              if ($result->result->error->error->type === 'invalid_request_error') {
                  // Request body must be fixed before re-sending request
                  echo "Validation error: {$result->customID}\n";
              } else {
                  // Request can be retried directly
                  echo "Server error: {$result->customID}\n";
              }
              break;
          case $result->result instanceof MessageBatchCanceledResult:
              echo "Request canceled: {$result->customID}\n";
              break;
          case $result->result instanceof MessageBatchExpiredResult:
              echo "Request expired: {$result->customID}\n";
              break;
      }
  }
  ```

  ```ruby Ruby
  client = Anthropic::Client.new

  client.messages.batches.results_streaming("msgbatch_01HkcTjaV5uDC8jWR4ZsDV8d").each do |result|
    outcome = result.result
    case outcome
    when Anthropic::Models::Messages::MessageBatchSucceededResult
      puts "Success! #{result.custom_id}"
    when Anthropic::Models::Messages::MessageBatchErroredResult
      if outcome.error.error.type == :invalid_request_error
        puts "Validation error: #{result.custom_id}"
      else
        puts "Server error: #{result.custom_id}"
      end
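    when Anthropic::Models::Messages::MessageBatchCanceledResult
      puts "Request canceled: #{result.custom_id}"
    when Anthropic::Models::Messages::MessageBatchExpiredResult
      puts "Request expired: #{result.custom_id}"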
    end
  end
  ```

  ```rust Rust
  let client = anthropic::Client::from_env()?;

  let batch_id = "msgbatch_01HkcTjaV5uDC8jWR4ZsDV8d";

  // Stream results file in memory-efficient chunks, processing one at a time
  let mut results = client.messages().batches().results(batch_id).await?;
  while let Some(entry) = results.try_next().await? {
      let custom_id = entry.custom_id;
      match entry.result {
          MessageBatchResult::Succeeded(_) => println!("Success! {custom_id}"),
          MessageBatchResult::Errored(result) => match result.error.error {
              // Request body must be fixed before re-sending request
              ErrorObject::InvalidRequest(_) => println!("Validation error {custom_id}"),
              // Request can be retried directly
              _ => println!("Server error {custom_id}"),
          },
          MessageBatchResult::Expired(_) => println!("Request expired {custom_id}"),
          _ => {}
      }
  }
  ```
</CodeGroup>

The results are in `.jsonl` format, where each line is a valid JSON object representing the result of a single request in the Message Batch. You can handle each streamed result differently depending on its `custom_id` and result type. Here is an example set of results:

```jsonl .jsonl file
{"custom_id":"my-second-request","result":{"type":"succeeded","message":{"id":"msg_014VwiXbi91y3JMjcpyGBHX5","type":"message","role":"assistant","model":"claude-opus-5-6","content":[{"type":"text","text":"Hello again! It's nice to see you. How can I assist you today? Is there anything specific you'd like to chat about or any questions you have?"}],"stop_reason":"end_turn","stop_sequence":null,"usage":{"input_tokens":11,"output_tokens":36}}}}
{"custom_id":"my-first-request","result":{"type":"succeeded","message":{"id":"msg_01FqfsLoHwgeFbguDgpz48m7","type":"message","role":"assistant","model":"claude-opus-5-6","content":[{"type":"text","text":"Hello! How can I assist you today? Feel free to ask me any questions or let me know if there's anything you'd like to chat about."}],"stop_reason":"end_turn","stop_sequence":null,"usage":{"input_tokens":10,"output_tokens":34}}}}
```
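
If you save the raw `.jsonl` file instead of using an SDK, you can still process it one line at a time. The following is a minimal sketch that extracts the text of each succeeded result, assuming the line shape shown in the example results. The helper name `iter_texts` and the shortened sample lines are hypothetical.

```python
import json
from collections.abc import Iterable, Iterator


def iter_texts(lines: Iterable[str]) -> Iterator[tuple[str, str]]:
    """Hypothetical helper: yield (custom_id, text) for each succeeded result."""
    for line in lines:
        if not line.strip():
            continue  # Skip blank lines, such as a trailing newline
        entry = json.loads(line)
        result = entry["result"]
        if result["type"] != "succeeded":
            continue  # Skip results that did not succeed
        # A message can contain several content blocks; keep only the text blocks
        text = "".join(
            block["text"]
            for block in result["message"]["content"]
            if block["type"] == "text"
        )
        yield entry["custom_id"], text


# Hypothetical, shortened sample lines
sample = [
    '{"custom_id":"a","result":{"type":"succeeded","message":{"content":[{"type":"text","text":"Hello!"}]}}}',
    '{"custom_id":"b","result":{"type":"expired"}}',
]

for custom_id, text in iter_texts(sample):
    print(custom_id, text)  # a Hello!
```

An open file object is also an iterable of lines, so passing one to `iter_texts` keeps only one result in memory at a time.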

If a request errored, its `result.error` field contains the standard [error shape](https://platform.claude.com/docs/en/api/errors#error-shapes).
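
The error type is nested one level deeper, at `result.error.error.type`. The following sketch uses it to separate requests that need a fix from requests that can be resubmitted unchanged. The `triage` helper, the bucket names, and the sample entries are hypothetical, and treating `canceled` and `expired` requests as retryable is an assumption you might want to adjust.

```python
def triage(entries: list[dict]) -> dict[str, list[str]]:
    """Hypothetical helper: group custom_id values by the follow-up they need."""
    buckets: dict[str, list[str]] = {"done": [], "fix": [], "retry": []}
    for entry in entries:
        result = entry["result"]
        if result["type"] == "succeeded":
            bucket = "done"
        elif (
            result["type"] == "errored"
            and result["error"]["error"]["type"] == "invalid_request_error"
        ):
            bucket = "fix"  # The request body must change before re-sending
        else:
            # Assumption: other errors, canceled, and expired requests are resubmitted as-is
            bucket = "retry"
        buckets[bucket].append(entry["custom_id"])
    return buckets


# Hypothetical parsed results
entries = [
    {"custom_id": "a", "result": {"type": "succeeded"}},
    {
        "custom_id": "b",
        "result": {
            "type": "errored",
            "error": {"type": "error", "error": {"type": "invalid_request_error"}},
        },
    },
    {"custom_id": "c", "result": {"type": "expired"}},
]

print(triage(entries))  # {'done': ['a'], 'fix': ['b'], 'retry': ['c']}
```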

Batch results use the API version of the request that created the batch.

<Tip>
  **Batch results might not match input order**

  Batch results can be returned in any order, regardless of the order of the requests when the batch was created. In the preceding example, the result for the second request is returned before the first. Always use the `custom_id` field to match results with their requests.
</Tip>
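
One way to match results to requests is to index the results by `custom_id` and then walk the original request list. This is a minimal sketch that assumes you kept the submitted requests; the `pair_results` helper and the sample data are hypothetical.

```python
def pair_results(requests: list[dict], results: list[dict]) -> list[tuple]:
    """Hypothetical helper: return (request, result) pairs in submission order."""
    by_id = {entry["custom_id"]: entry["result"] for entry in results}
    # .get() returns None when no result was found for a request
    return [(request, by_id.get(request["custom_id"])) for request in requests]


# Hypothetical data: results arrive in a different order than the requests
requests = [{"custom_id": "my-first-request"}, {"custom_id": "my-second-request"}]
results = [
    {"custom_id": "my-second-request", "result": {"type": "expired"}},
    {"custom_id": "my-first-request", "result": {"type": "succeeded"}},
]

for request, result in pair_results(requests, results):
    print(request["custom_id"], result["type"])
# my-first-request succeeded
# my-second-request expired
```

Pairing by position, for example with `zip(requests, results)`, would attach the wrong result to each request in this data.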

### Canceling a Message Batch

Use the [cancel endpoint](https://platform.claude.com/docs/en/api/messages/batches/cancel) to cancel a Message Batch that is still processing. Immediately after cancellation, the batch’s `processing_status` is `canceling`. You can use the polling technique described earlier to wait until cancellation is finalized. A canceled batch finishes with a status of `ended` and might contain partial results for requests that were processed before cancellation.

<CodeGroup>
  ```bash cURL
  curl -X POST "https://api.anthropic.com/v1/messages/batches/$MESSAGE_BATCH_ID/cancel" \
    -H "x-api-key: $ANTHROPIC_API_KEY" \
    -H "anthropic-version: 2026-10-21"
  ```

  ```bash CLI
  ant messages:batches cancel --message-batch-id "$MESSAGE_BATCH_ID"
  ```

  ```python Python
  import anthropic

  client = anthropic.Anthropic()

  MESSAGE_BATCH_ID = "msgbatch_01HkcTjaV5uDC8jWR4ZsDV8d"

  message_batch = client.messages.batches.cancel(
      MESSAGE_BATCH_ID,
  )
  print(message_batch)
  ```

  ```typescript TypeScript
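  import Anthropic from "@anthropic-ai/sdk";

  const client = new Anthropic();

  const MESSAGE_BATCH_ID = "msgbatch_01HkcTjaV5uDC8jWR4ZsDV8d";

  const messageBatch = await client.messages.batches.cancel(MESSAGE_BATCH_ID);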
  console.log(messageBatch);
  ```

  ```csharp C#
  AnthropicClient client = new();
  string messageBatchId = Environment.GetEnvironmentVariable("MESSAGE_BATCH_ID");

  var messageBatch = await client.Messages.Batches.Cancel(messageBatchId);
  Console.WriteLine(messageBatch);
  ```

  ```go Go
  client := anthropic.NewClient()
  messageBatchID := os.Getenv("MESSAGE_BATCH_ID")

  messageBatch, err := client.Messages.Batches.Cancel(context.TODO(), messageBatchID, anthropic.MessageBatchCancelParams{})
  if err != nil {
  	log.Fatal(err)
  }
  fmt.Println(messageBatch)
  ```

  ```java Java
  import com.anthropic.models.messages.batches.*;
  // ...
          AnthropicClient client = AnthropicOkHttpClient.fromEnv();

          MessageBatch messageBatch = client
              .messages()
              .batches()
              .cancel("msgbatch_01HkcTjaV5uDC8jWR4ZsDV8d");
          System.out.println(messageBatch);
  ```

  ```php PHP
  $client = new Client();

  $messageBatch = $client->messages->batches->cancel(
      messageBatchID: 'msgbatch_example_id',
  );
  echo $messageBatch;
  ```

  ```ruby Ruby
  client = Anthropic::Client.new

  message_batch_id = ENV.fetch("MESSAGE_BATCH_ID")
  message_batch = client.messages.batches.cancel(message_batch_id)
  puts message_batch
  ```

  ```rust Rust
  let client = anthropic::Client::from_env()?;

  let batch_id = "msgbatch_01HkcTjaV5uDC8jWR4ZsDV8d";

  let message_batch = client.messages().batches().cancel(batch_id).await?;
  println!("{message_batch:#?}");
  ```
</CodeGroup>

The response shows the batch in a `canceling` state:

```json Output
{
  "id": "msgbatch_013Zva2CMHLNnXjNJJKqJ2EF",
  "type": "message_batch",
  "processing_status": "canceling",
  "request_counts": {
    "processing": 2,
    "succeeded": 0,
    "errored": 0,
    "canceled": 0,
    "expired": 0
  },
  "ended_at": null,
  "created_at": "2024-09-24T18:37:24.100435Z",
  "expires_at": "2024-09-25T18:37:24.100435Z",
  "cancel_initiated_at": "2024-09-24T18:39:03.114875Z",
  "results_url": null
}
```
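
Because `results_url` is still `null` in this state, wait for the batch to reach `ended` before reading partial results. The following is a minimal polling sketch. The `wait_until_ended` helper, its default interval and poll limit, and the simulated responses are hypothetical; it assumes only that the retrieved batch exposes `processing_status`.

```python
import time
from collections.abc import Callable
from types import SimpleNamespace
from typing import Any


def wait_until_ended(
    retrieve: Callable[[], Any],
    interval_s: float = 60.0,  # Assumed polling interval
    max_polls: int = 120,  # Assumed upper bound so the loop cannot run forever
) -> Any:
    """Hypothetical helper: poll until the batch's processing_status is 'ended'."""
    for _ in range(max_polls):
        batch = retrieve()
        if batch.processing_status == "ended":
            return batch
        time.sleep(interval_s)
    raise TimeoutError("Batch did not end within the polling limit")


# Simulated retrieve responses, so the sketch runs without calling the API
responses = iter(
    SimpleNamespace(processing_status=status)
    for status in ["canceling", "canceling", "ended"]
)
batch = wait_until_ended(lambda: next(responses), interval_s=0)
print(batch.processing_status)  # ended
```

With the Python SDK, you could pass `lambda: client.messages.batches.retrieve(MESSAGE_BATCH_ID)` as `retrieve`.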

### Using prompt caching with Message Batches

The Message Batches API supports prompt caching, which can reduce costs and processing time for batch requests. The pricing discounts from prompt caching and Message Batches can stack, so using both features together can save more than using either alone. However, because batch requests are processed asynchronously and concurrently, cache hits are provided on a best-effort basis. Cache hit rates typically range from 30 percent to 98 percent, depending on traffic patterns.
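
To see how the hit rate affects the stacked discount, the following sketch estimates the cost of the cached input tokens relative to the standard input price. The 50 percent batch discount comes from this guide. The cache read multiplier (0.05 on Claude Opus 5.6) and the 5-minute cache write multiplier (1.25) come from the pricing page, and these multipliers stack with the batch discount. The cache read multiplier differs by model, so check current pricing for your model. As a simplification, the sketch treats every miss as a cache write. The `relative_cost` helper is hypothetical.

```python
BATCH_MULTIPLIER = 0.5  # 50 percent batch discount
CACHE_READ_MULTIPLIER = 0.05  # Claude Opus 5.6 cache read
CACHE_WRITE_MULTIPLIER = 1.25  # 5-minute cache write


def relative_cost(hit_rate: float) -> float:
    """Hypothetical helper: cost of cached tokens as a fraction of the standard input price."""
    # Simplification: hits pay the read price and every miss pays the write price
    blended = hit_rate * CACHE_READ_MULTIPLIER + (1 - hit_rate) * CACHE_WRITE_MULTIPLIER
    # The batch discount stacks with the cache multipliers
    return BATCH_MULTIPLIER * blended


for rate in (0.30, 0.98):
    print(f"{rate:.0%} hit rate: {relative_cost(rate):.4f}")
# 30% hit rate: 0.4450
# 98% hit rate: 0.0370
```

With these values, caching beats an uncached batch (0.5) once the hit rate exceeds about 21 percent.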

To maximize the likelihood of cache hits in your batch requests:

1. Include identical `cache_control` blocks in every Message request within your batch.
2. Maintain a steady stream of requests to prevent cache entries from expiring after their 5-minute lifetime.
3. Structure your requests to share as much cached content as possible.

The following example uses prompt caching in a batch:

<CodeGroup>
  ```bash cURL
  curl https://api.anthropic.com/v1/messages/batches \
    -H "x-api-key: $ANTHROPIC_API_KEY" \
    -H "anthropic-version: 2026-10-21" \
    -H "content-type: application/json" \
    -d '{
      "requests": [
        {
          "custom_id": "my-first-request",
          "params": {
            "model": "claude-opus-5-6",
            "max_tokens": 1024,
            "system": [
              {
                "type": "text",
                "text": "You are an AI assistant tasked with analyzing literary works. Your goal is to provide insightful commentary on themes, characters, and writing style.\n"
              },
              {
                "type": "text",
                "text": "<the entire contents of Pride and Prejudice>",
                "cache_control": {"type": "ephemeral"}
              }
            ],
            "messages": [
              {"role": "user", "content": "Analyze the major themes in Pride and Prejudice."}
            ]
          }
        },
        {
          "custom_id": "my-second-request",
          "params": {
            "model": "claude-opus-5-6",
            "max_tokens": 1024,
            "system": [
              {
                "type": "text",
                "text": "You are an AI assistant tasked with analyzing literary works. Your goal is to provide insightful commentary on themes, characters, and writing style.\n"
              },
              {
                "type": "text",
                "text": "<the entire contents of Pride and Prejudice>",
                "cache_control": {"type": "ephemeral"}
              }
            ],
            "messages": [
              {"role": "user", "content": "Write a summary of Pride and Prejudice."}
            ]
          }
        }
      ]
    }'
  ```

  ```bash CLI
  ant messages:batches create <<'YAML'
  requests:
    - custom_id: my-first-request
      params:
        model: claude-opus-5-6
        max_tokens: 1024
        system:
          - type: text
            text: >
              You are an AI assistant tasked with analyzing literary works. Your
              goal is to provide insightful commentary on themes, characters, and
              writing style.
          - type: text
            text: "<the entire contents of Pride and Prejudice>"
            cache_control:
              type: ephemeral
        messages:
          - role: user
            content: Analyze the major themes in Pride and Prejudice.
    - custom_id: my-second-request
      params:
        model: claude-opus-5-6
        max_tokens: 1024
        system:
          - type: text
            text: >
              You are an AI assistant tasked with analyzing literary works. Your
              goal is to provide insightful commentary on themes, characters, and
              writing style.
          - type: text
            text: "<the entire contents of Pride and Prejudice>"
            cache_control:
              type: ephemeral
        messages:
          - role: user
            content: Write a summary of Pride and Prejudice.
  YAML
  ```

  ```python Python
  import anthropic
  from anthropic.types.message_create_params import MessageCreateParamsNonStreaming
  from anthropic.types.messages.batch_create_params import Request

  client = anthropic.Anthropic()

  message_batch = client.messages.batches.create(
      requests=[
          Request(
              custom_id="my-first-request",
              params=MessageCreateParamsNonStreaming(
                  model="claude-opus-5-6",
                  max_tokens=1024,
                  system=[
                      {
                          "type": "text",
                          "text": "You are an AI assistant tasked with analyzing literary works. Your goal is to provide insightful commentary on themes, characters, and writing style.\n",
                      },
                      {
                          "type": "text",
                          "text": "<the entire contents of Pride and Prejudice>",
                          "cache_control": {"type": "ephemeral"},
                      },
                  ],
                  messages=[
                      {
                          "role": "user",
                          "content": "Analyze the major themes in Pride and Prejudice.",
                      }
                  ],
              ),
          ),
          Request(
              custom_id="my-second-request",
              params=MessageCreateParamsNonStreaming(
                  model="claude-opus-5-6",
                  max_tokens=1024,
                  system=[
                      {
                          "type": "text",
                          "text": "You are an AI assistant tasked with analyzing literary works. Your goal is to provide insightful commentary on themes, characters, and writing style.\n",
                      },
                      {
                          "type": "text",
                          "text": "<the entire contents of Pride and Prejudice>",
                          "cache_control": {"type": "ephemeral"},
                      },
                  ],
                  messages=[
                      {
                          "role": "user",
                          "content": "Write a summary of Pride and Prejudice.",
                      }
                  ],
              ),
          ),
      ]
  )
  ```

  ```typescript TypeScript
  import Anthropic from "@anthropic-ai/sdk";

  const client = new Anthropic();

  const messageBatch = await client.messages.batches.create({
    requests: [
      {
        custom_id: "my-first-request",
        params: {
          model: "claude-opus-5-6",
          max_tokens: 1024,
          system: [
            {
              type: "text",
              text: "You are an AI assistant tasked with analyzing literary works. Your goal is to provide insightful commentary on themes, characters, and writing style.\n"
            },
            {
              type: "text",
              text: "<the entire contents of Pride and Prejudice>",
              cache_control: { type: "ephemeral" }
            }
          ],
          messages: [
            { role: "user", content: "Analyze the major themes in Pride and Prejudice." }
          ]
        }
      },
      {
        custom_id: "my-second-request",
        params: {
          model: "claude-opus-5-6",
          max_tokens: 1024,
          system: [
            {
              type: "text",
              text: "You are an AI assistant tasked with analyzing literary works. Your goal is to provide insightful commentary on themes, characters, and writing style.\n"
            },
            {
              type: "text",
              text: "<the entire contents of Pride and Prejudice>",
              cache_control: { type: "ephemeral" }
            }
          ],
          messages: [{ role: "user", content: "Write a summary of Pride and Prejudice." }]
        }
      }
    ]
  });
  ```

  ```csharp C#
  using Anthropic;
  using Anthropic.Models.Messages;
  using Anthropic.Models.Messages.Batches;

  AnthropicClient client = new();

  var messageBatch = await client.Messages.Batches.Create(new BatchCreateParams
  {
      Requests =
      [
          new()
          {
              CustomID = "my-first-request",
              Params = new()
              {
                  Model = Model.ClaudeOpus5_6,
                  MaxTokens = 1024,
                  System = new List<TextBlockParam>
                  {
                      new()
                      {
                          Text = "You are an AI assistant tasked with analyzing literary works. Your goal is to provide insightful commentary on themes, characters, and writing style.\n"
                      },
                      new()
                      {
                          Text = "<the entire contents of Pride and Prejudice>",
                          CacheControl = new()
                      }
                  },
                  Messages =
                  [
                      new UserMessageParam { Content = "Analyze the major themes in Pride and Prejudice." }
                  ]
              }
          },
          new()
          {
              CustomID = "my-second-request",
              Params = new()
              {
                  Model = Model.ClaudeOpus5_6,
                  MaxTokens = 1024,
                  System = new List<TextBlockParam>
                  {
                      new()
                      {
                          Text = "You are an AI assistant tasked with analyzing literary works. Your goal is to provide insightful commentary on themes, characters, and writing style.\n"
                      },
                      new()
                      {
                          Text = "<the entire contents of Pride and Prejudice>",
                          CacheControl = new()
                      }
                  },
                  Messages =
                  [
                      new UserMessageParam { Content = "Write a summary of Pride and Prejudice." }
                  ]
              }
          }
      ]
  });
  ```

  ```go Go
  client := anthropic.NewClient()

  messageBatch, err := client.Messages.Batches.New(context.TODO(), anthropic.MessageBatchNewParams{
  	Requests: []anthropic.MessageBatchNewParamsRequest{
  		{
  			CustomID: "my-first-request",
  			Params: anthropic.MessageBatchNewParamsRequestParams{
  				Model:     anthropic.ModelClaudeOpus5_6,
  				MaxTokens: 1024,
  				System: []anthropic.TextBlockParam{
  					{
  						Text: "You are an AI assistant tasked with analyzing literary works. Your goal is to provide insightful commentary on themes, characters, and writing style.\n",
  					},
  					{
  						Text:         "<the entire contents of Pride and Prejudice>",
  						CacheControl: anthropic.NewCacheControlEphemeralParam(),
  					},
  				},
  				Messages: []anthropic.MessageParam{
  					anthropic.NewUserMessage(anthropic.NewTextBlock("Analyze the major themes in Pride and Prejudice.")),
  				},
  			},
  		},
  		{
  			CustomID: "my-second-request",
  			Params: anthropic.MessageBatchNewParamsRequestParams{
  				Model:     anthropic.ModelClaudeOpus5_6,
  				MaxTokens: 1024,
  				System: []anthropic.TextBlockParam{
  					{
  						Text: "You are an AI assistant tasked with analyzing literary works. Your goal is to provide insightful commentary on themes, characters, and writing style.\n",
  					},
  					{
  						Text:         "<the entire contents of Pride and Prejudice>",
  						CacheControl: anthropic.NewCacheControlEphemeralParam(),
  					},
  				},
  				Messages: []anthropic.MessageParam{
  					anthropic.NewUserMessage(anthropic.NewTextBlock("Write a summary of Pride and Prejudice.")),
  				},
  			},
  		},
  	},
  })
  if err != nil {
  	log.Fatal(err)
  }
  fmt.Println(messageBatch)
  ```

  ```java Java
  import com.anthropic.models.messages.CacheControlEphemeral;
  // ...
  import com.anthropic.models.messages.batches.*;
  // ...
          AnthropicClient client = AnthropicOkHttpClient.fromEnv();

          BatchCreateParams createParams = BatchCreateParams.builder()
              .addRequest(
                  BatchCreateParams.Request.builder()
                      .customId("my-first-request")
                      .params(
                          BatchCreateParams.Request.Params.builder()
                              .model(Model.CLAUDE_OPUS_5_6)
                              .maxTokens(1024)
                              .systemOfTextBlockParams(
                                  List.of(
                                      TextBlockParam.builder()
                                          .text(
                                              "You are an AI assistant tasked with analyzing literary works. Your goal is to provide insightful commentary on themes, characters, and writing style.\n"
                                          )
                                          .build(),
                                      TextBlockParam.builder()
                                          .text("<the entire contents of Pride and Prejudice>")
                                          .cacheControl(CacheControlEphemeral.builder().build())
                                          .build()
                                  )
                              )
                              .addUserMessage("Analyze the major themes in Pride and Prejudice.")
                              .build()
                      )
                      .build()
              )
              .addRequest(
                  BatchCreateParams.Request.builder()
                      .customId("my-second-request")
                      .params(
                          BatchCreateParams.Request.Params.builder()
                              .model(Model.CLAUDE_OPUS_5_6)
                              .maxTokens(1024)
                              .systemOfTextBlockParams(
                                  List.of(
                                      TextBlockParam.builder()
                                          .text(
                                              "You are an AI assistant tasked with analyzing literary works. Your goal is to provide insightful commentary on themes, characters, and writing style.\n"
                                          )
                                          .build(),
                                      TextBlockParam.builder()
                                          .text("<the entire contents of Pride and Prejudice>")
                                          .cacheControl(CacheControlEphemeral.builder().build())
                                          .build()
                                  )
                              )
                              .addUserMessage("Write a summary of Pride and Prejudice.")
                              .build()
                      )
                      .build()
              )
              .build();

          MessageBatch messageBatch = client.messages().batches().create(createParams);
  ```

  ```php PHP
  $client = new Client();

  $messageBatch = $client->messages->batches->create(
      requests: [
          [
              'custom_id' => 'my-first-request',
              'params' => [
                  'model' => 'claude-opus-5-6',
                  'max_tokens' => 1024,
                  'system' => [
                      [
                          'type' => 'text',
                          'text' => "You are an AI assistant tasked with analyzing literary works. Your goal is to provide insightful commentary on themes, characters, and writing style.\n"
                      ],
                      [
                          'type' => 'text',
                          'text' => '<the entire contents of Pride and Prejudice>',
                          'cache_control' => ['type' => 'ephemeral']
                      ]
                  ],
                  'messages' => [
                      ['role' => 'user', 'content' => 'Analyze the major themes in Pride and Prejudice.']
                  ]
              ]
          ],
          [
              'custom_id' => 'my-second-request',
              'params' => [
                  'model' => 'claude-opus-5-6',
                  'max_tokens' => 1024,
                  'system' => [
                      [
                          'type' => 'text',
                          'text' => "You are an AI assistant tasked with analyzing literary works. Your goal is to provide insightful commentary on themes, characters, and writing style.\n"
                      ],
                      [
                          'type' => 'text',
                          'text' => '<the entire contents of Pride and Prejudice>',
                          'cache_control' => ['type' => 'ephemeral']
                      ]
                  ],
                  'messages' => [
                      ['role' => 'user', 'content' => 'Write a summary of Pride and Prejudice.']
                  ]
              ]
          ]
      ],
  );
  ```

  ```ruby Ruby
  client = Anthropic::Client.new

  message_batch = client.messages.batches.create(
    requests: [
      {
        custom_id: "my-first-request",
        params: {
          model: Anthropic::Model::CLAUDE_OPUS_5_6,
          max_tokens: 1024,
          system: [
            {
              type: "text",
              text: "You are an AI assistant tasked with analyzing literary works. Your goal is to provide insightful commentary on themes, characters, and writing style.\n"
            },
            {
              type: "text",
              text: "<the entire contents of Pride and Prejudice>",
              cache_control: { type: "ephemeral" }
            }
          ],
          messages: [
            { role: "user", content: "Analyze the major themes in Pride and Prejudice." }
          ]
        }
      },
      {
        custom_id: "my-second-request",
        params: {
          model: Anthropic::Model::CLAUDE_OPUS_5_6,
          max_tokens: 1024,
          system: [
            {
              type: "text",
              text: "You are an AI assistant tasked with analyzing literary works. Your goal is to provide insightful commentary on themes, characters, and writing style.\n"
            },
            {
              type: "text",
              text: "<the entire contents of Pride and Prejudice>",
              cache_control: { type: "ephemeral" }
            }
          ],
          messages: [
            { role: "user", content: "Write a summary of Pride and Prejudice." }
          ]
        }
      }
    ]
  )
  ```

  ```rust Rust
  use anthropic::types::messages::{
      CacheControl, MessageParam, Model, TextBlockParam,
      batches::{BatchCreateRequest, BatchCreateRequestParams},
  };

  let client = anthropic::Client::from_env()?;

  let instructions = "You are an AI assistant tasked with analyzing literary works. Your goal \
      is to provide insightful commentary on themes, characters, and writing style.\n";
  let system = [
      TextBlockParam::new(instructions),
      TextBlockParam::new("<the entire contents of Pride and Prejudice>")
          .cache_control(CacheControl::ephemeral()),
  ];

  let prompts = [
      (
          "my-first-request",
          "Analyze the major themes in Pride and Prejudice.",
      ),
      (
          "my-second-request",
          "Write a summary of Pride and Prejudice.",
      ),
  ];
  let requests = prompts.map(|(custom_id, prompt)| {
      let question = MessageParam::user(prompt);
      let params = BatchCreateRequestParams::new(Model::ClaudeOpus5_6, [question], 1024)
          .system(system.clone());
      BatchCreateRequest::builder()
          .custom_id(custom_id)
          .params(params)
          .build()
  });

  let message_batch = client.messages().batches().create(requests).await?;
  ```
</CodeGroup>

In this example, both requests share an identical system prompt, and the block that contains the full text of *Pride and Prejudice* is marked with `cache_control` to increase the likelihood of cache hits.
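
When requests are generated programmatically, a small difference such as a missing newline can break the shared prefix. The following sketch groups requests by the `system` blocks up to the last `cache_control` marker, so you can spot mismatches before you submit. It assumes the cached content lives only in `system` and ignores tools and messages; the `group_by_cached_prefix` helper and the sample data are hypothetical.

```python
import json
from collections import defaultdict


def group_by_cached_prefix(requests: list[dict]) -> list[list[str]]:
    """Hypothetical helper: group custom_id values that share a cached system prefix."""
    groups = defaultdict(list)
    for request in requests:
        # Assumption: system is a list of blocks and holds all cached content
        system = request["params"].get("system", [])
        marked = [i for i, block in enumerate(system) if "cache_control" in block]
        # Requests without a cache_control marker share the key None
        key = json.dumps(system[: marked[-1] + 1], sort_keys=True) if marked else None
        groups[key].append(request["custom_id"])
    return list(groups.values())


def make_request(custom_id: str, instructions: str) -> dict:
    """Hypothetical sample request with only the fields this check reads."""
    system = [
        {"type": "text", "text": instructions},
        {"type": "text", "text": "<book>", "cache_control": {"type": "ephemeral"}},
    ]
    return {"custom_id": custom_id, "params": {"system": system}}


requests = [
    make_request("a", "Analyze literature.\n"),
    make_request("b", "Analyze literature.\n"),
    make_request("c", "Analyze literature."),  # Missing the trailing newline
]
print(group_by_cached_prefix(requests))  # [['a', 'b'], ['c']]
```

More than one group means that some requests do not share the same cached prefix.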

### Server tools and the agentic loop

All [server tools](https://platform.claude.com/docs/en/agents-and-tools/tool-use/server-tools) (web search, web fetch, code execution, MCP connectors, advisor, and tool search) work in batch requests. The batch worker runs the same server-side agentic loop as the synchronous Messages API.

Because there is no open connection to maintain, the batch loop can run **more iterations in a turn** than a synchronous request before it returns `stop_reason: "pause_turn"`. A batch result with `pause_turn` means the turn did not complete. To continue it, submit the paused assistant content in a follow-up request (batch or synchronous), exactly as shown in the [pause\_turn continuation pattern](https://platform.claude.com/docs/en/agents-and-tools/tool-use/server-tools#the-server-side-loop-and-pause-turn).

If the request enables Resumable Messages, which are in beta, continue a `pause_turn` result in a later batch. Send its resumption token along with the paused content, as the [steps for Message Batches](https://platform.claude.com/docs/en/build-with-claude/resumption-special-cases#message-batches) describe.
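
One way to collect paused turns into a follow-up batch is sketched here, assuming `requests` is the list you originally submitted and `results` is the parsed results as plain dictionaries. The helper name `build_continuations` is hypothetical, and the sketch does not handle Resumable Messages tokens.

```python
# Hypothetical helper, not part of the SDK.
def build_continuations(requests: list[dict], results: list[dict]) -> list[dict]:
    """Build follow-up batch requests for results that stopped with pause_turn."""
    params_by_id = {req["custom_id"]: req["params"] for req in requests}
    follow_ups = []
    for entry in results:
        result = entry["result"]
        if result["type"] != "succeeded":
            continue
        message = result["message"]
        if message["stop_reason"] != "pause_turn":
            continue
        params = params_by_id[entry["custom_id"]]
        # Append the paused assistant content unchanged to the conversation.
        messages = [
            *params["messages"],
            {"role": "assistant", "content": message["content"]},
        ]
        # Copy the other params (model, tools, and so on) without mutating them.
        follow_ups.append(
            {"custom_id": entry["custom_id"], "params": {**params, "messages": messages}}
        )
    return follow_ups
```

Reusing the same `custom_id` in the follow-up batch keeps each continuation traceable to its original request.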

The batch worker also throttles `web_search` per organization so that highly concurrent batch processing does not exhaust your organization’s web-search rate limit. Throttled requests are retried automatically, so you don’t need to handle them yourself, but very large web-search batches might take longer to complete.

### Extended output (beta)

Use extended output for long single-turn responses, such as book-length drafts, technical documentation, exhaustive data extraction, large code scaffolds, and long reasoning chains. Send the `output-300k-2026-03-24` beta header to raise a batch request’s `max_tokens` (Java, PHP: `maxTokens`; C#, Go: `MaxTokens`) cap from 128,000 to 300,000.

Extended output works only on the Message Batches API. Use a model that has a batches ceiling in the [output limits table](https://platform.claude.com/docs/en/build-with-claude/thinking/reference/configuration#output-limit). On Claude Opus 5.6 and Claude Sonnet 5.6, a request for more than 128,000 output tokens fails, even with the header. You might not see the error until the batch ends.
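
Because this error can surface late, a local check before submission can save a long wait. This is a minimal sketch that encodes only the caps described in this section and the models that have a batches ceiling in the output limits table; the name `check_max_tokens` is hypothetical, and the output limits table remains the source of truth for other models.

```python
STANDARD_CAP = 128_000
EXTENDED_CAP = 300_000
EXTENDED_BETA = "output-300k-2026-03-24"
# Models with a batches ceiling in the output limits table; other models can have lower limits.
EXTENDED_OUTPUT_MODELS = {
    "claude-opus-5-5",
    "claude-opus-5",
    "claude-opus-4-8",
    "claude-opus-4-7",
    "claude-opus-4-6",
    "claude-sonnet-5-5",
    "claude-sonnet-5",
    "claude-sonnet-4-6",
    "claude-haiku-5-5",
}


# Hypothetical helper, not part of the SDK.
def check_max_tokens(params: dict, betas: list[str]) -> None:
    """Raise ValueError if max_tokens exceeds the cap that applies to this request."""
    extended = EXTENDED_BETA in betas and params["model"] in EXTENDED_OUTPUT_MODELS
    cap = EXTENDED_CAP if extended else STANDARD_CAP
    if params["max_tokens"] > cap:
        raise ValueError(
            f"max_tokens={params['max_tokens']} exceeds {cap} for {params['model']}"
        )
```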

The following example requests extended output from Claude Opus 5.5:

<CodeGroup>
  ```bash cURL
  curl https://api.anthropic.com/v1/messages/batches \
    -H "x-api-key: $ANTHROPIC_API_KEY" \
    -H "anthropic-version: 2026-10-21" \
    -H "anthropic-beta: output-300k-2026-03-24" \
    -H "content-type: application/json" \
    -d '{
      "requests": [
        {
          "custom_id": "long-form-request",
          "params": {
            "model": "claude-opus-5-5",
            "max_tokens": 300000,
            "messages": [
              {"role": "user", "content": "Write a comprehensive technical guide to building distributed systems, covering architecture patterns, consistency models, fault tolerance, and operational best practices."}
            ]
          }
        }
      ]
    }'
  ```

  ```bash CLI
  ant beta:messages:batches create --beta output-300k-2026-03-24 <<'YAML'
  requests:
    - custom_id: long-form-request
      params:
        model: claude-opus-5-5
        max_tokens: 300000
        messages:
          - role: user
            content: >-
              Write a comprehensive technical guide to building distributed
              systems, covering architecture patterns, consistency models,
              fault tolerance, and operational best practices.
  YAML
  ```

  ```python Python
  import anthropic
  from anthropic.types.beta.message_create_params import MessageCreateParamsNonStreaming
  from anthropic.types.beta.messages.batch_create_params import Request

  client = anthropic.Anthropic()

  message_batch = client.beta.messages.batches.create(
      betas=["output-300k-2026-03-24"],
      requests=[
          Request(
              custom_id="long-form-request",
              params=MessageCreateParamsNonStreaming(
                  model="claude-opus-5-5",
                  max_tokens=300_000,
                  messages=[
                      {
                          "role": "user",
                          "content": "Write a comprehensive technical guide to building distributed systems, covering architecture patterns, consistency models, fault tolerance, and operational best practices.",
                      }
                  ],
              ),
          ),
      ],
  )

  print(message_batch)
  ```

  ```typescript TypeScript
  import Anthropic from "@anthropic-ai/sdk";

  const client = new Anthropic();

  const messageBatch = await client.beta.messages.batches.create({
    betas: ["output-300k-2026-03-24"],
    requests: [
      {
        custom_id: "long-form-request",
        params: {
          model: "claude-opus-5-5",
          max_tokens: 300000,
          messages: [
            {
              role: "user",
              content:
                "Write a comprehensive technical guide to building distributed systems, covering architecture patterns, consistency models, fault tolerance, and operational best practices."
            }
          ]
        }
      }
    ]
  });

  console.log(messageBatch);
  ```

  ```csharp C#
  using Anthropic;
  using Anthropic.Models.Beta.Messages;
  using Anthropic.Models.Beta.Messages.Batches;
  using Model = Anthropic.Models.Messages.Model;

  AnthropicClient client = new();

  var batch = await client.Beta.Messages.Batches.Create(new BatchCreateParams
  {
      Betas = ["output-300k-2026-03-24"],
      Requests =
      [
          new()
          {
              CustomID = "long-form-request",
              Params = new()
              {
                  Model = Model.ClaudeOpus5_5,
                  MaxTokens = 300_000,
                  Messages =
                  [
                      new BetaUserMessageParam { Content = "Write a comprehensive technical guide to building distributed systems, covering architecture patterns, consistency models, fault tolerance, and operational best practices." }
                  ]
              }
          }
      ]
  });

  Console.WriteLine(batch);
  ```

  ```go Go
  package main

  import (
  	"context"
  	"fmt"

  	"github.com/anthropics/anthropic-sdk-go/v2"
  )

  func main() {
  	client := anthropic.NewClient()

  	batch, err := client.Beta.Messages.Batches.New(context.Background(),
  		anthropic.BetaMessageBatchNewParams{
  			Betas: []anthropic.AnthropicBeta{"output-300k-2026-03-24"},
  			Requests: []anthropic.BetaMessageBatchNewParamsRequest{
  				{
  					CustomID: "long-form-request",
  					Params: anthropic.BetaMessageBatchNewParamsRequestParams{
  						Model:     anthropic.ModelClaudeOpus5_5,
  						MaxTokens: 300_000,
  						Messages: []anthropic.BetaMessageParam{
  							anthropic.NewBetaUserMessage(
  								anthropic.NewBetaTextBlock("Write a comprehensive technical guide to building distributed systems, covering architecture patterns, consistency models, fault tolerance, and operational best practices."),
  							),
  						},
  					},
  				},
  			},
  		})
  	if err != nil {
  		panic(err)
  	}

  	fmt.Println(batch.ID)
  }
  ```

  ```java Java
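  import com.anthropic.client.AnthropicClient;
  import com.anthropic.client.okhttp.AnthropicOkHttpClient;
  import com.anthropic.models.beta.messages.batches.*;
  import com.anthropic.models.messages.Model;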

  void main() {
      AnthropicClient client = AnthropicOkHttpClient.fromEnv();

      BatchCreateParams params = BatchCreateParams.builder()
          .addBeta("output-300k-2026-03-24")
          .addRequest(
              BatchCreateParams.Request.builder()
                  .customId("long-form-request")
                  .params(
                      BatchCreateParams.Request.Params.builder()
                          .model(Model.CLAUDE_OPUS_5_5)
                          .maxTokens(300_000L)
                          .addUserMessage("Write a comprehensive technical guide to building distributed systems, covering architecture patterns, consistency models, fault tolerance, and operational best practices.")
                          .build()
                  )
                  .build()
          )
          .build();

      BetaMessageBatch messageBatch = client.beta().messages().batches().create(params);

      IO.println(messageBatch);
  }
  ```

  ```php PHP
  use Anthropic\Client;
  use Anthropic\Messages\Model;

  $client = new Client();

  $batch = $client->beta->messages->batches->create(
      betas: ['output-300k-2026-03-24'],
      requests: [
          [
              'custom_id' => 'long-form-request',
              'params' => [
                  'model' => Model::CLAUDE_OPUS_5_5,
                  'max_tokens' => 300_000,
                  'messages' => [
                      ['role' => 'user', 'content' => 'Write a comprehensive technical guide to building distributed systems, covering architecture patterns, consistency models, fault tolerance, and operational best practices.']
                  ]
              ]
          ]
      ],
  );

  echo $batch->id;
  ```

  ```ruby Ruby
  require "anthropic"

  client = Anthropic::Client.new

  batch = client.beta.messages.batches.create(
    betas: ["output-300k-2026-03-24"],
    requests: [
      {
        custom_id: "long-form-request",
        params: {
          model: Anthropic::Model::CLAUDE_OPUS_5_5,
          max_tokens: 300_000,
          messages: [
            { role: "user", content: "Write a comprehensive technical guide to building distributed systems, covering architecture patterns, consistency models, fault tolerance, and operational best practices." }
          ]
        }
      }
    ]
  )

  puts batch
  ```

  ```rust Rust
  use anthropic::types::{
      beta::{
          AnthropicBeta,
          messages::{
              BetaMessageParam,
              batches::{BatchCreateParams, BatchCreateRequest, BatchCreateRequestParams},
          },
      },
      messages::Model,
  };

  let client = anthropic::Client::from_env()?;

  let prompt = "Write a comprehensive technical guide to building distributed systems, \
      covering architecture patterns, consistency models, fault tolerance, and operational \
      best practices.";
  let question = BetaMessageParam::user(prompt);
  let params = BatchCreateRequestParams::new(Model::ClaudeOpus5_5, [question], 300_000);
  let request = BatchCreateRequest::builder()
      .custom_id("long-form-request")
      .params(params)
      .build();

  let batch = BatchCreateParams::new([request]).add_beta(AnthropicBeta::Output300k2026_03_24);
  let message_batch = client.beta().messages().batches().create(batch).await?;
  println!("{message_batch:#?}");
  ```
</CodeGroup>

A single 300,000-token response can take over an hour, so plan your batches around the 24-hour processing window. Standard [batch pricing](https://platform.claude.com/docs/en/build-with-claude/batch-processing#pricing) applies.
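
Even with the higher cap, a long response can still stop at `max_tokens`, or its request can expire. A minimal sketch for reading one such result, assuming `entry` is a parsed result line as a plain dictionary (the name `read_long_form` is hypothetical):

```python
# Hypothetical helper, not part of the SDK.
def read_long_form(entry: dict) -> tuple[str, bool]:
    """Return (text, truncated) for one batch result entry."""
    result = entry["result"]
    if result["type"] != "succeeded":
        # Covers errored, canceled, and expired requests.
        raise RuntimeError(f"{entry['custom_id']}: {result['type']}")
    message = result["message"]
    # Keep only text blocks; skip other block types such as thinking.
    text = "".join(b["text"] for b in message["content"] if b["type"] == "text")
    truncated = message["stop_reason"] == "max_tokens"
    return text, truncated
```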

### Best practices for effective batching

To use the Batches API effectively:

* Monitor batch processing status regularly, and retry failed requests where appropriate.
* Use meaningful `custom_id` values to match results with requests, because results are not guaranteed to come back in request order.
* Consider splitting very large datasets into multiple batches so each one is easier to track and retry.
* Dry run a single request with the synchronous Messages API first to catch validation errors before you submit the batch.
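
These practices can be sketched as follows, assuming your data is a mapping from a stable record key to a prompt and that those keys are valid in a `custom_id`. The helper names, the `doc-` prefix, the `max_tokens` value, and the default batch size are illustrative choices, not API requirements.

```python
# Hypothetical helpers, not part of the SDK.
def make_batches(
    prompts: dict[str, str], model: str, batch_size: int = 1_000  # Assumed size.
) -> list[list[dict]]:
    """Build one request per record and split them into smaller batches."""
    requests = [
        {
            "custom_id": f"doc-{key}",  # Derived from the record key.
            "params": {
                "model": model,
                "max_tokens": 1024,
                "messages": [{"role": "user", "content": prompt}],
            },
        }
        for key, prompt in prompts.items()
    ]
    return [requests[i : i + batch_size] for i in range(0, len(requests), batch_size)]


def results_by_key(results: list[dict]) -> dict[str, dict]:
    """Map results back to record keys by custom_id, ignoring their order."""
    return {r["custom_id"].removeprefix("doc-"): r["result"] for r in results}
```

For the dry run, pass one request’s parameters to the Messages API, for example `client.messages.create(**batches[0][0]["params"])`, before you submit any batch.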

### Troubleshooting common issues

If you experience unexpected behavior:

* Verify that the total batch request size doesn’t exceed 256 MB. If the request size is too large, you might get a 413 `request_too_large` error.
* Check that you’re using [supported models](https://platform.claude.com/docs/en/build-with-claude/batch-processing#supported-models) for all requests in the batch.
* Ensure each request in the batch has a unique `custom_id`.
* Ensure that fewer than 29 days have passed since the batch’s `created_at` time (not its `ended_at` time). After 29 days, results are no longer available for download.
* Confirm that the batch has not been canceled.

The failure of one request in a batch does not affect the processing of other requests.
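
You can run the size, model, and `custom_id` checks locally before you submit a batch. This is a minimal sketch under two assumptions: 256 MB is read as 256,000,000 bytes (the more conservative interpretation), and the JSON size computed here approximates the request body your client sends. The name `preflight` is hypothetical, and you supply `supported_models` yourself.

```python
import json
from collections import Counter

MAX_BATCH_BYTES = 256_000_000  # Assumption: decimal megabytes.


# Hypothetical helper, not part of the SDK.
def preflight(
    requests: list[dict], supported_models: set[str], max_bytes: int = MAX_BATCH_BYTES
) -> list[str]:
    """Return a list of problems found in the batch; empty means none were found."""
    problems = []

    size = len(json.dumps({"requests": requests}).encode("utf-8"))
    if size > max_bytes:
        problems.append(f"batch is {size} bytes, limit is {max_bytes}")

    counts = Counter(req["custom_id"] for req in requests)
    problems += [f"duplicate custom_id: {cid}" for cid, n in counts.items() if n > 1]

    used_models = {req["params"]["model"] for req in requests}
    problems += [f"unsupported model: {m}" for m in sorted(used_models - supported_models)]
    return problems
```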

## Batch storage and privacy

* **Workspace isolation:** Batches are isolated within the Workspace they are created in. They can be accessed only by API requests in that same Workspace or by users with permission to view Workspace batches in the Console.

* **Result availability:** Batch results are available for 29 days after the batch is created. Download any results you need to keep within that window.
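
Because the window starts at creation rather than completion, you can compute the download deadline as soon as the batch exists. A minimal sketch, assuming `created_at` is the timestamp string from the raw JSON response with a `Z` suffix (both helper names are hypothetical):

```python
from datetime import datetime, timedelta

RETENTION = timedelta(days=29)


# Hypothetical helpers, not part of the SDK.
def results_deadline(created_at: str) -> datetime:
    """Return the time after which results can no longer be downloaded."""
    # Replace "Z" because fromisoformat rejects it before Python 3.11.
    created = datetime.fromisoformat(created_at.replace("Z", "+00:00"))
    return created + RETENTION


def results_available(created_at: str, now: datetime) -> bool:
    """Check a timezone-aware `now` against the deadline."""
    return now < results_deadline(created_at)


print(results_deadline("2026-01-01T00:00:00Z"))  # 2026-01-30 00:00:00+00:00
```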

## FAQ

<AccordionGroup>
  <Accordion title="How long does it take for a batch to process?">
    Batches can take up to 24 hours to process, but most finish in less than 1 hour. Actual processing time depends on the size of the batch, current demand, and your request volume. A batch that does not complete within 24 hours can expire.
  </Accordion>

  <Accordion title="Is the Batches API available for all models?">
    See [Supported models](https://platform.claude.com/docs/en/build-with-claude/batch-processing#supported-models) for the full list.
  </Accordion>

  <Accordion title="Can I use the Message Batches API with other API features?">
    Yes, the Message Batches API supports nearly all features available in the Messages API, including most beta features. A small number of parameters (`stream`, `speed`, `fallbacks`, `server_timeout_minutes`, and `max_tokens: 0`) are not supported. [Async tools](https://platform.claude.com/docs/en/agents-and-tools/tool-use/async-tools) aren’t available either. See [What can be batched](https://platform.claude.com/docs/en/build-with-claude/batch-processing#what-can-be-batched) for the full list.
  </Accordion>

  <Accordion title="How does the Message Batches API affect pricing?">
    The Message Batches API offers a 50 percent discount on all usage compared to standard API prices. This applies to input tokens, output tokens, and any special tokens. For more on pricing, visit [Pricing](https://claude.com/pricing#anthropic-api).
  </Accordion>

  <Accordion title="Can I update a batch after it’s been submitted?">
    No, a batch cannot be modified after it has been submitted. To make changes, cancel the current batch and submit a new one. Cancellation might not take effect immediately.
  </Accordion>

  <Accordion title="Are there Message Batches API rate limits and do they interact with the Messages API rate limits?">
    The Message Batches API limits both the rate of HTTP requests and the number of batch requests waiting to be processed. See [Message Batches API rate limits](https://platform.claude.com/docs/en/api/rate-limits#message-batches-api). Usage of the Batches API does not count against Messages API rate limits.
  </Accordion>

  <Accordion title="How do I handle errors in my batch requests?">
    When you retrieve the results, each request has a `result` object whose `type` is `succeeded`, `errored`, `canceled`, or `expired`. An `errored` result also includes error details. See the error response object in the [API reference](https://platform.claude.com/docs/en/api/messages/batches/create).
  </Accordion>

  <Accordion title="How does the Message Batches API handle privacy and data separation?">
    The Message Batches API is designed with strong privacy and data separation measures:

    1. Batches and their results are isolated within the Workspace in which they were created, so API requests from other Workspaces cannot access them.
    2. Each request within a batch is processed independently, with no data leakage between requests.
    3. Results are available for a limited time (29 days) and follow Anthropic’s [data retention policy](https://support.claude.com/en/articles/7996866-how-long-do-you-store-personal-data).
    4. Downloading batch results in the Console can be disabled at the organization level or per Workspace.
  </Accordion>

  <Accordion title="Can I use prompt caching in the Message Batches API?">
    Yes, you can use prompt caching with the Message Batches API. However, because batch requests can be processed concurrently and in any order, cache hits are provided on a best-effort basis.
  </Accordion>
</AccordionGroup>
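
The error-handling answer can be sketched as a small triage step, assuming `requests` is the list you submitted and `results` is the parsed results as plain dictionaries. The helper names are hypothetical, and the retry policy (resubmit expired requests, review errored ones first) is one reasonable choice rather than an API rule.

```python
from collections import defaultdict


# Hypothetical helpers, not part of the SDK.
def group_by_type(results: list[dict]) -> dict[str, list[str]]:
    """Group custom_id values by result type."""
    groups = defaultdict(list)
    for entry in results:
        groups[entry["result"]["type"]].append(entry["custom_id"])
    return dict(groups)


def requests_to_resubmit(requests: list[dict], results: list[dict]) -> list[dict]:
    """Select the original requests that expired, for use in a new batch."""
    # Assumed policy: errored requests are left out, because resending an
    # invalid request unchanged would fail again.
    expired = set(group_by_type(results).get("expired", []))
    return [req for req in requests if req["custom_id"] in expired]
```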

## Availability

Batch processing is available on every model.

### API support

* **[Managed Agents](https://platform.claude.com/docs/en/managed-agents/overview)**: Not available.

#### Claude API, [Claude Platform on AWS](https://platform.claude.com/docs/en/build-with-claude/claude-platform-on-aws), [Claude Models on Google Cloud (Anthropic managed)](https://platform.claude.com/docs/en/build-with-claude/claude-models-on-google-cloud/anthropic-managed)

| API | Status | Models |
| ----- | ----- | ----- |
| [Messages API](https://platform.claude.com/docs/en/build-with-claude/working-with-messages) | Available | [All models](https://platform.claude.com/docs/en/models/overview) |

### Data handling

[Data handling overview](https://platform.claude.com/docs/en/manage-claude/api-and-data-retention#feature-eligibility)

| Item | Zero data retention | HIPAA |
| ----- | ----- | ----- |
| Status | Not eligible | Not eligible |
| Details | 29-day retention; async storage required. [Learn more](https://platform.claude.com/docs/en/build-with-claude/batch-processing#data-retention) | — |

Applicable endpoints:

* `/v1/messages/batches`

Batch processing stores request and response data for up to 29 days after batch creation. You can delete a message batch at any time after processing using the [`DELETE /v1/messages/batches/{batch_id}`](https://platform.claude.com/docs/en/api/messages/batches/delete) endpoint. To delete an in-progress batch, cancel it first. Asynchronous processing requires server-side storage of both inputs and outputs until batch completion and result retrieval.
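
The cancel-then-delete sequence might look like the following minimal sketch. It assumes `batches` is the Python SDK’s `client.messages.batches` resource and that a canceled batch must reach the `ended` status before it can be deleted. The function name and polling interval are illustrative.

```python
import time


# Hypothetical helper, not part of the SDK.
def cancel_and_delete(batches, batch_id: str, poll_seconds: float = 30.0) -> None:
    """Cancel the batch if it is still running, wait for it to end, then delete it."""
    if batches.retrieve(batch_id).processing_status == "in_progress":
        batches.cancel(batch_id)
    # Cancellation might not take effect immediately, so poll until the batch ends.
    while batches.retrieve(batch_id).processing_status != "ended":
        time.sleep(poll_seconds)
    batches.delete(batch_id)
```

Call it as `cancel_and_delete(client.messages.batches, batch_id)`, and download any results you need first.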

## Next steps

<CardGroup cols={2}>
  <Card title="Search results" icon="magnifying-glass" href="https://platform.claude.com/docs/en/build-with-claude/search-results">
    Get natural citations for RAG applications by providing search results with source attribution.
  </Card>

  <Card title="Prompt caching" icon="database" href="https://platform.claude.com/docs/en/build-with-claude/prompt-caching">
    Reduce cost and latency by caching prompt prefixes shared across requests in a batch.
  </Card>
</CardGroup>