---
title: Citations
url: https://platform.claude.com/docs/en/build-with-claude/citations
description: Ground Claude's responses in your source documents. Citations return the exact passages that support each claim, so you can verify answers and surface sources to your users.
featureMetadata:
  status: stable
  zdr:
    eligibility: eligible
    note: Restrictions apply to [Covered Models](https://platform.claude.com/docs/en/manage-claude/api-and-data-retention#model-specific-data-retention-requirements).
  supportedModels:
    - claude-fable-5-2
    - claude-mythos-5-2
    - claude-fable-5-1
    - claude-mythos-5-1
    - claude-fable-5
    - claude-mythos-5
    - claude-mythos-preview
    - claude-opus-5-6
    - claude-opus-5-5
    - claude-opus-5
    - claude-sonnet-5-6
    - claude-sonnet-5-5
    - claude-sonnet-5
    - claude-haiku-5-5
    - claude-haiku-4-5-20251001
    - claude-opus-4-8
    - claude-opus-4-7
    - claude-opus-4-6
    - claude-sonnet-4-6
    - claude-opus-4-5-20251101
  supportedPlatforms:
    Claude API: stable
    Amazon Bedrock: stable
    Amazon Bedrock (bedrock-runtime): stable
    Claude Platform on AWS: stable
    Claude Models on Google Cloud (Anthropic managed): stable
    Claude Models on Google Cloud (Google managed): stable
    Microsoft Foundry: stable
---

Claude can cite the specific passages it draws on when answering questions about documents, so you can trace and verify the sources behind each response.

All [active models](https://platform.claude.com/docs/en/models/overview) support citations.

<Tip>
  Share your feedback and suggestions about the citations feature using the [citations feedback form](https://forms.gle/9n9hSrKnKe3rpowH9).
</Tip>

The following example shows how to enable citations on a plain text document with the Messages API:

<CodeGroup>
  ```bash cURL
  curl https://api.anthropic.com/v1/messages \
    -H "content-type: application/json" \
    -H "x-api-key: $ANTHROPIC_API_KEY" \
    -H "anthropic-version: 2026-10-21" \
    -d '{
      "model": "claude-opus-5-6",
      "max_tokens": 1024,
      "messages": [
        {
          "role": "user",
          "content": [
            {
              "type": "document",
              "source": {
                "type": "text",
                "media_type": "text/plain",
                "data": "The grass is green. The sky is blue."
              },
              "title": "My Document",
              "context": "This is a trustworthy document.",
              "citations": {"enabled": true}
            },
            {
              "type": "text",
              "text": "What color is the grass and sky?"
            }
          ]
        }
      ]
    }'
  ```

  ```bash CLI
  ant messages create <<'YAML'
  model: claude-opus-5-6
  max_tokens: 1024
  messages:
    - role: user
      content:
        - type: document
          source:
            type: text
            media_type: text/plain
            data: The grass is green. The sky is blue.
          title: My Document
          context: This is a trustworthy document.
          citations:
            enabled: true
        - type: text
          text: What color is the grass and sky?
  YAML
  ```

  ```python Python
  import anthropic

  client = anthropic.Anthropic()

  response = client.messages.create(
      model="claude-opus-5-6",
      max_tokens=1024,
      messages=[
          {
              "role": "user",
              "content": [
                  {
                      "type": "document",
                      "source": {
                          "type": "text",
                          "media_type": "text/plain",
                          "data": "The grass is green. The sky is blue.",
                      },
                      "title": "My Document",
                      "context": "This is a trustworthy document.",
                      "citations": {"enabled": True},
                  },
                  {"type": "text", "text": "What color is the grass and sky?"},
              ],
          }
      ],
  )
  print(response)
  ```

  ```typescript TypeScript
  import Anthropic from "@anthropic-ai/sdk";

  const client = new Anthropic();

  const response = await client.messages.create({
    model: "claude-opus-5-6",
    max_tokens: 1024,
    messages: [
      {
        role: "user",
        content: [
          {
            type: "document",
            source: {
              type: "text",
              media_type: "text/plain",
              data: "The grass is green. The sky is blue."
            },
            title: "My Document",
            context: "This is a trustworthy document.",
            citations: { enabled: true }
          },
          {
            type: "text",
            text: "What color is the grass and sky?"
          }
        ]
      }
    ]
  });
  console.log(response);
  ```

  ```csharp C#
  var client = new AnthropicClient();

  var response = await client.Messages.Create(
      new()
      {
          Model = Model.ClaudeOpus5_6,
          MaxTokens = 1024,
          Messages =
          [
              new UserMessageParam
              {
                  Content = new List<ContentBlockParam>
                  {
                      new ContentBlockParam(new DocumentBlockParam(
                          new DocumentBlockParamSource(new PlainTextSource()
                          {
                              Data = "The grass is green. The sky is blue.",
                          })
                      )
                      {
                          Title = "My Document",
                          Context = "This is a trustworthy document.",
                          Citations = new CitationsConfigParam { Enabled = true },
                      }),
                      new ContentBlockParam(new TextBlockParam("What color is the grass and sky?")),
                  },
              },
          ],
      }
  );

  Console.WriteLine(response);
  ```

  ```go Go
  client := anthropic.NewClient()

  response, err := client.Messages.New(context.TODO(), anthropic.MessageNewParams{
  	Model:     anthropic.ModelClaudeOpus5_6,
  	MaxTokens: 1024,
  	Messages: []anthropic.MessageParam{
  		anthropic.NewUserMessage(
  			anthropic.ContentBlockParamUnion{
  				OfDocument: &anthropic.DocumentBlockParam{
  					Source: anthropic.DocumentBlockParamSourceUnion{
  						OfText: &anthropic.PlainTextSourceParam{
  							Data: "The grass is green. The sky is blue.",
  						},
  					},
  					Title:     anthropic.String("My Document"),
  					Context:   anthropic.String("This is a trustworthy document."),
  					Citations: anthropic.CitationsConfigParam{Enabled: anthropic.Bool(true)},
  				},
  			},
  			anthropic.NewTextBlock("What color is the grass and sky?"),
  		),
  	},
  })
  if err != nil {
  	log.Fatal(err)
  }
  fmt.Println(response)
  ```

  ```java Java
  AnthropicClient client = AnthropicOkHttpClient.fromEnv();

  PlainTextSource source = PlainTextSource.builder()
      .data("The grass is green. The sky is blue.")
      .build();

  DocumentBlockParam documentParam = DocumentBlockParam.builder()
      .source(source)
      .title("My Document")
      .context("This is a trustworthy document.")
      .citations(CitationsConfigParam.builder()
          .enabled(true)
          .build())
      .build();

  TextBlockParam textBlockParam = TextBlockParam.builder()
      .text("What color is the grass and sky?")
      .build();

  MessageCreateParams params = MessageCreateParams.builder()
      .model(Model.CLAUDE_OPUS_5_6)
      .maxTokens(1024)
      .addUserMessageOfContentBlockParams(
          List.of(
              ContentBlockParam.ofDocument(documentParam),
              ContentBlockParam.ofText(textBlockParam)
          )
      )
      .build();

  Message message = client.messages().create(params);
  IO.println(message);
  ```

  ```php PHP
  $client = new Client();

  $response = $client->messages->create(
      maxTokens: 1024,
      messages: [
          [
              'role' => 'user',
              'content' => [
                  [
                      'type' => 'document',
                      'source' => [
                          'type' => 'text',
                          'mediaType' => 'text/plain',
                          'data' => 'The grass is green. The sky is blue.',
                      ],
                      'title' => 'My Document',
                      'context' => 'This is a trustworthy document.',
                      'citations' => ['enabled' => true],
                  ],
                  [
                      'type' => 'text',
                      'text' => 'What color is the grass and sky?',
                  ],
              ],
          ],
      ],
      model: Model::CLAUDE_OPUS_5_6,
  );

  echo json_encode($response, JSON_PRETTY_PRINT);
  ```

  ```ruby Ruby
  require "anthropic"

  client = Anthropic::Client.new

  response = client.messages.create(
    model: Anthropic::Model::CLAUDE_OPUS_5_6,
    max_tokens: 1024,
    messages: [
      {
        role: "user",
        content: [
          {
            type: "document",
            source: {
              type: "text",
              media_type: "text/plain",
              data: "The grass is green. The sky is blue."
            },
            title: "My Document",
            context: "This is a trustworthy document.",
            citations: { enabled: true }
          },
          {
            type: "text",
            text: "What color is the grass and sky?"
          }
        ]
      }
    ]
  )

  puts response
  ```

  ```rust Rust
  let client = Client::from_env()?;

  let document = DocumentBlockParam::from_text("The grass is green. The sky is blue.")
      .title("My Document")
      .context("This is a trustworthy document.")
      .citations(CitationsConfigParam::new().enabled(true));
  let question = MessageParam::user([
      document.into(),
      ContentBlockParam::text("What color is the grass and sky?"),
  ]);
  let params = MessageCreateParams::builder()
      .model(Model::ClaudeOpus5_6)
      .max_tokens(1024)
      .messages([question])
      .build();
  let response = client.messages().create(params).await?;
  println!("{response:#?}");
  ```
</CodeGroup>

<Tip>
  **Comparison with prompt-based approaches**

  Compared to prompting Claude to cite sources, the citations feature offers the following advantages:

  * **Cost savings:** If your prompt-based approach asks Claude to output direct quotes, you might pay less because `cited_text` does not count toward your output tokens.
  * **Better citation reliability:** The API parses citations into the response formats described in the following sections and extracts `cited_text` directly, so citations are guaranteed to contain valid pointers to the provided documents.
  * **Improved citation quality:** In Anthropic’s evaluations, the citations feature is significantly more likely than purely prompt-based approaches to cite the most relevant quotes from documents.
</Tip>

***

## How citations work

Citations work in three stages:

<Steps>
  <Step title="You provide documents and enable citations">
    * Include documents in any supported format: [PDF](https://platform.claude.com/docs/en/build-with-claude/citations#pdf-documents), [plain text](https://platform.claude.com/docs/en/build-with-claude/citations#plain-text-documents), or [custom content](https://platform.claude.com/docs/en/build-with-claude/citations#custom-content-documents).
    * Set `citations.enabled=true` on each of your documents. A request can’t mix documents that have citations enabled with documents that don’t.
    * Claude can cite text but not images.
  </Step>

  <Step title="The API processes the documents">
    * The API splits document contents into chunks, which define the smallest unit that Claude can cite. For example, sentence chunking lets Claude cite a single sentence or chain consecutive sentences together to cite a paragraph or longer passage.

      * **For PDFs:** The API extracts text as described in [PDF support](https://platform.claude.com/docs/en/build-with-claude/pdf-support) and chunks it into sentences. Claude can’t cite images in PDFs.
      * **For plain text documents:** The API chunks the content into sentences.
      * **For custom content documents:** The API uses your content blocks as they are and does no further chunking.
  </Step>

  <Step title="Claude responds with citations">
    * A response might include multiple text blocks. Each text block can contain a claim that Claude makes and a list of citations that support it.

    * Citations reference specific locations in source documents. A citation’s format depends on the type of document that Claude cites.

      * **For PDFs:** Citations include the page number range (1-indexed).
      * **For plain text documents:** Citations include the character index range (0-indexed).
      * **For custom content documents:** Citations include the content block index range (0-indexed) within the content list you provided.

    * Each citation includes a document index that identifies its source: the 0-indexed position of the document among all documents in your request.
  </Step>
</Steps>
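
One way to surface these citations to users is to turn them into footnotes. The following is a minimal sketch that assumes the response's `content` has been parsed into plain dictionaries. The `render_with_footnotes` helper and the sample content are hypothetical. The `char_location` fields match the response example on this page; the PDF and custom content field names are assumptions to check against the API reference.

```python
# Maps each citation type to a label and its range fields.
# Assumption: the page_location and content_block_location field names.
RANGE_FIELDS = {
    "char_location": ("characters", "start_char_index", "end_char_index"),
    "page_location": ("pages", "start_page_number", "end_page_number"),
    "content_block_location": ("blocks", "start_block_index", "end_block_index"),
}


def render_with_footnotes(content: list[dict]) -> tuple[str, list[str]]:
    """Hypothetical helper: join text blocks and number each citation."""
    parts, notes = [], []
    for block in content:
        if block["type"] != "text":
            continue
        parts.append(block["text"])
        # Blocks without citations may omit the key or set it to None.
        for citation in block.get("citations") or []:
            label, start_key, end_key = RANGE_FIELDS[citation["type"]]
            number = len(notes) + 1
            location = f"{label} [{citation[start_key]}, {citation[end_key]})"
            quote = citation["cited_text"].strip()
            notes.append(
                f"[{number}] document {citation['document_index']}, {location}: {quote}"
            )
            parts.append(f"[{number}]")
    return "".join(parts), notes


# Hypothetical response content, for illustration only.
content = [
    {"type": "text", "text": "According to the document, "},
    {
        "type": "text",
        "text": "the grass is green",
        "citations": [
            {
                "type": "char_location",
                "cited_text": "The grass is green. ",
                "document_index": 0,
                "start_char_index": 0,
                "end_char_index": 20,
            }
        ],
    },
    {"type": "text", "text": "."},
]

text, notes = render_with_footnotes(content)
print(text)  # According to the document, the grass is green[1].
print(notes[0])  # [1] document 0, characters [0, 20): The grass is green.
```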

<Tip>
  **Automatic chunking versus custom content**

  The API automatically chunks plain text and PDF documents into sentences. If you need more control over citation granularity (for example, for bullet points or transcripts), use custom content documents instead. See [Document types](https://platform.claude.com/docs/en/build-with-claude/citations#document-types) for more details.

  For example, to let Claude cite specific sentences from your RAG chunks, put each chunk in its own plain text document. To prevent further chunking, or to control the chunk boundaries yourself, put the chunks in one or more custom content documents.
</Tip>
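
The two ways to package RAG chunks can be sketched as follows. Both helper functions and the sample chunks are hypothetical, and the `content` source shape for custom content documents is an assumption to confirm against the custom content section.

```python
def as_plain_text_documents(chunks: list[str]) -> list[dict]:
    """Hypothetical helper: one document per chunk, so sentences are citable."""
    return [
        {
            "type": "document",
            "source": {"type": "text", "media_type": "text/plain", "data": chunk},
            "citations": {"enabled": True},
        }
        for chunk in chunks
    ]


def as_custom_content_document(chunks: list[str]) -> dict:
    """Hypothetical helper: one block per chunk, with no further chunking."""
    return {
        "type": "document",
        # Assumption: custom content uses a "content" source of text blocks.
        "source": {
            "type": "content",
            "content": [{"type": "text", "text": chunk} for chunk in chunks],
        },
        "citations": {"enabled": True},
    }


# Hypothetical retrieved chunks.
chunks = ["The grass is green. It grows fast.", "The sky is blue."]

plain_documents = as_plain_text_documents(chunks)
custom_document = as_custom_content_document(chunks)
print(len(plain_documents))  # 2
print(len(custom_document["source"]["content"]))  # 2
```

With the plain text version, Claude can cite either sentence of the first chunk on its own. With the custom content version, the smallest citable unit is the whole chunk.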

### Citable versus non-citable content

* Claude can cite text in a document’s `source` content.
* `title` and `context` are optional fields. Claude can read them but doesn’t cite them.
* `title` is limited in length, so use `context` to store document metadata as text or stringified JSON.
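
For example, a minimal sketch of storing metadata in `context` might look like the following. The metadata keys and values are hypothetical.

```python
import json

# Hypothetical metadata: Claude can read it, but it isn't citable.
metadata = {"author": "Example Author", "section": "colors"}

document = {
    "type": "document",
    # Only the text in "source" can be cited.
    "source": {
        "type": "text",
        "media_type": "text/plain",
        "data": "The grass is green. The sky is blue.",
    },
    "title": "My Document",
    # Serialize the dictionary so that "context" holds a string.
    "context": json.dumps(metadata),
    "citations": {"enabled": True},
}

print(document["context"])  # {"author": "Example Author", "section": "colors"}
```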

### Citation indices

* Document indices are 0-indexed and count every document content block in the request, across all messages.
* Character indices are 0-indexed, and the end index is exclusive.
* Page numbers are 1-indexed, and the end page number is exclusive.
* Content block indices are 0-indexed positions in the custom content document’s `content` list, and the end index is exclusive.
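
Exclusive end indices match Python's slices and ranges, so you can map a citation back to its source without adjusting the numbers. The following is a minimal sketch with hypothetical helpers and sample data. It assumes that character indices line up with Python string positions, which holds for the ASCII text used here.

```python
def collect_documents(messages: list[dict]) -> list[dict]:
    """Hypothetical helper: list document blocks across all messages, in order."""
    return [
        block
        for message in messages
        if isinstance(message["content"], list)  # Skip plain-string content
        for block in message["content"]
        if block["type"] == "document"
    ]


def resolve_char_citation(messages: list[dict], citation: dict) -> str:
    """Hypothetical helper: slice the cited text out of a plain text document."""
    document = collect_documents(messages)[citation["document_index"]]
    start, end = citation["start_char_index"], citation["end_char_index"]
    return document["source"]["data"][start:end]  # End index is exclusive


def text_document(data: str) -> dict:
    """Hypothetical helper: build a plain text document block."""
    source = {"type": "text", "media_type": "text/plain", "data": data}
    return {"type": "document", "source": source, "citations": {"enabled": True}}


messages = [
    {"role": "user", "content": [text_document("The grass is green. The sky is blue.")]},
    {"role": "assistant", "content": "Noted."},
    {"role": "user", "content": [text_document("Water is wet.")]},
]

first = {"document_index": 0, "start_char_index": 20, "end_char_index": 36}
second = {"document_index": 1, "start_char_index": 0, "end_char_index": 13}
print(resolve_char_citation(messages, first))  # The sky is blue.
print(resolve_char_citation(messages, second))  # Water is wet.

# A PDF citation from start page 3 to end page 5 covers pages 3 and 4.
cited_pages = list(range(3, 5))
print(cited_pages)  # [3, 4]
```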

### Token costs

* Enabling citations slightly increases input tokens because of system prompt additions and document chunking.
* Citations use few output tokens. The model outputs citations in a standardized internal format, which the API parses into cited text and document location indices. The `cited_text` field is provided for convenience and does not count toward output tokens.
* When you pass `cited_text` back in later conversation turns, it does not count toward input tokens either.
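
Because `cited_text` isn't counted as input, one reasonable approach is to pass the assistant's content back unchanged instead of stripping its citations. The following is a minimal sketch; the `add_follow_up` helper and the sample turn are hypothetical.

```python
def add_follow_up(
    messages: list[dict], assistant_content: list[dict], question: str
) -> list[dict]:
    """Hypothetical helper: extend the history with the cited reply and a new question."""
    return messages + [
        # Keep the blocks as returned, including their citations.
        {"role": "assistant", "content": assistant_content},
        {"role": "user", "content": [{"type": "text", "text": question}]},
    ]


# Hypothetical earlier turn; a real one would also contain the document block.
history = [{"role": "user", "content": [{"type": "text", "text": "What color is the sky?"}]}]
reply = [
    {
        "type": "text",
        "text": "The sky is blue.",
        "citations": [
            {
                "type": "char_location",
                "cited_text": "The sky is blue.",
                "document_index": 0,
                "document_title": "My Document",
                "start_char_index": 20,
                "end_char_index": 36,
            }
        ],
    }
]

next_messages = add_follow_up(history, reply, "And the grass?")
print([message["role"] for message in next_messages])  # ['user', 'assistant', 'user']
```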

## Feature compatibility

Citations work with other API features, including [prompt caching](https://platform.claude.com/docs/en/build-with-claude/prompt-caching), [token counting](https://platform.claude.com/docs/en/build-with-claude/token-counting), and [batch processing](https://platform.claude.com/docs/en/build-with-claude/batch-processing).

<Warning>
  **Citations and structured outputs are incompatible**

  You can’t use citations with [structured outputs](https://platform.claude.com/docs/en/build-with-claude/structured-outputs). If you enable citations on any user-provided document (`document` blocks or `search_result` blocks) and also include the `output_config.format` parameter (or the deprecated `output_format` parameter), the API returns a 400 error.

  Citations interleave citation blocks with text output, which conflicts with the strict JSON schema constraints of structured outputs.
</Warning>
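
If your code assembles requests from several sources, you might check for this conflict before sending. The following is a minimal sketch: the `conflicts_with_citations` helper is hypothetical, and it assumes that `document` and `search_result` blocks appear at the top level of each message's content.

```python
def conflicts_with_citations(request: dict) -> bool:
    """Hypothetical check: True if citations and structured outputs are both set."""
    # Assumption: citable blocks aren't nested inside other blocks.
    citations_enabled = any(
        block.get("citations", {}).get("enabled", False)
        for message in request["messages"]
        if isinstance(message["content"], list)
        for block in message["content"]
        if block["type"] in ("document", "search_result")
    )
    # Cover both the current parameter and the deprecated one.
    structured = "format" in request.get("output_config", {}) or "output_format" in request
    return citations_enabled and structured


document = {
    "type": "document",
    "source": {"type": "text", "media_type": "text/plain", "data": "The sky is blue."},
    "citations": {"enabled": True},
}
plain_request = {"messages": [{"role": "user", "content": [document]}]}
# The format value is an empty placeholder; only its presence matters here.
schema_request = {**plain_request, "output_config": {"format": {}}}

print(conflicts_with_citations(plain_request))  # False
print(conflicts_with_citations(schema_request))  # True
```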

### Get structured data with citations

To get a citation for each extracted value, prompt Claude to answer with one line per field. Then parse the lines into structured data in your code.

Avoid user or system prompts that ask for only JSON, such as “Return only a JSON object, no other text.” A request with such a prompt succeeds, but the response might contain few or no citations.

The following prompt asks for two fields from the plain text document in the example at the top of this page. Send it in place of that example’s question:

```text wrap
Extract these fields from the document: grass_color, sky_color.
Answer with one line per field in the form "field: value", and cite the document for each line. After the colon, write only the value, with no explanation or quotation.
```

In the following response, each value has its own citations:

```json
{
  "content": [
    { "type": "text", "text": "grass_color: " },
    {
      "type": "text",
      "text": "green",
      "citations": [
        {
          "type": "char_location",
          "cited_text": "The grass is green. ",
          "document_index": 0,
          "document_title": "My Document",
          "start_char_index": 0,
          "end_char_index": 20
        }
      ]
    },
    { "type": "text", "text": "\nsky_color: " },
    {
      "type": "text",
      "text": "blue",
      "citations": [
        {
          "type": "char_location",
          "cited_text": "The sky is blue.",
          "document_index": 0,
          "document_title": "My Document",
          "start_char_index": 20,
          "end_char_index": 36
        }
      ]
    }
  ]
}
```

To parse the response, follow these steps:

1. Read the `text` blocks in order, and add each block’s text to the current line. Start a new line at each newline character.
2. Attach each block’s `citations` to every line that contains part of its text. A cited block can hold only a value, as in this example, or a whole line.
3. Skip lines that have no colon. Split each remaining line at its first colon into a field name and a value, and trim spaces from both. Skip lines whose name isn’t one of your fields, such as a closing note.
4. Check that each field has a value and at least one citation. The API doesn’t guarantee either.
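
The steps above can be sketched as follows, assuming the response's `content` has been parsed into plain dictionaries. The `parse_fields` helper is hypothetical, and the sample citations are trimmed to `cited_text` for brevity.

```python
def parse_fields(content: list[dict], fields: list[str]) -> tuple[dict, list[str]]:
    """Hypothetical helper: return parsed fields and the names that failed checks."""
    # Steps 1 and 2: rebuild lines and attach citations to each line a block touches.
    lines = [{"text": "", "citations": []}]
    for block in content:
        if block["type"] != "text":
            continue
        for position, piece in enumerate(block["text"].split("\n")):
            if position > 0:
                lines.append({"text": "", "citations": []})
            lines[-1]["text"] += piece
            if piece:  # An empty piece adds no text to this line
                lines[-1]["citations"].extend(block.get("citations") or [])

    # Step 3: split at the first colon and keep only known field names.
    parsed = {}
    for line in lines:
        name, colon, value = line["text"].partition(":")
        name = name.strip()
        if colon and name in fields:
            parsed[name] = {"value": value.strip(), "citations": line["citations"]}

    # Step 4: flag fields that are missing, empty, or uncited.
    problems = [
        field
        for field in fields
        if field not in parsed
        or not parsed[field]["value"]
        or not parsed[field]["citations"]
    ]
    return parsed, problems


content = [
    {"type": "text", "text": "grass_color: "},
    {"type": "text", "text": "green", "citations": [{"cited_text": "The grass is green. "}]},
    {"type": "text", "text": "\nsky_color: "},
    {"type": "text", "text": "blue", "citations": [{"cited_text": "The sky is blue."}]},
]

parsed, problems = parse_fields(content, ["grass_color", "sky_color"])
print(parsed["grass_color"]["value"], parsed["sky_color"]["value"])  # green blue
print(problems)  # []
```

Returning `problems` instead of raising an error lets the caller decide whether to retry the request or accept an uncited value.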

### Using prompt caching with citations

You can’t cache the citation blocks in a response directly, but you can cache the source documents they reference. To do so, apply `cache_control` to your top-level document content blocks.

<CodeGroup>
  ```bash cURL
  curl https://api.anthropic.com/v1/messages \
    -H "content-type: application/json" \
    -H "x-api-key: $ANTHROPIC_API_KEY" \
    -H "anthropic-version: 2026-10-21" \
    -d '{
      "model": "claude-opus-5-6",
      "max_tokens": 1024,
      "messages": [
        {
          "role": "user",
          "content": [
            {
              "type": "document",
              "source": {
                "type": "text",
                "media_type": "text/plain",
                "data": "This is a very long document with thousands of words..."
              },
              "citations": {"enabled": true},
              "cache_control": {"type": "ephemeral"}
            },
            {
              "type": "text",
              "text": "What does this document say about API features?"
            }
          ]
        }
      ]
    }'
  ```

  ```bash CLI
  ant messages create --model claude-opus-5-6 --max-tokens 1024 <<'YAML'
  messages:
    - role: user
      content:
        - type: document
          source:
            type: text
            media_type: text/plain
            data: This is a very long document with thousands of words...
          citations:
            enabled: true
          cache_control:
            type: ephemeral
        - type: text
          text: What does this document say about API features?
  YAML
  ```

  ```python Python
  import anthropic

  client = anthropic.Anthropic()

  # Long document content (for example, technical documentation)
  long_document = (
      "This is a very long document with thousands of words..." + " ... " * 1000
  )  # Minimum cacheable length

  response = client.messages.create(
      model="claude-opus-5-6",
      max_tokens=1024,
      messages=[
          {
              "role": "user",
              "content": [
                  {
                      "type": "document",
                      "source": {
                          "type": "text",
                          "media_type": "text/plain",
                          "data": long_document,
                      },
                      "citations": {"enabled": True},
                      "cache_control": {
                          "type": "ephemeral"
                      },  # Cache the document content
                  },
                  {
                      "type": "text",
                      "text": "What does this document say about API features?",
                  },
              ],
          }
      ],
  )
  print(response)
  ```

  ```typescript TypeScript
  import Anthropic from "@anthropic-ai/sdk";

  const client = new Anthropic();

  // Long document content (for example, technical documentation)
  const longDocument =
    "This is a very long document with thousands of words..." + " ... ".repeat(1000); // Minimum cacheable length

  const response = await client.messages.create({
    model: "claude-opus-5-6",
    max_tokens: 1024,
    messages: [
      {
        role: "user",
        content: [
          {
            type: "document",
            source: {
              type: "text",
              media_type: "text/plain",
              data: longDocument
            },
            citations: { enabled: true },
            cache_control: { type: "ephemeral" } // Cache the document content
          },
          {
            type: "text",
            text: "What does this document say about API features?"
          }
        ]
      }
    ]
  });
  console.log(response);
  ```

  ```csharp C#
  var client = new AnthropicClient();

  // Long document content (for example, technical documentation)
  var longDocument =
      "This is a very long document with thousands of words..."
      + string.Concat(Enumerable.Repeat(" ... ", 1000)); // Minimum cacheable length

  var response = await client.Messages.Create(
      new()
      {
          Model = Model.ClaudeOpus5_6,
          MaxTokens = 1024,
          Messages =
          [
              new UserMessageParam
              {
                  Content = new List<ContentBlockParam>
                  {
                      new ContentBlockParam(new DocumentBlockParam(
                          new DocumentBlockParamSource(new PlainTextSource() { Data = longDocument })
                      )
                      {
                          Citations = new CitationsConfigParam { Enabled = true },
                          CacheControl = new CacheControlEphemeral(), // Cache the document content
                      }),
                      new ContentBlockParam(new TextBlockParam("What does this document say about API features?")),
                  },
              },
          ],
      }
  );

  Console.WriteLine(response);
  ```

  ```go Go
  client := anthropic.NewClient()

  // Long document content (for example, technical documentation)
  longDocument := "This is a very long document with thousands of words..." +
  	strings.Repeat(" ... ", 1000) // Minimum cacheable length

  response, err := client.Messages.New(context.TODO(), anthropic.MessageNewParams{
  	Model:     anthropic.ModelClaudeOpus5_6,
  	MaxTokens: 1024,
  	Messages: []anthropic.MessageParam{
  		anthropic.NewUserMessage(
  			anthropic.ContentBlockParamUnion{
  				OfDocument: &anthropic.DocumentBlockParam{
  					Source: anthropic.DocumentBlockParamSourceUnion{
  						OfText: &anthropic.PlainTextSourceParam{Data: longDocument},
  					},
  					Citations:    anthropic.CitationsConfigParam{Enabled: anthropic.Bool(true)},
  					CacheControl: anthropic.NewCacheControlEphemeralParam(), // Cache the document content
  				},
  			},
  			anthropic.NewTextBlock("What does this document say about API features?"),
  		),
  	},
  })
  if err != nil {
  	log.Fatal(err)
  }
  fmt.Println(response)
  ```

  ```java Java
  AnthropicClient client = AnthropicOkHttpClient.fromEnv();

  // Long document content (for example, technical documentation)
  String longDocument =
      "This is a very long document with thousands of words..."
          + " ... ".repeat(1000); // Minimum cacheable length

  DocumentBlockParam documentParam = DocumentBlockParam.builder()
      .source(PlainTextSource.builder()
          .data(longDocument)
          .build())
      .citations(CitationsConfigParam.builder()
          .enabled(true)
          .build())
      .cacheControl(CacheControlEphemeral.builder().build()) // Cache the document content
      .build();

  TextBlockParam textBlockParam = TextBlockParam.builder()
      .text("What does this document say about API features?")
      .build();

  MessageCreateParams params = MessageCreateParams.builder()
      .model(Model.CLAUDE_OPUS_5_6)
      .maxTokens(1024)
      .addUserMessageOfContentBlockParams(
          List.of(
              ContentBlockParam.ofDocument(documentParam),
              ContentBlockParam.ofText(textBlockParam)
          )
      )
      .build();

  Message message = client.messages().create(params);
  IO.println(message);
  ```

  ```php PHP
  $client = new Client();

  // Long document content (for example, technical documentation)
  $longDocument =
      'This is a very long document with thousands of words...'
      . str_repeat(' ... ', 1000); // Minimum cacheable length

  $response = $client->messages->create(
      maxTokens: 1024,
      messages: [
          [
              'role' => 'user',
              'content' => [
                  [
                      'type' => 'document',
                      'source' => [
                          'type' => 'text',
                          'mediaType' => 'text/plain',
                          'data' => $longDocument,
                      ],
                      'citations' => ['enabled' => true],
                      'cacheControl' => ['type' => 'ephemeral'], // Cache the document content
                  ],
                  [
                      'type' => 'text',
                      'text' => 'What does this document say about API features?',
                  ],
              ],
          ],
      ],
      model: Model::CLAUDE_OPUS_5_6,
  );

  echo json_encode($response, JSON_PRETTY_PRINT);
  ```

  ```ruby Ruby
  require "anthropic"

  client = Anthropic::Client.new

  # Long document content (for example, technical documentation)
  long_document =
    "This is a very long document with thousands of words..." +
    " ... " * 1000 # Minimum cacheable length

  response = client.messages.create(
    model: Anthropic::Model::CLAUDE_OPUS_5_6,
    max_tokens: 1024,
    messages: [
      {
        role: "user",
        content: [
          {
            type: "document",
            source: {
              type: "text",
              media_type: "text/plain",
              data: long_document
            },
            citations: { enabled: true },
            cache_control: { type: "ephemeral" } # Cache the document content
          },
          {
            type: "text",
            text: "What does this document say about API features?"
          }
        ]
      }
    ]
  )

  puts response
  ```

  ```rust Rust
  let client = Client::from_env()?;

  // Long document content (for example, technical documentation)
  let padding = " ... ".repeat(1000); // Minimum cacheable length
  let long_document = format!("This is a very long document with thousands of words...{padding}");

  let document = DocumentBlockParam::from_text(long_document)
      .citations(CitationsConfigParam::new().enabled(true))
      .cache_control(CacheControl::ephemeral()); // Cache the document content
  let question = MessageParam::user([
      document.into(),
      ContentBlockParam::text("What does this document say about API features?"),
  ]);
  let params = MessageCreateParams::builder()
      .model(Model::ClaudeOpus5_6)
      .max_tokens(1024)
      .messages([question])
      .build();
  let response = client.messages().create(params).await?;
  println!("{response:#?}");
  ```
</CodeGroup>

In this example:

* `cache_control` on the document block caches the document content.
* Citations are enabled on the same block, so Claude can cite the cached document.
* The document text is a placeholder. Content shorter than the model’s minimum cacheable length isn’t cached.
* Later requests that send the same document can read it from the cache.
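
A cache hit depends on the prompt being identical up to the cached block, so one approach is to build the document block once and vary only the question after it. The following is a minimal sketch; the `build_request` helper and the second question are hypothetical.

```python
def build_request(document: dict, question: str) -> dict:
    """Hypothetical helper: put the cached document before the changing question."""
    return {
        "model": "claude-opus-5-6",
        "max_tokens": 1024,
        "messages": [
            {
                "role": "user",
                "content": [document, {"type": "text", "text": question}],
            }
        ],
    }


# Build the block once so that every request sends identical content.
document = {
    "type": "document",
    "source": {
        "type": "text",
        "media_type": "text/plain",
        "data": "This is a very long document with thousands of words...",
    },
    "citations": {"enabled": True},
    "cache_control": {"type": "ephemeral"},
}

questions = [
    "What does this document say about API features?",
    "Which limits does it mention?",
]
requests = [build_request(document, question) for question in questions]

# The cached block matches across requests; only the question differs.
first, second = (request["messages"][0]["content"] for request in requests)
print(first[0] == second[0], first[1] == second[1])  # True False
```

You can pass each dictionary to the Python example above as `client.messages.create(**request)`.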

## Document types

### Choosing a document type

Citations support three document types. You can provide documents directly in the message (base64, text, or URL), or upload them through the [Files API](https://platform.claude.com/docs/en/build-with-claude/files) and reference them by `file_id`:

| Type | Best for | Chunking | Citation format |
| ----- | ----- | ----- | ----- |
| Plain text | Simple text documents, prose | Sentence | Character indices (0-indexed) |
| PDF | PDF files with text content | Sentence | Page numbers (1-indexed) |
| Custom content | Lists, transcripts, special formatting, more granular citations | No additional chunking | Block indices (0-indexed) |

<Note>
  For file types that the `document` block doesn’t support (for example, .docx and .xlsx), convert the files to plain text and include that text directly in the message content. You can also upload files that are already plain text, such as .csv and .md files, with an explicit `text/plain` content type. See [Working with other file formats](https://platform.claude.com/docs/en/build-with-claude/files#working-with-other-file-formats).
</Note>
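
As an illustration of that conversion, the following minimal sketch extracts paragraph text from a .docx file with the standard library and wraps it in a plain text document. The `docx_to_text` helper and the in-memory sample file are hypothetical. It keeps only paragraph text and drops formatting and table layout, so a dedicated parser is likely a better fit for complex files.

```python
import io
import xml.etree.ElementTree as ET
import zipfile

NAMESPACE = "http://schemas.openxmlformats.org/wordprocessingml/2006/main"


def docx_to_text(data: bytes) -> str:
    """Hypothetical helper: return the non-empty paragraphs, one per line."""
    # A .docx file is a ZIP archive; assume the body is in word/document.xml.
    with zipfile.ZipFile(io.BytesIO(data)) as archive:
        root = ET.fromstring(archive.read("word/document.xml"))
    paragraphs = (
        "".join(node.text or "" for node in paragraph.iter(f"{{{NAMESPACE}}}t"))
        for paragraph in root.iter(f"{{{NAMESPACE}}}p")
    )
    return "\n".join(text for text in paragraphs if text)


# Hypothetical stand-in for a real file: an archive with only the body XML.
body = (
    f'<w:document xmlns:w="{NAMESPACE}"><w:body>'
    "<w:p><w:r><w:t>The grass is green.</w:t></w:r></w:p>"
    "<w:p><w:r><w:t>The sky is blue.</w:t></w:r></w:p>"
    "</w:body></w:document>"
)
buffer = io.BytesIO()
with zipfile.ZipFile(buffer, "w") as archive:
    archive.writestr("word/document.xml", body)

document = {
    "type": "document",
    "source": {
        "type": "text",
        "media_type": "text/plain",
        "data": docx_to_text(buffer.getvalue()),
    },
    "citations": {"enabled": True},
}
print(document["source"]["data"])
```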

### Plain text documents

Plain text documents are automatically chunked into sentences. You can provide them inline or by reference with their `file_id`:

<Tabs>
  <Tab title="Inline text">
    For a complete plain text request, see the first example on this page. The document block uses a `text` source:

    ```json
    {
      "type": "document",
      "source": {
        "type": "text",
        "media_type": "text/plain",
        "data": "Plain text content..."
      },
      "title": "Document Title",
      "context": "Context about the document that will not be cited from",
      "citations": { "enabled": true }
    }
    ```
  </Tab>

  <Tab title="Files API">
    In these examples, the `source` of a `document` block references a file uploaded through the [Files API](https://platform.claude.com/docs/en/build-with-claude/files). The file ID in each example is the `id` that the upload returns (see [Uploading a file](https://platform.claude.com/docs/en/build-with-claude/files#uploading-a-file)).

    <CodeGroup>
      ```bash cURL
      curl -X POST https://api.anthropic.com/v1/messages \
        -H "x-api-key: $ANTHROPIC_API_KEY" \
        -H "anthropic-version: 2026-10-21" \
        -H "content-type: application/json" \
        -d '{
          "model": "claude-opus-5-6",
          "max_tokens": 1024,
          "messages": [
            {
              "role": "user",
              "content": [
                {
                  "type": "document",
                  "source": {"type": "file", "file_id": "'"$FILE_ID"'"},
                  "title": "Document Title",
                  "context": "Context about the document that will not be cited from",
                  "citations": {"enabled": true}
                },
                {
                  "type": "text",
                  "text": "Summarize this document."
                }
              ]
            }
          ]
        }'
      ```

      ```bash CLI
      ant messages create <<YAML
      model: claude-opus-5-6
      max_tokens: 1024
      messages:
        - role: user
          content:
            - type: document
              source:
                type: file
                file_id: $FILE_ID
              title: Document Title
              context: Context about the document that will not be cited from
              citations:
                enabled: true
            - type: text
              text: Summarize this document.
      YAML
      ```

      ```python Python
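      import os

      import anthropic

      client = anthropic.Anthropic()

      # Assumes FILE_ID holds the `id` returned by the Files API upload.
      file_id = os.environ["FILE_ID"]

      cited_response = client.messages.create(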
          model="claude-opus-5-6",
          max_tokens=1024,
          messages=[
              {
                  "role": "user",
                  "content": [
                      {
                          "type": "document",
                          "source": {"type": "file", "file_id": file_id},
                          "title": "Document Title",
                          "context": "Context about the document that will not be cited from",
                          "citations": {"enabled": True},
                      },
                      {"type": "text", "text": "Summarize this document."},
                  ],
              }
          ],
      )
      print(cited_response)
      ```

      ```typescript TypeScript
      const citedResponse = await client.messages.create({
        model: "claude-opus-5-6",
        max_tokens: 1024,
        messages: [
          {
            role: "user",
            content: [
              {
                type: "document",
                source: { type: "file", file_id: uploaded.id },
                title: "Document Title",
                context: "Context about the document that will not be cited from",
                citations: { enabled: true }
              },
              {
                type: "text",
                text: "Summarize this document."
              }
            ]
          }
        ]
      });
      console.log(citedResponse);
      ```

      ```csharp C#
      var citedResponse = await client.Messages.Create(
          new MessageCreateParams
          {
              Model = Model.ClaudeOpus5_6,
              MaxTokens = 1024,
              Messages =
              [
                  new UserMessageParam
                  {
                      Content = new List<ContentBlockParam>
                      {
                          new DocumentBlockParam
                          {
                              Source = new FileDocumentSource { FileID = fileId },
                              Title = "Document Title",
                              Context = "Context about the document that will not be cited from",
                              Citations = new CitationsConfigParam { Enabled = true },
                          },
                          new TextBlockParam { Text = "Summarize this document." },
                      }
                  }
              ]
          });

      Console.WriteLine(citedResponse);
      ```

      ```go Go
      citedMsg, err := client.Messages.New(context.Background(),
      	anthropic.MessageNewParams{
      		Model:     anthropic.ModelClaudeOpus5_6,
      		MaxTokens: 1024,
      		Messages: []anthropic.MessageParam{
      			anthropic.NewUserMessage(
      				anthropic.ContentBlockParamUnion{
      					OfDocument: &anthropic.DocumentBlockParam{
      						Source: anthropic.DocumentBlockParamSourceUnion{
      							OfFile: &anthropic.FileDocumentSourceParam{FileID: fileID},
      						},
      						Title:     anthropic.String("Document Title"),
      						Context:   anthropic.String("Context about the document that will not be cited from"),
      						Citations: anthropic.CitationsConfigParam{Enabled: anthropic.Bool(true)},
      					},
      				},
      				anthropic.NewTextBlock("Summarize this document."),
      			),
      		},
      	})
      if err != nil {
      	log.Fatal(err)
      }
      fmt.Println(citedMsg)
      ```

      ```java Java
      MessageCreateParams citedParams = MessageCreateParams.builder()
          .model(Model.CLAUDE_OPUS_5_6)
          .maxTokens(1024)
          .addUserMessageOfContentBlockParams(List.of(
              ContentBlockParam.ofDocument(DocumentBlockParam.builder()
                  .fileSource(fileId)
                  .title("Document Title")
                  .context("Context about the document that will not be cited from")
                  .citations(CitationsConfigParam.builder()
                      .enabled(true)
                      .build())
                  .build()),
              ContentBlockParam.ofText(TextBlockParam.builder()
                  .text("Summarize this document.")
                  .build())
          ))
          .build();

      Message citedMessage = client.messages().create(citedParams);
      IO.println(citedMessage);
      ```

      ```php PHP
      $citedResponse = $client->messages->create(
          maxTokens: 1024,
          messages: [
              [
                  'role' => 'user',
                  'content' => [
                      [
                          'type' => 'document',
                          'source' => ['type' => 'file', 'fileID' => $fileId],
                          'title' => 'Document Title',
                          'context' => 'Context about the document that will not be cited from',
                          'citations' => ['enabled' => true],
                      ],
                      ['type' => 'text', 'text' => 'Summarize this document.'],
                  ],
              ],
          ],
          model: Model::CLAUDE_OPUS_5_6,
      );

      echo $citedResponse;
      ```

      ```ruby Ruby
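      require "anthropic"

      client = Anthropic::Client.new

      # Assumes FILE_ID holds the `id` returned by the Files API upload.
      file_id = ENV.fetch("FILE_ID")

      cited_response = client.messages.create(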
        model: Anthropic::Model::CLAUDE_OPUS_5_6,
        max_tokens: 1024,
        messages: [
          {
            role: "user",
            content: [
              {
                type: "document",
                source: { type: "file", file_id: file_id },
                title: "Document Title",
                context: "Context about the document that will not be cited from",
                citations: { enabled: true }
              },
              {
                type: "text",
                text: "Summarize this document."
              }
            ]
          }
        ]
      )

      puts cited_response
      ```

      ```rust Rust
      let document = DocumentBlockParam::from_file_id(&file_id)
          .title("Document Title")
          .context("Context about the document that will not be cited from")
          .citations(CitationsConfigParam::new().enabled(true));
      let question = MessageParam::user([
          document.into(),
          ContentBlockParam::text("Summarize this document."),
      ]);
      let params = MessageCreateParams::builder()
          .model(Model::ClaudeOpus5_6)
          .max_tokens(1024)
          .messages([question])
          .build();
      let cited_response = client.messages().create(params).await?;
      println!("{cited_response:#?}");
      ```
    </CodeGroup>
  </Tab>
</Tabs>
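
The inline and Files API variants differ only in the `source` object. If your application supports both, a small builder can keep the other fields consistent. This is a sketch: `plain_text_document` is a hypothetical helper, `"example-file-id"` is a placeholder, and the field names come from the examples on this page.

```python
from typing import Optional


def plain_text_document(
    title: str,
    *,
    text: Optional[str] = None,
    file_id: Optional[str] = None,
    context: Optional[str] = None,
) -> dict:
    """Hypothetical helper: build a citable plain text document block."""
    # Exactly one source must be given: inline text or an uploaded file ID.
    if (text is None) == (file_id is None):
        raise ValueError("Pass exactly one of text or file_id")

    if text is not None:
        source = {"type": "text", "media_type": "text/plain", "data": text}
    else:
        source = {"type": "file", "file_id": file_id}

    block = {
        "type": "document",
        "source": source,
        "title": title,
        "citations": {"enabled": True},
    }
    # Include context only when provided; it is not cited from.
    if context is not None:
        block["context"] = context
    return block


inline_block = plain_text_document("Document Title", text="Plain text content...")
# Placeholder ID: use the `id` returned by your own upload.
file_block = plain_text_document("Document Title", file_id="example-file-id")
print(inline_block["source"])
print(file_block["source"])
```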

<Accordion title="Example plain text citation">
  ```json
  {
    "type": "char_location",
    "cited_text": "The exact text being cited", // not counted toward output tokens
    "document_index": 0,
    "document_title": "Document Title",
    "start_char_index": 0, // 0-indexed
    "end_char_index": 50 // exclusive
  }
  ```
</Accordion>
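
Because `start_char_index` is 0-indexed and `end_char_index` is exclusive, the pair maps onto a half-open slice of the source text. The following sketch resolves a `char_location` citation against the text you sent. The helper `resolve_char_citation` and the hand-written citation are illustrative, and `document_index` is the 0-indexed position of the document in the request.

```python
def resolve_char_citation(citation: dict, documents: list) -> str:
    """Hypothetical helper: return the cited span from the original text."""
    if citation["type"] != "char_location":
        raise ValueError(f"Unsupported citation type: {citation['type']}")
    # List documents in the same order as in the request.
    source = documents[citation["document_index"]]
    # The start is inclusive and the end is exclusive, like a Python slice.
    return source[citation["start_char_index"] : citation["end_char_index"]]


documents = ["The grass is green. The sky is blue."]

# Hand-written citation for illustration, not actual API output.
citation = {
    "type": "char_location",
    "cited_text": "The sky is blue.",
    "document_index": 0,
    "document_title": "Document Title",
    "start_char_index": 20,
    "end_char_index": 36,
}

span = resolve_char_citation(citation, documents)
matches = span == citation["cited_text"]
print(span)  # The sky is blue.
print(matches)  # True
```

The same offsets let you highlight the cited span in your own UI without searching for `cited_text`, which helps when a sentence appears more than once in a document.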

### PDF documents

You can provide PDF documents as base64-encoded data, as a URL, or by `file_id`. The API extracts their text and chunks it into sentences.

Claude can’t cite images, so it can’t cite a scanned PDF that contains no extractable text.
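
One way to catch scanned PDFs before you send a request is to extract each page's text locally and flag pages that are nearly empty. The following is a rough heuristic, not how the API decides what is citable: `find_textless_pages` and the `min_chars` threshold are hypothetical, and the sketch assumes you already have one string per page from a PDF text extractor of your choice.

```python
def find_textless_pages(page_texts: list, min_chars: int = 20) -> list:
    """Hypothetical helper: return 1-based numbers of pages with little or no text."""
    flagged = []
    for number, text in enumerate(page_texts, start=1):
        # Count non-whitespace characters only. The threshold of 20 is an
        # arbitrary assumption; tune it for your documents.
        if len("".join(text.split())) < min_chars:
            flagged.append(number)
    return flagged


# Sample per-page text standing in for the output of a PDF extractor.
page_texts = ["The grass is green. The sky is blue.", "", "  \n "]

textless = find_textless_pages(page_texts)
print(textless)  # [2, 3]
if len(textless) == len(page_texts):
    print("No extractable text found; the PDF is likely a scan.")
```

A local extractor may not match the API's extraction exactly, so treat the result as a hint. If a PDF turns out to be a scan, one option is to run OCR on it and send the result as a plain text document.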

<Tabs>
  <Tab title="Base64">
    <CodeGroup>
      ```bash cURL
      PDF_BASE64=$(base64 /path/to/document.pdf | tr -d '\n')

      curl https://api.anthropic.com/v1/messages \
        -H "content-type: application/json" \
        -H "x-api-key: $ANTHROPIC_API_KEY" \
        -H "anthropic-version: 2026-10-21" \
        -d @- <<EOF
      {
        "model": "claude-opus-5-6",
        "max_tokens": 1024,
        "messages": [
          {
            "role": "user",
            "content": [
              {
                "type": "document",
                "source": {
                  "type": "base64",
                  "media_type": "application/pdf",
                  "data": "$PDF_BASE64"
                },
                "title": "Document Title",
                "context": "Context about the document that will not be cited from",
                "citations": {"enabled": true}
              },
              {
                "type": "text",
                "text": "Summarize this document."
              }
            ]
          }
        ]
      }
      EOF
      ```

      ```bash CLI
      ant messages create <<'YAML'
      model: claude-opus-5-6
      max_tokens: 1024
      messages:
        - role: user
          content:
            - type: document
              source:
                type: base64
                media_type: application/pdf
                data: "@/path/to/document.pdf"
              title: Document Title
              context: Context about the document that will not be cited from
              citations:
                enabled: true
            - type: text
              text: Summarize this document.
      YAML
      ```

      ```python Python
      import base64
      import pathlib

      import anthropic

      client = anthropic.Anthropic()

      pdf_base64 = base64.standard_b64encode(
          pathlib.Path("/path/to/document.pdf").read_bytes()
      ).decode()

      response = client.messages.create(
          model="claude-opus-5-6",
          max_tokens=1024,
          messages=[
              {
                  "role": "user",
                  "content": [
                      {
                          "type": "document",
                          "source": {
                              "type": "base64",
                              "media_type": "application/pdf",
                              "data": pdf_base64,
                          },
                          "title": "Document Title",
                          "context": "Context about the document that will not be cited from",
                          "citations": {"enabled": True},
                      },
                      {"type": "text", "text": "Summarize this document."},
                  ],
              }
          ],
      )
      print(response)
      ```

      ```typescript TypeScript
      import { readFile } from "node:fs/promises";
      import Anthropic from "@anthropic-ai/sdk";

      const client = new Anthropic();

      const pdfBase64 = Buffer.from(await readFile("/path/to/document.pdf")).toString("base64");

      const response = await client.messages.create({
        model: "claude-opus-5-6",
        max_tokens: 1024,
        messages: [
          {
            role: "user",
            content: [
              {
                type: "document",
                source: {
                  type: "base64",
                  media_type: "application/pdf",
                  data: pdfBase64
                },
                title: "Document Title",
                context: "Context about the document that will not be cited from",
                citations: { enabled: true }
              },
              {
                type: "text",
                text: "Summarize this document."
              }
            ]
          }
        ]
      });
      console.log(response);
      ```

      ```csharp C#
      var client = new AnthropicClient();

      var pdfBase64 = Convert.ToBase64String(await File.ReadAllBytesAsync("/path/to/document.pdf"));

      var response = await client.Messages.Create(
          new()
          {
              Model = Model.ClaudeOpus5_6,
              MaxTokens = 1024,
              Messages =
              [
                  new UserMessageParam
                  {
                      Content = new List<ContentBlockParam>
                      {
                          new ContentBlockParam(new DocumentBlockParam(
                              new DocumentBlockParamSource(new Base64PdfSource() { Data = pdfBase64 })
                          )
                          {
                              Title = "Document Title",
                              Context = "Context about the document that will not be cited from",
                              Citations = new CitationsConfigParam { Enabled = true },
                          }),
                          new ContentBlockParam(new TextBlockParam("Summarize this document.")),
                      },
                  },
              ],
          }
      );

      Console.WriteLine(response);
      ```

      ```go Go
      client := anthropic.NewClient()

      pdfBytes, err := os.ReadFile("/path/to/document.pdf")
      if err != nil {
      	log.Fatal(err)
      }
      pdfBase64 := base64.StdEncoding.EncodeToString(pdfBytes)

      response, err := client.Messages.New(context.TODO(), anthropic.MessageNewParams{
      	Model:     anthropic.ModelClaudeOpus5_6,
      	MaxTokens: 1024,
      	Messages: []anthropic.MessageParam{
      		anthropic.NewUserMessage(
      			anthropic.ContentBlockParamUnion{
      				OfDocument: &anthropic.DocumentBlockParam{
      					Source: anthropic.DocumentBlockParamSourceUnion{
      						OfBase64: &anthropic.Base64PDFSourceParam{
      							Data: pdfBase64,
      						},
      					},
      					Title:     anthropic.String("Document Title"),
      					Context:   anthropic.String("Context about the document that will not be cited from"),
      					Citations: anthropic.CitationsConfigParam{Enabled: anthropic.Bool(true)},
      				},
      			},
      			anthropic.NewTextBlock("Summarize this document."),
      		),
      	},
      })
      if err != nil {
      	log.Fatal(err)
      }
      fmt.Println(response)
      ```

      ```java Java
      AnthropicClient client = AnthropicOkHttpClient.fromEnv();

      byte[] pdfBytes = Files.readAllBytes(Path.of("/path/to/document.pdf"));
      String pdfBase64 = Base64.getEncoder().encodeToString(pdfBytes);

      DocumentBlockParam documentParam = DocumentBlockParam.builder()
          .source(Base64PdfSource.builder()
              .data(pdfBase64)
              .build())
          .title("Document Title")
          .context("Context about the document that will not be cited from")
          .citations(CitationsConfigParam.builder()
              .enabled(true)
              .build())
          .build();

      MessageCreateParams params = MessageCreateParams.builder()
          .model(Model.CLAUDE_OPUS_5_6)
          .maxTokens(1024)
          .addUserMessageOfContentBlockParams(
              List.of(
                  ContentBlockParam.ofDocument(documentParam),
                  ContentBlockParam.ofText(TextBlockParam.builder()
                      .text("Summarize this document.")
                      .build())
              )
          )
          .build();

      Message message = client.messages().create(params);
      IO.println(message);
      ```

      ```php PHP
      $client = new Client();

      $pdfBytes = file_get_contents('/path/to/document.pdf')
          ?: throw new \RuntimeException('Could not read /path/to/document.pdf.');
      $pdfBase64 = base64_encode($pdfBytes);

      $response = $client->messages->create(
          maxTokens: 1024,
          messages: [
              [
                  'role' => 'user',
                  'content' => [
                      [
                          'type' => 'document',
                          'source' => [
                              'type' => 'base64',
                              'mediaType' => 'application/pdf',
                              'data' => $pdfBase64,
                          ],
                          'title' => 'Document Title',
                          'context' => 'Context about the document that will not be cited from',
                          'citations' => ['enabled' => true],
                      ],
                      [
                          'type' => 'text',
                          'text' => 'Summarize this document.',
                      ],
                  ],
              ],
          ],
          model: Model::CLAUDE_OPUS_5_6,
      );

      echo json_encode($response, JSON_PRETTY_PRINT);
      ```

      ```ruby Ruby
      require "anthropic"
      require "base64"

      client = Anthropic::Client.new

      pdf_base64 = Base64.strict_encode64(File.binread("/path/to/document.pdf"))

      response = client.messages.create(
        model: Anthropic::Model::CLAUDE_OPUS_5_6,
        max_tokens: 1024,
        messages: [
          {
            role: "user",
            content: [
              {
                type: "document",
                source: {
                  type: "base64",
                  media_type: "application/pdf",
                  data: pdf_base64
                },
                title: "Document Title",
                context: "Context about the document that will not be cited from",
                citations: { enabled: true }
              },
              {
                type: "text",
                text: "Summarize this document."
              }
            ]
          }
        ]
      )

      puts response
      ```

      ```rust Rust
      let client = Client::from_env()?;

      let pdf = tokio::fs::read("/path/to/document.pdf").await?;

      let document = DocumentBlockParam::from_pdf_bytes(pdf)
          .title("Document Title")
          .context("Context about the document that will not be cited from")
          .citations(CitationsConfigParam::new().enabled(true));
      let question = MessageParam::user([
          document.into(),
          ContentBlockParam::text("Summarize this document."),
      ]);
      let params = MessageCreateParams::builder()
          .model(Model::ClaudeOpus5_6)
          .max_tokens(1024)
          .messages([question])
          .build();
      let response = client.messages().create(params).await?;
      println!("{response:#?}");
      ```
    </CodeGroup>
  </Tab>

  <Tab title="URL">
    <CodeGroup>
      ```bash cURL
      curl https://api.anthropic.com/v1/messages \
        -H "content-type: application/json" \
        -H "x-api-key: $ANTHROPIC_API_KEY" \
        -H "anthropic-version: 2026-10-21" \
        -d '{
          "model": "claude-opus-5-6",
          "max_tokens": 1024,
          "messages": [
            {
              "role": "user",
              "content": [
                {
                  "type": "document",
                  "source": {
                    "type": "url",
                    "url": "https://assets.anthropic.com/m/1cd9d098ac3e6467/original/Claude-3-Model-Card-October-Addendum.pdf"
                  },
                  "title": "Document Title",
                  "context": "Context about the document that will not be cited from",
                  "citations": {"enabled": true}
                },
                {
                  "type": "text",
                  "text": "Summarize this document."
                }
              ]
            }
          ]
        }'
      ```

      ```bash CLI
      ant messages create <<'YAML'
      model: claude-opus-5-6
      max_tokens: 1024
      messages:
        - role: user
          content:
            - type: document
              source:
                type: url
                url: https://assets.anthropic.com/m/1cd9d098ac3e6467/original/Claude-3-Model-Card-October-Addendum.pdf
              title: Document Title
              context: Context about the document that will not be cited from
              citations:
                enabled: true
            - type: text
              text: Summarize this document.
      YAML
      ```

      ```python Python
      import anthropic

      client = anthropic.Anthropic()

      response = client.messages.create(
          model="claude-opus-5-6",
          max_tokens=1024,
          messages=[
              {
                  "role": "user",
                  "content": [
                      {
                          "type": "document",
                          "source": {
                              "type": "url",
                              "url": "https://assets.anthropic.com/m/1cd9d098ac3e6467/original/Claude-3-Model-Card-October-Addendum.pdf",
                          },
                          "title": "Document Title",
                          "context": "Context about the document that will not be cited from",
                          "citations": {"enabled": True},
                      },
                      {"type": "text", "text": "Summarize this document."},
                  ],
              }
          ],
      )
      print(response)
      ```

      ```typescript TypeScript
      import Anthropic from "@anthropic-ai/sdk";

      const client = new Anthropic();

      const response = await client.messages.create({
        model: "claude-opus-5-6",
        max_tokens: 1024,
        messages: [
          {
            role: "user",
            content: [
              {
                type: "document",
                source: {
                  type: "url",
                  url: "https://assets.anthropic.com/m/1cd9d098ac3e6467/original/Claude-3-Model-Card-October-Addendum.pdf"
                },
                title: "Document Title",
                context: "Context about the document that will not be cited from",
                citations: { enabled: true }
              },
              {
                type: "text",
                text: "Summarize this document."
              }
            ]
          }
        ]
      });
      console.log(response);
      ```

      ```csharp C#
      var client = new AnthropicClient();

      var response = await client.Messages.Create(
          new()
          {
              Model = Model.ClaudeOpus5_6,
              MaxTokens = 1024,
              Messages =
              [
                  new UserMessageParam
                  {
                      Content = new List<ContentBlockParam>
                      {
                          new ContentBlockParam(new DocumentBlockParam(
                              new DocumentBlockParamSource(new UrlPdfSource()
                              {
                                  Url = "https://assets.anthropic.com/m/1cd9d098ac3e6467/original/Claude-3-Model-Card-October-Addendum.pdf",
                              })
                          )
                          {
                              Title = "Document Title",
                              Context = "Context about the document that will not be cited from",
                              Citations = new CitationsConfigParam { Enabled = true },
                          }),
                          new ContentBlockParam(new TextBlockParam("Summarize this document.")),
                      },
                  },
              ],
          }
      );

      Console.WriteLine(response);
      ```

      ```go Go
      client := anthropic.NewClient()

      response, err := client.Messages.New(context.TODO(), anthropic.MessageNewParams{
      	Model:     anthropic.ModelClaudeOpus5_6,
      	MaxTokens: 1024,
      	Messages: []anthropic.MessageParam{
      		anthropic.NewUserMessage(
      			anthropic.ContentBlockParamUnion{
      				OfDocument: &anthropic.DocumentBlockParam{
      					Source: anthropic.DocumentBlockParamSourceUnion{
      						OfURL: &anthropic.URLPDFSourceParam{
      							URL: "https://assets.anthropic.com/m/1cd9d098ac3e6467/original/Claude-3-Model-Card-October-Addendum.pdf",
      						},
      					},
      					Title:     anthropic.String("Document Title"),
      					Context:   anthropic.String("Context about the document that will not be cited from"),
      					Citations: anthropic.CitationsConfigParam{Enabled: anthropic.Bool(true)},
      				},
      			},
      			anthropic.NewTextBlock("Summarize this document."),
      		),
      	},
      })
      if err != nil {
      	log.Fatal(err)
      }
      fmt.Println(response)
      ```

      ```java Java
      AnthropicClient client = AnthropicOkHttpClient.fromEnv();

      DocumentBlockParam documentParam = DocumentBlockParam.builder()
          .source(UrlPdfSource.builder()
              .url("https://assets.anthropic.com/m/1cd9d098ac3e6467/original/Claude-3-Model-Card-October-Addendum.pdf")
              .build())
          .title("Document Title")
          .context("Context about the document that will not be cited from")
          .citations(CitationsConfigParam.builder()
              .enabled(true)
              .build())
          .build();

      MessageCreateParams params = MessageCreateParams.builder()
          .model(Model.CLAUDE_OPUS_5_6)
          .maxTokens(1024)
          .addUserMessageOfContentBlockParams(
              List.of(
                  ContentBlockParam.ofDocument(documentParam),
                  ContentBlockParam.ofText(TextBlockParam.builder()
                      .text("Summarize this document.")
                      .build())
              )
          )
          .build();

      Message message = client.messages().create(params);
      IO.println(message);
      ```

      ```php PHP
      $client = new Client();

      $response = $client->messages->create(
          maxTokens: 1024,
          messages: [
              [
                  'role' => 'user',
                  'content' => [
                      [
                          'type' => 'document',
                          'source' => [
                              'type' => 'url',
                              'url' => 'https://assets.anthropic.com/m/1cd9d098ac3e6467/original/Claude-3-Model-Card-October-Addendum.pdf',
                          ],
                          'title' => 'Document Title',
                          'context' => 'Context about the document that will not be cited from',
                          'citations' => ['enabled' => true],
                      ],
                      [
                          'type' => 'text',
                          'text' => 'Summarize this document.',
                      ],
                  ],
              ],
          ],
          model: Model::CLAUDE_OPUS_5_6,
      );

      echo json_encode($response, JSON_PRETTY_PRINT);
      ```

      ```ruby Ruby
      require "anthropic"

      client = Anthropic::Client.new

      response = client.messages.create(
        model: Anthropic::Model::CLAUDE_OPUS_5_6,
        max_tokens: 1024,
        messages: [
          {
            role: "user",
            content: [
              {
                type: "document",
                source: {
                  type: "url",
                  url: "https://assets.anthropic.com/m/1cd9d098ac3e6467/original/Claude-3-Model-Card-October-Addendum.pdf"
                },
                title: "Document Title",
                context: "Context about the document that will not be cited from",
                citations: { enabled: true }
              },
              {
                type: "text",
                text: "Summarize this document."
              }
            ]
          }
        ]
      )

      puts response
      ```

      ```rust Rust
      let client = Client::from_env()?;

      let url = "https://assets.anthropic.com/m/1cd9d098ac3e6467/original/Claude-3-Model-Card-October-Addendum.pdf";
      let document = DocumentBlockParam::from_pdf_url(url)
          .title("Document Title")
          .context("Context about the document that will not be cited from")
          .citations(CitationsConfigParam::new().enabled(true));
      let question = MessageParam::user([
          document.into(),
          ContentBlockParam::text("Summarize this document."),
      ]);
      let params = MessageCreateParams::builder()
          .model(Model::ClaudeOpus5_6)
          .max_tokens(1024)
          .messages([question])
          .build();
      let response = client.messages().create(params).await?;
      println!("{response:#?}");
      ```
    </CodeGroup>
  </Tab>

  <Tab title="Files API">
    In these examples, the `source` of the `document` block references a PDF uploaded through the [Files API](https://platform.claude.com/docs/en/build-with-claude/files). The file ID in each example is the `id` that the upload returns (see [Uploading a file](https://platform.claude.com/docs/en/build-with-claude/files#uploading-a-file)).

    <CodeGroup>
      ```bash cURL
      curl -X POST https://api.anthropic.com/v1/messages \
        -H "x-api-key: $ANTHROPIC_API_KEY" \
        -H "anthropic-version: 2026-10-21" \
        -H "content-type: application/json" \
        -d '{
          "model": "claude-opus-5-6",
          "max_tokens": 1024,
          "messages": [
            {
              "role": "user",
              "content": [
                {
                  "type": "document",
                  "source": {"type": "file", "file_id": "'"$FILE_ID"'"},
                  "title": "Document Title",
                  "context": "Context about the document that will not be cited from",
                  "citations": {"enabled": true}
                },
                {
                  "type": "text",
                  "text": "Summarize this document."
                }
              ]
            }
          ]
        }'
      ```

      ```bash CLI
      ant messages create <<YAML
      model: claude-opus-5-6
      max_tokens: 1024
      messages:
        - role: user
          content:
            - type: document
              source:
                type: file
                file_id: $FILE_ID
              title: Document Title
              context: Context about the document that will not be cited from
              citations:
                enabled: true
            - type: text
              text: Summarize this document.
      YAML
      ```

      ```python Python
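      import os

      import anthropic

      client = anthropic.Anthropic()

      # Assumes FILE_ID holds the `id` returned by the Files API upload.
      file_id = os.environ["FILE_ID"]

      cited_response = client.messages.create(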
          model="claude-opus-5-6",
          max_tokens=1024,
          messages=[
              {
                  "role": "user",
                  "content": [
                      {
                          "type": "document",
                          "source": {"type": "file", "file_id": file_id},
                          "title": "Document Title",
                          "context": "Context about the document that will not be cited from",
                          "citations": {"enabled": True},
                      },
                      {"type": "text", "text": "Summarize this document."},
                  ],
              }
          ],
      )
      print(cited_response)
      ```

      ```typescript TypeScript
      const citedResponse = await client.messages.create({
        model: "claude-opus-5-6",
        max_tokens: 1024,
        messages: [
          {
            role: "user",
            content: [
              {
                type: "document",
                source: { type: "file", file_id: uploaded.id },
                title: "Document Title",
                context: "Context about the document that will not be cited from",
                citations: { enabled: true }
              },
              {
                type: "text",
                text: "Summarize this document."
              }
            ]
          }
        ]
      });
      console.log(citedResponse);
      ```

      ```csharp C#
      var citedResponse = await client.Messages.Create(
          new MessageCreateParams
          {
              Model = Model.ClaudeOpus5_6,
              MaxTokens = 1024,
              Messages =
              [
                  new UserMessageParam
                  {
                      Content = new List<ContentBlockParam>
                      {
                          new DocumentBlockParam
                          {
                              Source = new FileDocumentSource { FileID = fileId },
                              Title = "Document Title",
                              Context = "Context about the document that will not be cited from",
                              Citations = new CitationsConfigParam { Enabled = true },
                          },
                          new TextBlockParam { Text = "Summarize this document." },
                      }
                  }
              ]
          });

      Console.WriteLine(citedResponse);
      ```

      ```go Go
      citedMsg, err := client.Messages.New(context.Background(),
      	anthropic.MessageNewParams{
      		Model:     anthropic.ModelClaudeOpus5_6,
      		MaxTokens: 1024,
      		Messages: []anthropic.MessageParam{
      			anthropic.NewUserMessage(
      				anthropic.ContentBlockParamUnion{
      					OfDocument: &anthropic.DocumentBlockParam{
      						Source: anthropic.DocumentBlockParamSourceUnion{
      							OfFile: &anthropic.FileDocumentSourceParam{FileID: fileID},
      						},
      						Title:     anthropic.String("Document Title"),
      						Context:   anthropic.String("Context about the document that will not be cited from"),
      						Citations: anthropic.CitationsConfigParam{Enabled: anthropic.Bool(true)},
      					},
      				},
      				anthropic.NewTextBlock("Summarize this document."),
      			),
      		},
      	})
      if err != nil {
      	log.Fatal(err)
      }
      fmt.Println(citedMsg)
      ```

      ```java Java
      MessageCreateParams citedParams = MessageCreateParams.builder()
          .model(Model.CLAUDE_OPUS_5_6)
          .maxTokens(1024)
          .addUserMessageOfContentBlockParams(List.of(
              ContentBlockParam.ofDocument(DocumentBlockParam.builder()
                  .fileSource(fileId)
                  .title("Document Title")
                  .context("Context about the document that will not be cited from")
                  .citations(CitationsConfigParam.builder()
                      .enabled(true)
                      .build())
                  .build()),
              ContentBlockParam.ofText(TextBlockParam.builder()
                  .text("Summarize this document.")
                  .build())
          ))
          .build();

      Message citedMessage = client.messages().create(citedParams);
      IO.println(citedMessage);
      ```

      ```php PHP
      $citedResponse = $client->messages->create(
          maxTokens: 1024,
          messages: [
              [
                  'role' => 'user',
                  'content' => [
                      [
                          'type' => 'document',
                          'source' => ['type' => 'file', 'fileID' => $fileId],
                          'title' => 'Document Title',
                          'context' => 'Context about the document that will not be cited from',
                          'citations' => ['enabled' => true],
                      ],
                      ['type' => 'text', 'text' => 'Summarize this document.'],
                  ],
              ],
          ],
          model: Model::CLAUDE_OPUS_5_6,
      );

      echo $citedResponse;
      ```

      ```ruby Ruby
      cited_response = client.messages.create(
        model: Anthropic::Model::CLAUDE_OPUS_5_6,
        max_tokens: 1024,
        messages: [
          {
            role: "user",
            content: [
              {
                type: "document",
                source: { type: "file", file_id: file_id },
                title: "Document Title",
                context: "Context about the document that will not be cited from",
                citations: { enabled: true }
              },
              {
                type: "text",
                text: "Summarize this document."
              }
            ]
          }
        ]
      )

      puts cited_response
      ```

      ```rust Rust
      let document = DocumentBlockParam::from_file_id(&file_id)
          .title("Document Title")
          .context("Context about the document that will not be cited from")
          .citations(CitationsConfigParam::new().enabled(true));
      let question = MessageParam::user([
          document.into(),
          ContentBlockParam::text("Summarize this document."),
      ]);
      let params = MessageCreateParams::builder()
          .model(Model::ClaudeOpus5_6)
          .max_tokens(1024)
          .messages([question])
          .build();
      let cited_response = client.messages().create(params).await?;
      println!("{cited_response:#?}");
      ```
    </CodeGroup>
  </Tab>
</Tabs>

<Accordion title="Example PDF citation">
  ```json
  {
    "type": "page_location",
    "cited_text": "The exact text being cited", // not counted toward output tokens
    "document_index": 0,
    "document_title": "Document Title",
    "start_page_number": 1, // 1-indexed
    "end_page_number": 2 // exclusive
  }
  ```
</Accordion>
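
Because `start_page_number` is 1-indexed and `end_page_number` is exclusive, a citation with the values `1` and `2` covers only page 1. The following minimal sketch shows one way to turn that range into a label for display, assuming you have the citation as a plain dictionary. The helper names `cited_pages` and `page_label` are hypothetical and are not part of any SDK.

```python
def cited_pages(citation: dict) -> list[int]:
    """Hypothetical helper: list the 1-indexed pages a page_location citation covers."""
    # end_page_number is exclusive, which matches the semantics of range().
    return list(range(citation["start_page_number"], citation["end_page_number"]))


def page_label(citation: dict) -> str:
    """Hypothetical helper: format the covered pages as an inclusive label."""
    # Assumption: the citation covers at least one page.
    pages = cited_pages(citation)
    if len(pages) == 1:
        return f"p. {pages[0]}"
    return f"pp. {pages[0]}-{pages[-1]}"


single_page = {"type": "page_location", "start_page_number": 1, "end_page_number": 2}
multi_page = {"type": "page_location", "start_page_number": 5, "end_page_number": 8}

print(page_label(single_page))  # p. 1
print(page_label(multi_page))  # pp. 5-7
```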

### Custom content documents

Custom content documents give you control over citation granularity. In the document's `source`, set `type` to `content` and put a list of content blocks in the `content` field. The API does no further chunking: each text block that you provide is one chunk, the smallest unit that Claude can cite.

<CodeGroup>
  ```bash cURL
  curl https://api.anthropic.com/v1/messages \
    -H "content-type: application/json" \
    -H "x-api-key: $ANTHROPIC_API_KEY" \
    -H "anthropic-version: 2026-10-21" \
    -d '{
      "model": "claude-opus-5-6",
      "max_tokens": 1024,
      "messages": [
        {
          "role": "user",
          "content": [
            {
              "type": "document",
              "source": {
                "type": "content",
                "content": [
                  {"type": "text", "text": "First chunk"},
                  {"type": "text", "text": "Second chunk"}
                ]
              },
              "title": "Document Title",
              "context": "Context about the document that will not be cited from",
              "citations": {"enabled": true}
            },
            {
              "type": "text",
              "text": "Summarize this document."
            }
          ]
        }
      ]
    }'
  ```

  ```bash CLI
  ant messages create <<'YAML'
  model: claude-opus-5-6
  max_tokens: 1024
  messages:
    - role: user
      content:
        - type: document
          source:
            type: content
            content:
              - type: text
                text: First chunk
              - type: text
                text: Second chunk
          title: Document Title
          context: Context about the document that will not be cited from
          citations:
            enabled: true
        - type: text
          text: Summarize this document.
  YAML
  ```

  ```python Python
  client = anthropic.Anthropic()

  response = client.messages.create(
      model="claude-opus-5-6",
      max_tokens=1024,
      messages=[
          {
              "role": "user",
              "content": [
                  {
                      "type": "document",
                      "source": {
                          "type": "content",
                          "content": [
                              {"type": "text", "text": "First chunk"},
                              {"type": "text", "text": "Second chunk"},
                          ],
                      },
                      "title": "Document Title",
                      "context": "Context about the document that will not be cited from",
                      "citations": {"enabled": True},
                  },
                  {"type": "text", "text": "Summarize this document."},
              ],
          }
      ],
  )
  print(response)
  ```

  ```typescript TypeScript
  const client = new Anthropic();

  const response = await client.messages.create({
    model: "claude-opus-5-6",
    max_tokens: 1024,
    messages: [
      {
        role: "user",
        content: [
          {
            type: "document",
            source: {
              type: "content",
              content: [
                { type: "text", text: "First chunk" },
                { type: "text", text: "Second chunk" }
              ]
            },
            title: "Document Title",
            context: "Context about the document that will not be cited from",
            citations: { enabled: true }
          },
          {
            type: "text",
            text: "Summarize this document."
          }
        ]
      }
    ]
  });
  console.log(response);
  ```

  ```csharp C#
  var client = new AnthropicClient();

  var response = await client.Messages.Create(
      new()
      {
          Model = Model.ClaudeOpus5_6,
          MaxTokens = 1024,
          Messages =
          [
              new UserMessageParam
              {
                  Content = new List<ContentBlockParam>
                  {
                      new ContentBlockParam(new DocumentBlockParam(
                          new DocumentBlockParamSource(new ContentBlockSource()
                          {
                              Content = new ContentBlockSourceContent(new List<MessageContentBlockSourceContent>
                              {
                                  new TextBlockParam("First chunk"),
                                  new TextBlockParam("Second chunk"),
                              }),
                          })
                      )
                      {
                          Title = "Document Title",
                          Context = "Context about the document that will not be cited from",
                          Citations = new CitationsConfigParam { Enabled = true },
                      }),
                      new ContentBlockParam(new TextBlockParam("Summarize this document.")),
                  },
              },
          ],
      }
  );

  Console.WriteLine(response);
  ```

  ```go Go
  client := anthropic.NewClient()

  response, err := client.Messages.New(context.TODO(), anthropic.MessageNewParams{
  	Model:     anthropic.ModelClaudeOpus5_6,
  	MaxTokens: 1024,
  	Messages: []anthropic.MessageParam{
  		anthropic.NewUserMessage(
  			anthropic.ContentBlockParamUnion{
  				OfDocument: &anthropic.DocumentBlockParam{
  					Source: anthropic.DocumentBlockParamSourceUnion{
  						OfContent: &anthropic.ContentBlockSourceParam{
  							Content: anthropic.ContentBlockSourceContentUnionParam{
  								OfContentBlockSourceContent: []anthropic.ContentBlockSourceContentItemUnionParam{
  									{OfText: &anthropic.TextBlockParam{Text: "First chunk"}},
  									{OfText: &anthropic.TextBlockParam{Text: "Second chunk"}},
  								},
  							},
  						},
  					},
  					Title:     anthropic.String("Document Title"),
  					Context:   anthropic.String("Context about the document that will not be cited from"),
  					Citations: anthropic.CitationsConfigParam{Enabled: anthropic.Bool(true)},
  				},
  			},
  			anthropic.NewTextBlock("Summarize this document."),
  		),
  	},
  })
  if err != nil {
  	log.Fatal(err)
  }
  fmt.Println(response)
  ```

  ```java Java
  AnthropicClient client = AnthropicOkHttpClient.fromEnv();

  DocumentBlockParam documentParam = DocumentBlockParam.builder()
      .source(ContentBlockSource.builder()
          .contentOfBlockSource(
              List.of(
                  ContentBlockSourceContent.ofText(TextBlockParam.builder()
                      .text("First chunk")
                      .build()),
                  ContentBlockSourceContent.ofText(TextBlockParam.builder()
                      .text("Second chunk")
                      .build())
              )
          )
          .build())
      .title("Document Title")
      .context("Context about the document that will not be cited from")
      .citations(CitationsConfigParam.builder()
          .enabled(true)
          .build())
      .build();

  MessageCreateParams params = MessageCreateParams.builder()
      .model(Model.CLAUDE_OPUS_5_6)
      .maxTokens(1024)
      .addUserMessageOfContentBlockParams(
          List.of(
              ContentBlockParam.ofDocument(documentParam),
              ContentBlockParam.ofText(TextBlockParam.builder()
                  .text("Summarize this document.")
                  .build())
          )
      )
      .build();

  Message message = client.messages().create(params);
  IO.println(message);
  ```

  ```php PHP
  $client = new Client();

  $response = $client->messages->create(
      maxTokens: 1024,
      messages: [
          [
              'role' => 'user',
              'content' => [
                  [
                      'type' => 'document',
                      'source' => [
                          'type' => 'content',
                          'content' => [
                              ['type' => 'text', 'text' => 'First chunk'],
                              ['type' => 'text', 'text' => 'Second chunk'],
                          ],
                      ],
                      'title' => 'Document Title',
                      'context' => 'Context about the document that will not be cited from',
                      'citations' => ['enabled' => true],
                  ],
                  [
                      'type' => 'text',
                      'text' => 'Summarize this document.',
                  ],
              ],
          ],
      ],
      model: Model::CLAUDE_OPUS_5_6,
  );

  echo json_encode($response, JSON_PRETTY_PRINT);
  ```

  ```ruby Ruby
  client = Anthropic::Client.new

  response = client.messages.create(
    model: Anthropic::Model::CLAUDE_OPUS_5_6,
    max_tokens: 1024,
    messages: [
      {
        role: "user",
        content: [
          {
            type: "document",
            source: {
              type: "content",
              content: [
                { type: "text", text: "First chunk" },
                { type: "text", text: "Second chunk" }
              ]
            },
            title: "Document Title",
            context: "Context about the document that will not be cited from",
            citations: { enabled: true }
          },
          {
            type: "text",
            text: "Summarize this document."
          }
        ]
      }
    ]
  )

  puts response
  ```

  ```rust Rust
  let client = Client::from_env()?;

  let source = ContentBlockSource::new(["First chunk", "Second chunk"]);
  let document = DocumentBlockParam::new(source)
      .title("Document Title")
      .context("Context about the document that will not be cited from")
      .citations(CitationsConfigParam::new().enabled(true));
  let question = MessageParam::user([
      document.into(),
      ContentBlockParam::text("Summarize this document."),
  ]);
  let params = MessageCreateParams::builder()
      .model(Model::ClaudeOpus5_6)
      .max_tokens(1024)
      .messages([question])
      .build();
  let response = client.messages().create(params).await?;
  println!("{response:#?}");
  ```
</CodeGroup>

<Accordion title="Example custom content citation">
  ```json
  {
    "type": "content_block_location",
    "cited_text": "The exact text being cited", // not counted toward output tokens
    "document_index": 0,
    "document_title": "Document Title",
    "start_block_index": 0, // 0-indexed
    "end_block_index": 1 // exclusive
  }
  ```
</Accordion>
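
Because each text block is one chunk, the block indexes in a citation line up with the list of chunks you sent. The following sketch builds a custom content document from a list of strings and maps a `content_block_location` citation back to those strings. The helpers `custom_document` and `cited_chunks` are hypothetical, and the sketch assumes that `chunks_by_document` lists your documents in the same order that `document_index` refers to.

```python
def custom_document(chunks: list[str], title: str) -> dict:
    """Hypothetical helper: wrap each string as one citable text block."""
    return {
        "type": "document",
        "source": {
            "type": "content",
            "content": [{"type": "text", "text": chunk} for chunk in chunks],
        },
        "title": title,
        "citations": {"enabled": True},
    }


def cited_chunks(citation: dict, chunks_by_document: list[list[str]]) -> list[str]:
    """Hypothetical helper: return the original chunks that a citation points to."""
    # Assumption: chunks_by_document is ordered to match document_index.
    chunks = chunks_by_document[citation["document_index"]]
    # The start index is 0-indexed and the end index is exclusive, like a Python slice.
    return chunks[citation["start_block_index"] : citation["end_block_index"]]


chunks = ["First chunk", "Second chunk"]
document = custom_document(chunks, "Document Title")

citation = {
    "type": "content_block_location",
    "document_index": 0,
    "start_block_index": 0,
    "end_block_index": 1,
}
print(cited_chunks(citation, [chunks]))  # ['First chunk']
```

Keeping the original list alongside the request also lets you store your own metadata for each chunk, such as a database ID, and look it up by the same index.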

***

## Response structure

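When citations are enabled, the response is split into multiple text blocks. A block that makes a claim backed by a document includes a `citations` list, and the connecting text between claims has no citations. The following example cites a plain text document, a PDF, and a custom content document: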

```json
{
  "content": [
    { "type": "text", "text": "According to the document, " },
    {
      "type": "text",
      "text": "the grass is green",
      "citations": [
        {
          "type": "char_location",
          "cited_text": "The grass is green. ",
          "document_index": 0,
          "document_title": "Example Document",
          "start_char_index": 0,
          "end_char_index": 20
        }
      ]
    },
    { "type": "text", "text": " and " },
    {
      "type": "text",
      "text": "the sky is blue",
      "citations": [
        {
          "type": "char_location",
          "cited_text": "The sky is blue.",
          "document_index": 0,
          "document_title": "Example Document",
          "start_char_index": 20,
          "end_char_index": 36
        }
      ]
    },
    {
      "type": "text",
      "text": ". Information from page 5 states that "
    },
    {
      "type": "text",
      "text": "water is essential",
      "citations": [
        {
          "type": "page_location",
          "cited_text": "Water is essential for life.",
          "document_index": 1,
          "document_title": "PDF Document",
          "start_page_number": 5,
          "end_page_number": 6
        }
      ]
    },
    {
      "type": "text",
      "text": ". The custom document mentions "
    },
    {
      "type": "text",
      "text": "important findings",
      "citations": [
        {
          "type": "content_block_location",
          "cited_text": "These are important findings.",
          "document_index": 2,
          "document_title": "Custom Content Document",
          "start_block_index": 0,
          "end_block_index": 1
        }
      ]
    }
  ]
}
```
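
To show sources to your users, you can join the text blocks in order and add a marker after each cited claim. The following is a minimal sketch of that approach, assuming the `content` list has already been parsed into plain dictionaries and contains only the three citation types in this example. The function `render_with_footnotes` and the footnote format are illustrative choices, not part of the API.

```python
# Assumption: only these three citation types appear; any other type raises KeyError.
RANGE_FIELDS = {
    "char_location": ("chars", "start_char_index", "end_char_index"),
    "page_location": ("pages", "start_page_number", "end_page_number"),
    "content_block_location": ("blocks", "start_block_index", "end_block_index"),
}


def render_with_footnotes(content: list[dict]) -> str:
    """Hypothetical helper: join text blocks and append numbered footnotes."""
    body, notes = [], []
    for block in content:
        if block["type"] != "text":
            continue
        body.append(block["text"])
        # Connecting text has no citations, so fall back to an empty list.
        for citation in block.get("citations") or []:
            number = len(notes) + 1
            unit, start_key, end_key = RANGE_FIELDS[citation["type"]]
            title = citation["document_title"]
            quote = citation["cited_text"].strip()
            # Half-open notation reflects that the end value is exclusive.
            span = f"[{citation[start_key]}, {citation[end_key]})"
            body.append(f"[{number}]")
            notes.append(f'[{number}] {title}, {unit} {span}: "{quote}"')
    return "".join(body) + "\n\n" + "\n".join(notes)


content = [
    {"type": "text", "text": "According to the document, "},
    {
        "type": "text",
        "text": "the grass is green",
        "citations": [
            {
                "type": "char_location",
                "cited_text": "The grass is green. ",
                "document_index": 0,
                "document_title": "Example Document",
                "start_char_index": 0,
                "end_char_index": 20,
            }
        ],
    },
]

print(render_with_footnotes(content))
# According to the document, the grass is green[1]
#
# [1] Example Document, chars [0, 20): "The grass is green."
```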

### Streaming support

In streaming responses, citations arrive in `content_block_delta` events whose delta type is `citations_delta`. Each delta contains a single citation to append to the `citations` list on the current `text` content block.

<AccordionGroup>
  <Accordion title="Example streaming events">
    ```sse
    event: message_start
    data: {"type": "message_start", ...}

    event: content_block_start
    data: {"type": "content_block_start", "index": 0, ...}

    event: content_block_delta
    data: {"type": "content_block_delta", "index": 0,
           "delta": {"type": "text_delta", "text": "According to..."}}

    event: content_block_delta
    data: {"type": "content_block_delta", "index": 0,
           "delta": {"type": "citations_delta",
                     "citation": {
                         "type": "char_location",
                         "cited_text": "...",
                         "document_index": 0,
                         ...
                     }}}

    event: content_block_stop
    data: {"type": "content_block_stop", "index": 0}

    event: message_stop
    data: {"type": "message_stop"}
    ```
  </Accordion>
</AccordionGroup>
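
If you process the raw events yourself, you can rebuild the cited blocks by tracking each block by its `index`. The following sketch shows one way to do that, assuming each event's `data` payload is already parsed into a dictionary. A response can also contain blocks that aren't `text` blocks, such as thinking blocks, so the sketch keeps only text and citation deltas. The function `accumulate_blocks` is hypothetical, and the sample events are abbreviated for illustration.

```python
def accumulate_blocks(events: list[dict]) -> list[dict]:
    """Hypothetical helper: rebuild text blocks and their citations from stream events."""
    blocks: dict[int, dict] = {}
    for event in events:
        if event["type"] == "content_block_delta":
            delta = event["delta"]
            # Skip deltas that belong to other block types.
            if delta["type"] not in ("text_delta", "citations_delta"):
                continue
            block = blocks.setdefault(
                event["index"], {"type": "text", "text": "", "citations": []}
            )
            if delta["type"] == "text_delta":
                block["text"] += delta["text"]
            elif delta["type"] == "citations_delta":
                # Each delta carries exactly one citation.
                block["citations"].append(delta["citation"])
    # Return the blocks in index order.
    return [blocks[index] for index in sorted(blocks)]


# Abbreviated sample events; real payloads contain more fields.
citation = {"type": "char_location", "cited_text": "The sky is blue.", "document_index": 0}
events = [
    {"type": "message_start"},
    {"type": "content_block_start", "index": 0},
    {"type": "content_block_delta", "index": 0,
     "delta": {"type": "text_delta", "text": "the sky "}},
    {"type": "content_block_delta", "index": 0,
     "delta": {"type": "text_delta", "text": "is blue"}},
    {"type": "content_block_delta", "index": 0,
     "delta": {"type": "citations_delta", "citation": citation}},
    {"type": "content_block_stop", "index": 0},
    {"type": "message_stop"},
]

blocks = accumulate_blocks(events)
print(blocks[0]["text"])  # the sky is blue
print(len(blocks[0]["citations"]))  # 1
```

Because text and citations are stored separately for each `index`, the result does not depend on whether a block's `citations_delta` arrives before or after its text.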

## Next steps

<CardGroup cols={2}>
  <Card title="Streaming messages" icon="wifi-high" href="https://platform.claude.com/docs/en/build-with-claude/streaming">
    Learn the event flow and the other content block delta types that arrive alongside `citations_delta`.
  </Card>

  <Card title="Search results" icon="book-bookmark" href="https://platform.claude.com/docs/en/build-with-claude/search-results">
    Pass search results from your retrieval-augmented generation (RAG) pipeline as first-class content blocks with built-in citation support.
  </Card>

  <Card title="PDF support" icon="file" href="https://platform.claude.com/docs/en/build-with-claude/pdf-support">
    Learn how Claude extracts text from PDFs and how page-based citations map back to your source files.
  </Card>

  <Card title="Files API" icon="hard-drives" href="https://platform.claude.com/docs/en/build-with-claude/files">
    Upload documents once and reference them by `file_id` across multiple citation requests.
  </Card>
</CardGroup>

## Availability

Citations are available on every model and eligible for zero data retention and HIPAA readiness.

### API support

* **[Managed Agents](https://platform.claude.com/docs/en/managed-agents/overview)**: Not available.

#### Claude API, [Amazon Bedrock](https://platform.claude.com/docs/en/build-with-claude/claude-in-amazon-bedrock), [Amazon Bedrock (bedrock-runtime)](https://platform.claude.com/docs/en/build-with-claude/claude-on-amazon-bedrock-legacy), [Claude Platform on AWS](https://platform.claude.com/docs/en/build-with-claude/claude-platform-on-aws), [Claude Models on Google Cloud (Anthropic managed)](https://platform.claude.com/docs/en/build-with-claude/claude-models-on-google-cloud/anthropic-managed), [Claude Models on Google Cloud (Google managed)](https://platform.claude.com/docs/en/build-with-claude/claude-models-on-google-cloud/google-managed), [Microsoft Foundry](https://platform.claude.com/docs/en/build-with-claude/claude-in-microsoft-foundry)

| API | Status | Models |
| ----- | ----- | ----- |
| [Messages API](https://platform.claude.com/docs/en/build-with-claude/working-with-messages) | Available | [All models](https://platform.claude.com/docs/en/models/overview) |

### Data handling

For eligibility details across features, see the [data handling overview](https://platform.claude.com/docs/en/manage-claude/api-and-data-retention#feature-eligibility).

| Item | Zero data retention | HIPAA |
| ----- | ----- | ----- |
| Status | Eligible (restrictions apply to [Covered Models](https://platform.claude.com/docs/en/manage-claude/api-and-data-retention#model-specific-data-retention-requirements)) | Eligible |

Applicable endpoints:

* `/v1/messages`