---
title: Embeddings
url: https://platform.claude.com/docs/en/build-with-claude/embeddings
description: Text embeddings are numerical representations of text that let you measure semantic similarity. This guide introduces embeddings, their applications, and how to use embedding models for tasks such as search, recommendations, and anomaly detection.
---

## Before implementing embeddings

When selecting an embeddings provider, consider the following factors:

* Dataset size and domain specificity: size of the model training dataset and its relevance to the domain you want to embed. Larger or more domain-specific data generally produces better in-domain embeddings.
* Inference performance: embedding lookup speed and end-to-end latency. This matters most for large-scale production deployments.
* Customization: options for continued training on private data, or specialization of models for very specific domains. This can improve performance on unique vocabularies.
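
To compare providers on inference performance, you can time the same batch of texts against each one. The following is a minimal sketch: `measure_latency` and `embed_fn` are hypothetical names, and `embed_fn` is assumed to be any function that takes a list of strings and calls a provider.

```python
import math
import statistics
import time


def measure_latency(embed_fn, texts, runs=20):
    """Hypothetical helper: time repeated calls and report milliseconds."""
    embed_fn(texts)  # Untimed warm-up call, so one-time setup is excluded
    samples = []
    for _ in range(runs):
        start = time.perf_counter()
        embed_fn(texts)
        samples.append((time.perf_counter() - start) * 1000)
    samples.sort()
    # Nearest-rank 95th percentile of the sorted samples
    p95 = samples[math.ceil(0.95 * len(samples)) - 1]
    return {"median_ms": statistics.median(samples), "p95_ms": p95}
```

Reporting a high percentile alongside the median shows tail latency, which an average can hide.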

## How to get embeddings with Anthropic

Anthropic does not offer its own embedding model. One embeddings provider with a wide variety of models and capabilities is Voyage AI by MongoDB.

Voyage AI makes embedding models and rerankers. Its embedding models include general-purpose, multimodal, contextualized, and domain-specific models.

The rest of this guide covers Voyage AI, but you should evaluate several embeddings vendors to find the best fit for your use case.

## Available models

Voyage AI offers the following text embedding models:

**Latest generation**

| Model | Context length (tokens) | Embedding dimension | Description |
| ----- | ----- | ----- | ----- |
| `voyage-4-large` | 32,000 | 1024 (default), 256, 512, 2048 | The best general-purpose and multilingual retrieval quality. See the [Voyage 4 blog post](https://blog.voyageai.com/2026/01/15/voyage-4/) for details. |
| `voyage-4` | 32,000 | 1024 (default), 256, 512, 2048 | Optimized for general-purpose and multilingual retrieval quality. Balances quality and efficiency. See the [Voyage 4 blog post](https://blog.voyageai.com/2026/01/15/voyage-4/) for details. |
| `voyage-4-lite` | 32,000 | 1024 (default), 256, 512, 2048 | Optimized for latency and cost. See the [Voyage 4 blog post](https://blog.voyageai.com/2026/01/15/voyage-4/) for details. |
| `voyage-code-4` | 32,000 | 1024 (default), 256, 512, 2048 | Optimized for **code** retrieval and agentic coding applications. See the [voyage-code-4 blog post](https://blog.voyageai.com/2026/08/13/voyage-code-4/) for details. |
| `voyage-4-nano` | 32,000 | 2048 (default), 256, 512, 1024 | Open-weight model (Apache 2.0 license) that you download from [Hugging Face](https://huggingface.co/voyageai/voyage-4-nano) and run yourself. Not available through the Atlas Embedding and Reranking API. See the [Voyage 4 blog post](https://blog.voyageai.com/2026/01/15/voyage-4/) for details. |

**Previous generation**

For each model’s lifecycle status and recommended replacement, see [Model deprecations, lifecycle states, and support](https://www.mongodb.com/docs/voyageai/models/lifecycle/) in the MongoDB documentation.

| Model | Context length (tokens) | Embedding dimension | Description |
| ----- | ----- | ----- | ----- |
| `voyage-3-large` | 32,000 | 1024 (default), 256, 512, 2048 | Previous generation of `voyage-4-large`. See the [voyage-3-large blog post](https://blog.voyageai.com/2025/01/07/voyage-3-large/) for details. |
| `voyage-3.5` | 32,000 | 1024 (default), 256, 512, 2048 | Previous generation of `voyage-4`. See the [voyage-3.5 blog post](https://blog.voyageai.com/2025/05/20/voyage-3-5/) for details. |
| `voyage-3.5-lite` | 32,000 | 1024 (default), 256, 512, 2048 | Previous generation of `voyage-4-lite`. See the [voyage-3.5 blog post](https://blog.voyageai.com/2025/05/20/voyage-3-5/) for details. |
| `voyage-code-3` | 32,000 | 1024 (default), 256, 512, 2048 | Previous generation of `voyage-code-4`. See the [voyage-code-3 blog post](https://blog.voyageai.com/2024/12/04/voyage-code-3/) for details. |
| `voyage-finance-2` | 32,000 | 1024 | Optimized for **finance** retrieval and retrieval-augmented generation (RAG). See the [voyage-finance-2 blog post](https://blog.voyageai.com/2024/06/03/domain-specific-embeddings-finance-edition-voyage-finance-2/) for details. |
| `voyage-law-2` | 16,000 | 1024 | Optimized for **legal** retrieval and RAG. See the [voyage-law-2 blog post](https://blog.voyageai.com/2024/04/15/domain-specific-embeddings-and-retrieval-legal-edition-voyage-law-2/) for details. |

Additionally, Voyage AI offers the following multimodal embedding models. Call these models with `multimodal_embed()` instead of `embed()`:

| Model | Context length (tokens) | Embedding dimension | Description |
| ----- | ----- | ----- | ----- |
| `voyage-multimodal-3.5` | 32,000 | 1024 (default), 256, 512, 2048 | Multimodal embedding model that vectorizes interleaved text, images, and videos. It is the first production-grade video embedding model. See the [voyage-multimodal-3.5 blog post](https://blog.voyageai.com/2026/01/15/voyage-multimodal-3-5/) for details. |
| `voyage-multimodal-3` | 32,000 | 1024 | Previous generation of `voyage-multimodal-3.5`. Vectorizes interleaved text and content-rich images, such as screenshots of PDFs, slides, tables, and figures. See the [voyage-multimodal-3 blog post](https://blog.voyageai.com/2024/11/12/voyage-multimodal-3/) for details. |
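
The following minimal sketch shows what a `multimodal_embed()` call might look like. The helper name `embed_captioned_images` is hypothetical, and `vo` is assumed to be a `voyageai.Client()`. The `inputs` layout (one list of interleaved text and images per vector) and the `.embeddings` result field are assumptions, so confirm them against the client documentation.

```python
def embed_captioned_images(vo, pairs):
    """Hypothetical helper: return one vector per (caption, image) pair."""
    # Assumption: each inner list interleaves strings and image objects
    # and is embedded as a single input.
    inputs = [[caption, image] for caption, image in pairs]
    result = vo.multimodal_embed(
        inputs=inputs,
        model="voyage-multimodal-3.5",
        input_type="document",
    )
    # Assumption: embeddings come back in the same order as the inputs.
    return result.embeddings
```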

The following contextualized chunk embedding models produce chunk-level vectors that capture full document context without manual metadata augmentation. Call these models with `contextualized_embed()` instead of `embed()`:

| Model | Context length (tokens) | Embedding dimension | Description |
| ----- | ----- | ----- | ----- |
| `voyage-context-4` | 120,000 | 1024 (default), 256, 512, 2048 | Contextualized chunk embeddings optimized for general-purpose and multilingual retrieval quality. See the [voyage-context-4 blog post](https://blog.voyageai.com/2026/06/29/voyage-context-4/) for details. |
| `voyage-context-3` | 120,000 | 1024 (default), 256, 512, 2048 | Previous generation of `voyage-context-4`. See the [voyage-context-3 blog post](https://blog.voyageai.com/2025/07/23/voyage-context-3/) for details. |

The 120,000-token limit applies when you set `enable_auto_chunking` to `true`. Otherwise, the total number of tokens across all inputs can’t exceed 32,000.
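
As a minimal sketch, the following code splits documents into chunks itself and passes each document's chunks together, so the model can use the rest of the document as context. The helper names and the word-count chunking are hypothetical, `vo` is assumed to be a `voyageai.Client()`, and the `inputs` layout and `.results[i].embeddings` fields are assumptions to check against the client documentation.

```python
def chunk_text(text, max_words):
    """Hypothetical chunker: split text into runs of at most max_words words."""
    words = text.split()
    return [" ".join(words[i : i + max_words]) for i in range(0, len(words), max_words)]


def embed_chunked_documents(vo, documents, max_words=200):
    """Hypothetical helper: return (chunk, vector) pairs grouped by document."""
    # Assumption: each inner list holds the ordered chunks of one document.
    inputs = [chunk_text(doc, max_words) for doc in documents]
    response = vo.contextualized_embed(
        inputs=inputs,
        model="voyage-context-4",
        input_type="document",
    )
    # Assumption: one result per document, with one embedding per chunk.
    return [
        list(zip(chunks, result.embeddings))
        for chunks, result in zip(inputs, response.results)
    ]
```

Because this sketch doesn't set `enable_auto_chunking`, the 32,000-token total applies to each call.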

Voyage AI also offers rerankers, which take a query and a list of documents and return them ranked by relevance to the query. Call these models with `rerank()`:

| Model | Context length (tokens) | Description |
| ----- | ----- | ----- |
| `rerank-3` | 32,000 | Highest accuracy. Recommended for most applications. See the [rerank-3 blog post](https://blog.voyageai.com/2026/09/30/rerank-3/) for details. |
| `rerank-3-lite` | 32,000 | Optimized for latency and cost. See the [rerank-3 blog post](https://blog.voyageai.com/2026/09/30/rerank-3/) for details. |
| `rerank-2.5` | 32,000 | Previous generation of `rerank-3`. See the [rerank-2.5 blog post](https://blog.voyageai.com/2025/08/11/rerank-2-5/) for details. |
| `rerank-2.5-lite` | 32,000 | Previous generation of `rerank-3-lite`. See the [rerank-2.5 blog post](https://blog.voyageai.com/2025/08/11/rerank-2-5/) for details. |
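
A minimal sketch of a `rerank()` call follows. The helper name `rerank_candidates` is hypothetical, `vo` is assumed to be a `voyageai.Client()`, and the `top_k` argument and the `.results`, `.document`, and `.relevance_score` fields are assumptions to verify against the client documentation.

```python
def rerank_candidates(vo, query, candidates, top_k=3):
    """Hypothetical helper: return the top_k (document, score) pairs."""
    # Assumption: top_k limits how many ranked results are returned.
    reranking = vo.rerank(query, candidates, model="rerank-3", top_k=top_k)
    # Assumption: results are already sorted from most to least relevant.
    return [(r.document, r.relevance_score) for r in reranking.results]
```

A common pattern is to use embeddings to retrieve a shortlist from the full corpus, then rerank only that shortlist.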

Need help deciding which model to use? See [Voyage AI embedding and reranking models overview](https://www.mongodb.com/docs/voyageai/models/) in the MongoDB documentation.

## Getting started with Voyage AI

To access Voyage AI models, create a model API key in MongoDB Atlas:

1. Sign up for a MongoDB Atlas account, or log in.
2. In your Atlas project, select **AI Model APIs** in the navigation bar, click **Create model API key**, name the key, and click **Create**.
3. Set the API key as an environment variable for convenience:

```bash
export VOYAGE_API_KEY="<your model API key>"
```

For more detail, see [Voyage AI quick start](https://www.mongodb.com/docs/voyageai/quickstart/) in the MongoDB documentation.

You can get embeddings with either the official [`voyageai` Python package](https://github.com/voyage-ai/voyageai-python) or HTTP requests, as described in the following sections. Voyage AI also has an official TypeScript client. To use it with a model API key from Atlas, set its `environment` option to `https://ai.mongodb.com/v1`, as described in [TypeScript client](https://www.mongodb.com/docs/voyageai/api-and-clients/#typescript-client) in the MongoDB documentation.

### Voyage AI Python library

Install the `voyageai` package using the following command. To use a model API key from Atlas, you need version 0.3.7 or later.

```bash
pip install -U voyageai
```

Then create a client object and use it to embed your texts:

```python
import voyageai

vo = voyageai.Client()
# This will automatically use the environment variable VOYAGE_API_KEY.
# Alternatively, you can use vo = voyageai.Client(api_key="<your model API key>")

texts = ["Sample text 1", "Sample text 2"]

result = vo.embed(texts, model="voyage-4", input_type="document")
print(result.embeddings[0])
print(result.embeddings[1])
```

`result.embeddings` is a list of two embedding vectors, each containing 1024 floating-point numbers. The preceding code prints both embeddings:

```text
[-0.013131560757756233, 0.019828535616397858, ...]   # embedding for "Sample text 1"
[-0.0069352793507277966, 0.020878976210951805, ...]  # embedding for "Sample text 2"
```

The `embed()` function also accepts other arguments, such as `output_dimension` to request shorter vectors and `output_dtype` to request quantized values. The FAQ covers both.
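
As a minimal sketch, the following function passes `output_dimension` and `output_dtype` to request compact vectors. The name `embed_compact` is hypothetical, `vo` is assumed to be the client created earlier, and `int8` support for `voyage-4` is an assumption to check in the API reference.

```python
def embed_compact(vo, texts):
    """Hypothetical helper: request 256-dimensional int8 document embeddings."""
    result = vo.embed(
        texts,
        model="voyage-4",
        input_type="document",
        output_dimension=256,  # One of the dimensions listed for voyage-4
        output_dtype="int8",  # Assumption: voyage-4 supports int8 output
    )
    return result.embeddings
```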

For more information on the Python package, see [Accessing Voyage AI models](https://www.mongodb.com/docs/voyageai/api-and-clients/) in the MongoDB documentation.

### Voyage AI HTTP API

You can also get embeddings by sending HTTP requests to the Atlas Embedding and Reranking API. For example, with `curl`:

```bash cURL
curl https://ai.mongodb.com/v1/embeddings \
  -H "Content-Type: application/json" \
  -H "Authorization: Bearer $VOYAGE_API_KEY" \
  -d '{
    "input": ["Sample text 1", "Sample text 2"],
    "model": "voyage-4",
    "input_type": "document"
  }'
```

The response is a JSON object containing the embeddings and the token usage:

```json
{
  "object": "list",
  "data": [
    {
      "object": "embedding",
      "embedding": [-0.013131560757756233, 0.019828535616397858 /* ... */],
      "index": 0
    },
    {
      "object": "embedding",
      "embedding": [-0.0069352793507277966, 0.020878976210951805 /* ... */],
      "index": 1
    }
  ],
  "model": "voyage-4",
  "usage": {
    "total_tokens": 10
  }
}
```
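
If you can't install the Python package, the same request can be sketched with the Python standard library. The URL, headers, and JSON fields mirror the `curl` request and response shown here; the function names and the 30-second timeout are hypothetical, and error handling and retries are omitted.

```python
import json
import os
import urllib.request

API_URL = "https://ai.mongodb.com/v1/embeddings"


def build_request(texts, api_key):
    """Hypothetical helper: build the POST request for the embeddings endpoint."""
    payload = {"input": texts, "model": "voyage-4", "input_type": "document"}
    return urllib.request.Request(
        API_URL,
        data=json.dumps(payload).encode("utf-8"),
        headers={
            "Content-Type": "application/json",
            "Authorization": f"Bearer {api_key}",
        },
        method="POST",
    )


def parse_embeddings(body):
    """Hypothetical helper: return vectors ordered by their index field."""
    items = sorted(body["data"], key=lambda item: item["index"])
    return [item["embedding"] for item in items]


def embed_over_http(texts):
    """Hypothetical helper: send the request and return the vectors."""
    request = build_request(texts, os.environ["VOYAGE_API_KEY"])
    # The timeout value is an arbitrary choice for this sketch.
    with urllib.request.urlopen(request, timeout=30) as response:
        return parse_embeddings(json.load(response))
```

Sorting on `index` keeps each vector aligned with its input text without relying on the order of the `data` array.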

Model API keys from Atlas work with `ai.mongodb.com`, except keys scoped to a geography, which use that geography’s endpoint. If you have an API key from the Voyage AI platform instead, see [Migrate your applications to use the Atlas Embedding and Reranking API](https://www.mongodb.com/docs/voyageai/tutorials/migrate-to-atlas/) in the MongoDB documentation.

For the full request and response reference, see [Create text embeddings](https://www.mongodb.com/docs/api/doc/atlas-embedding-and-reranking-api/operation/operation-createembedding) in the Atlas Embedding and Reranking API documentation.

### AWS Marketplace

Voyage AI models are also available on AWS Marketplace through [MongoDB’s seller profile](https://aws.amazon.com/marketplace/seller-profile?id=c9032c7b-70dd-459f-834f-c1e23cf3d092). For instructions, see [Deploy Voyage AI models using AWS Marketplace](https://www.mongodb.com/docs/voyageai/management/aws-marketplace/) in the MongoDB documentation.

## Quickstart example

The following example shows how to use embeddings to retrieve the document that best answers a query.

Suppose you have a small corpus of six documents to retrieve from:

```python
documents = [
    "The Mediterranean diet emphasizes fish, olive oil, and vegetables, believed to reduce chronic diseases.",
    "Photosynthesis in plants converts light energy into glucose and produces essential oxygen.",
    "20th-century innovations, from radios to smartphones, centered on electronic advancements.",
    "Rivers provide water, irrigation, and habitat for aquatic species, vital for ecosystems.",
    "Apple's conference call to discuss fourth fiscal quarter results and business updates is scheduled for Thursday, November 2, 2023 at 2:00 p.m. PT / 5:00 p.m. ET.",
    "Shakespeare's works, like 'Hamlet' and 'A Midsummer Night's Dream,' endure in literature.",
]
```

First, use Voyage AI to convert each document into an embedding vector.

```python
import voyageai

vo = voyageai.Client()

# Embed the documents
doc_embds = vo.embed(documents, model="voyage-4", input_type="document").embeddings
```

The embeddings let you run semantic search (retrieval) in the vector space. Consider the following example query:

```python
query = "When is Apple's conference call scheduled?"
```

Next, embed the query and run a nearest neighbor search: the most relevant document is the one whose embedding has the highest similarity to the query embedding.

```python
import numpy as np

# Embed the query
query_embd = vo.embed([query], model="voyage-4", input_type="query").embeddings[0]

# Compute the similarity
# Voyage AI embeddings are normalized to length 1, so dot-product
# and cosine similarity are the same.
similarities = np.dot(doc_embds, query_embd)

retrieved_id = np.argmax(similarities)
print(documents[retrieved_id])
```

The documents are embedded with `input_type="document"` and the query with `input_type="query"`. For more about `input_type`, see [When and how should I use the input\_type parameter?](https://platform.claude.com/docs/en/build-with-claude/embeddings#faq) in the FAQ.

The output is the fifth document, which is indeed the most relevant to the query:

```text wrap
Apple's conference call to discuss fourth fiscal quarter results and business updates is scheduled for Thursday, November 2, 2023 at 2:00 p.m. PT / 5:00 p.m. ET.
```
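
The quickstart returns only the single best match. A minimal sketch for returning the top `k` matches follows, assuming normalized embeddings. The function name `top_k` is hypothetical, and the two-dimensional vectors are toy values rather than real embeddings.

```python
import heapq


def top_k(query_embd, doc_embds, k):
    """Hypothetical helper: return the k best (index, score) pairs, best first."""
    # Dot product equals cosine similarity for vectors of length 1
    scores = [sum(q * d for q, d in zip(query_embd, doc)) for doc in doc_embds]
    return heapq.nlargest(k, enumerate(scores), key=lambda pair: pair[1])


# Toy unit vectors standing in for real embeddings
toy_docs = [[1.0, 0.0], [0.0, 1.0], [0.6, 0.8]]
toy_query = [0.8, 0.6]

print([index for index, _ in top_k(toy_query, toy_docs, k=2)])  # [2, 0]
```

This exact search scores every document, which suits a small corpus. Larger corpora typically use a vector database instead.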

For a detailed walkthrough of RAG with embeddings, including vector databases, see the [RAG recipe](https://platform.claude.com/cookbook/third-party-pinecone-rag-using-pinecone).

## FAQ

<AccordionGroup>
  <Accordion title="Why do Voyage AI embeddings have superior quality?">
    Like generative models, embedding models rely on neural networks to capture and compress semantic context. Voyage AI’s researchers optimize every component of the embedding process, including:

    * Model architecture
    * Data collection
    * Loss functions
    * Optimizer selection

    Learn more about Voyage AI’s technical approach on the [Voyage AI blog](https://blog.voyageai.com/).
  </Accordion>

  <Accordion title="What embedding models are available and which should I use?">
    For general-purpose embedding, the recommended models are:

    * `voyage-4-large`: Best quality
    * `voyage-4-lite`: Lowest latency and cost
    * `voyage-4`: Balanced performance

    For retrieval, use the `input_type` parameter to specify whether the text is a query or a document.

    Domain-specific models:

    * Legal tasks: `voyage-law-2`
    * Code retrieval and agentic coding: `voyage-code-4`
    * Finance-related tasks: `voyage-finance-2`

    For chunk-level and document-level retrieval: `voyage-context-4`

    For text, images, and video: `voyage-multimodal-3.5`
  </Accordion>

  <Accordion title="Which similarity function should I use?">
    You can use Voyage AI embeddings with dot-product similarity, cosine similarity, or Euclidean distance. For an explanation of embedding similarity, see this [vector similarity guide](https://www.pinecone.io/learn/vector-similarity/).

    Voyage AI embeddings are normalized to length 1, which means that:

    * Cosine similarity is equivalent to dot-product similarity, and the dot product is faster to compute because it skips dividing by the vector lengths.
    * Cosine similarity and Euclidean distance result in identical rankings.
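
The rankings match because, for vectors `a` and `b` of length 1, the squared Euclidean distance equals `2 - 2 * dot(a, b)`, so a larger dot product always means a smaller distance. The following minimal sketch checks this on toy vectors; the helper names and values are hypothetical.

```python
import math


def normalize(v):
    """Hypothetical helper: scale a nonzero vector to length 1."""
    norm = math.sqrt(sum(x * x for x in v))
    return [x / norm for x in v]


def dot(a, b):
    """Hypothetical helper: dot product of two equal-length vectors."""
    return sum(x * y for x, y in zip(a, b))


# Toy vectors standing in for real embeddings
query = normalize([1, 2, 2])
docs = [normalize(v) for v in ([2, 1, 0], [0, 1, 3], [1, 1, 1])]

# Highest dot product first versus smallest distance first
by_dot = sorted(range(len(docs)), key=lambda i: dot(query, docs[i]), reverse=True)
by_distance = sorted(range(len(docs)), key=lambda i: math.dist(query, docs[i]))

print(by_dot)  # [2, 1, 0]
print(by_distance)  # [2, 1, 0]
```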
  </Accordion>

  <Accordion title="What is the relationship between characters, words, and tokens?">
    See [Tokenization](https://www.mongodb.com/docs/voyageai/tutorials/tokenization/) in the MongoDB documentation.
  </Accordion>

  <Accordion title="When and how should I use the input_type parameter?">
    For all retrieval tasks (for example, RAG), use the `input_type` parameter to specify whether the input text is a query or a document. Do not omit `input_type` or set `input_type=None`. Specifying it can produce dense vector representations better suited to retrieval, which can improve retrieval quality.
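
One way to avoid omitting the parameter is to fix it inside two small wrappers. This is a minimal sketch: the wrapper names are hypothetical, and `vo` is assumed to be a `voyageai.Client()`.

```python
MODEL = "voyage-4"  # Use the same model for queries and documents in this sketch


def embed_query(vo, query):
    """Hypothetical wrapper: embed one search query."""
    return vo.embed([query], model=MODEL, input_type="query").embeddings[0]


def embed_documents(vo, documents):
    """Hypothetical wrapper: embed the documents to be searched."""
    return vo.embed(documents, model=MODEL, input_type="document").embeddings
```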

    When you set `input_type`, a special prompt is prepended to the input text before embedding. Specifically:

    > 📘 **Prompts associated with `input_type`**
    >
    > * For a query, the prompt is `"Represent the query for retrieving supporting documents: "`.
    >
    > * For a document, the prompt is `"Represent the document for retrieval: "`.
    >
    > * Example
    >
    >   * When `input_type="query"`, a query such as “When is Apple’s conference call scheduled?” will become “**Represent the query for retrieving supporting documents:** When is Apple’s conference call scheduled?”
    >   * When `input_type="document"`, a document such as “Apple’s conference call to discuss fourth fiscal quarter results and business updates is scheduled for Thursday, November 2, 2023 at 2:00 p.m. PT / 5:00 p.m. ET.” will become “**Represent the document for retrieval:** Apple’s conference call to discuss fourth fiscal quarter results and business updates is scheduled for Thursday, November 2, 2023 at 2:00 p.m. PT / 5:00 p.m. ET.”
  </Accordion>

  <Accordion title="What quantization options are available?">
    Quantization converts high-precision embedding values, such as 32-bit single-precision floating-point numbers, to lower-precision formats such as 8-bit integers or 1-bit binary values, reducing storage, memory, and costs by 4x and 32x, respectively. On supported Voyage AI models, you enable quantization by setting the output data type with the `output_dtype` parameter:

    * `float`: Each returned embedding is a list of 32-bit (4-byte) single-precision floating-point numbers. This is the default and provides the highest precision and retrieval accuracy.
    * `int8` and `uint8`: Each returned embedding is a list of 8-bit (1-byte) integers ranging from -128 to 127 and 0 to 255, respectively.
    * `binary` and `ubinary`: Each returned embedding is a list of 8-bit integers that represent bit-packed, quantized single-bit embedding values: `int8` for `binary` and `uint8` for `ubinary`. The length of the returned list of integers is 1/8 of the actual dimension of the embedding. The `binary` type uses the offset binary method, as the following example shows.

    > **Binary quantization example**
    >
    > Consider the following eight embedding values: -0.03955078, 0.006214142, -0.07446289, -0.039001465, 0.0046463013, 0.00030612946, -0.08496094, and 0.03994751. With binary quantization, values less than or equal to zero will be quantized to a binary zero, and positive values to a binary one, resulting in the following binary sequence: 0, 1, 0, 0, 1, 1, 0, 1. These eight bits are then packed into a single 8-bit integer, 01001101 (with the leftmost bit as the most significant bit).
    >
    > * `ubinary`: The binary sequence is directly converted and represented as the unsigned integer (`uint8`) 77.
    > * `binary`: The binary sequence is represented as the signed integer (`int8`) -51, calculated using the offset binary method (77 - 128 = -51).
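
The steps in this example can be sketched in Python. The function names are hypothetical, and the code follows the rules stated in the example rather than Voyage AI's own implementation.

```python
def pack_ubinary(values):
    """Hypothetical helper: quantize to bits and pack into uint8 values."""
    if len(values) % 8 != 0:
        raise ValueError("The number of values must be a multiple of 8.")
    packed = []
    for start in range(0, len(values), 8):
        byte = 0
        for value in values[start : start + 8]:
            # Positive values become 1; the first value ends up most significant
            byte = (byte << 1) | (1 if value > 0 else 0)
        packed.append(byte)
    return packed


def pack_binary(values):
    """Hypothetical helper: apply the offset binary method to get int8 values."""
    return [byte - 128 for byte in pack_ubinary(values)]


values = [
    -0.03955078, 0.006214142, -0.07446289, -0.039001465,
    0.0046463013, 0.00030612946, -0.08496094, 0.03994751,
]
print(pack_ubinary(values))  # [77]
print(pack_binary(values))  # [-51]
```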

    For the models that support each data type, see [Create text embeddings](https://www.mongodb.com/docs/api/doc/atlas-embedding-and-reranking-api/operation/operation-createembedding) in the Atlas Embedding and Reranking API documentation.
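
The 4x and 32x reductions follow from the number of bits stored per dimension. As a minimal sketch, the following code estimates raw vector storage for each data type. The function name and the corpus size of one million vectors are hypothetical, and index overhead is ignored.

```python
BITS_PER_DIMENSION = {"float": 32, "int8": 8, "uint8": 8, "binary": 1, "ubinary": 1}


def storage_bytes(num_vectors, dimension, output_dtype):
    """Hypothetical helper: raw bytes for the vectors, excluding index overhead."""
    return num_vectors * dimension * BITS_PER_DIMENSION[output_dtype] // 8


# Hypothetical corpus: one million 1024-dimensional vectors
print(storage_bytes(1_000_000, 1024, "float"))  # 4096000000
print(storage_bytes(1_000_000, 1024, "int8"))  # 1024000000
print(storage_bytes(1_000_000, 1024, "binary"))  # 128000000
```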
  </Accordion>

  <Accordion title="How can I truncate Matryoshka embeddings?">
    Matryoshka learning creates embeddings with coarse-to-fine representations within a single vector. Voyage AI models that support multiple output dimensions, such as `voyage-code-4`, generate such Matryoshka embeddings. To get shorter vectors from the API, pass `output_dimension` (for example, `output_dimension=256`). To shorten vectors you already stored, truncate them by keeping the leading subset of dimensions, then normalize them again. For example, the following Python code demonstrates how to truncate 1024-dimensional vectors to 256 dimensions:

    ```python
    import voyageai
    import numpy as np


    def embd_normalize(v: np.ndarray) -> np.ndarray:
        """
        Normalize the rows of a 2D numpy array to unit vectors by dividing each row by its Euclidean
        norm. Raises a ValueError if any row has a norm of zero to prevent division by zero.
        """
        row_norms = np.linalg.norm(v, axis=1, keepdims=True)
        if np.any(row_norms == 0):
            raise ValueError("Cannot normalize rows with a norm of zero.")
        return v / row_norms


    vo = voyageai.Client()

    # Generate voyage-code-4 vectors, which by default are 1024-dimensional floating-point numbers
    embd = vo.embed(["Sample text 1", "Sample text 2"], model="voyage-code-4").embeddings

    # Set shorter dimension
    short_dim = 256

    # Resize and normalize vectors to shorter dimension
    resized_embd = embd_normalize(np.array(embd)[:, :short_dim]).tolist()
    ```
  </Accordion>
</AccordionGroup>

## Pricing

For the most up-to-date pricing details, see [Model pricing](https://www.mongodb.com/docs/voyageai/management/billing/#model-pricing) in the MongoDB documentation.