---
title: Fast mode
url: https://platform.claude.com/docs/en/build-with-claude/fast-mode
description: Get up to 2.5x higher output tokens per second from supported Claude models.
featureMetadata:
  betaHeader: fast-mode-2026-02-01
  zdr:
    eligibility: eligible
    note: Restrictions apply to [Covered Models](https://platform.claude.com/docs/en/manage-claude/api-and-data-retention#model-specific-data-retention-requirements). Same Messages API endpoint with faster inference. ZDR applies regardless of speed setting.
  supportedModels:
    - claude-fable-5-2
    - claude-mythos-5-2
    - claude-opus-5-6
    - claude-opus-5-5
    - claude-opus-5
  supportedPlatforms:
    Claude API: stable
    Claude Models on Google Cloud (Anthropic managed): stable
    Claude Models on Google Cloud (Google managed): stable
    Microsoft Foundry:
      availability: stable
      note: On Microsoft Foundry, fast mode has its own model IDs, which end in `-fast`. Send requests to a deployment of the fast mode model, and leave out `speed`.
  details:
    - Fast mode's status depends on the model. Some models also need the `fast-mode-2026-02-01` beta header in Messages API requests. See [Availability of fast mode](https://platform.claude.com/docs/en/build-with-claude/fast-mode#feature-availability).
---

**API support**: Usage differs by product.

* **Messages API**: Set `speed: "fast"` on the request.
* **Managed Agents**: Set `speed: "fast"` on the agent’s model object.

Fast mode delivers up to 2.5x higher output tokens per second at premium pricing. To opt in, set `speed: "fast"` on your request. On Microsoft Foundry, use a deployment of the fast mode model instead.

Fast mode is available for Claude Fable 5.2, Claude Mythos 5.2, and Claude Opus 5.5. For Claude Opus 5.6, it’s available on Claude Models on Google Cloud (Anthropic managed) and Claude Models on Google Cloud (Google managed). It’s in research preview for Claude Opus 5. [Availability](https://platform.claude.com/docs/en/build-with-claude/fast-mode#feature-availability) lists the platforms for each model.

## How fast mode works

Fast mode runs the same model with a faster inference configuration. There is no change to intelligence or capabilities.

* Up to 2.5x higher output tokens per second compared to standard speed
* Speed benefits apply to output tokens per second (OTPS), not time to first token (TTFT)
* Compatible with [Streaming messages](https://platform.claude.com/docs/en/build-with-claude/streaming), where the OTPS gain is most visible
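
Because the gain applies to OTPS and not TTFT, the end-to-end speedup depends on response length. The following is a rough sketch that models latency as TTFT plus generation time. The `estimated_latency` helper, the TTFT value, and the standard OTPS value are hypothetical, and 2.5x is the upper bound rather than a guaranteed rate:

```python
def estimated_latency(output_tokens: int, ttft_s: float, otps: float) -> float:
    """Approximate end-to-end latency as time to first token plus generation time."""
    return ttft_s + output_tokens / otps


# Assumption: illustrative figures, not measured values
TTFT_S = 2.0
STANDARD_OTPS = 50.0
FAST_OTPS = STANDARD_OTPS * 2.5  # best case; TTFT stays the same at both speeds

for tokens in (50, 5000):
    standard = estimated_latency(tokens, TTFT_S, STANDARD_OTPS)
    fast = estimated_latency(tokens, TTFT_S, FAST_OTPS)
    print(f"{tokens} tokens: {standard:.1f}s standard, {fast:.1f}s fast")
```

With these figures, the short response finishes about 1.25x sooner, while the long response approaches the full 2.5x.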

## Basic usage

Choose a model that [Availability](https://platform.claude.com/docs/en/build-with-claude/fast-mode#feature-availability) lists for your platform, and check there whether it needs a beta header. Then, set the speed on your request:

<CodeGroup>
  ```bash cURL
  curl https://api.anthropic.com/v1/messages \
    -H "x-api-key: $ANTHROPIC_API_KEY" \
    -H "anthropic-version: 2026-10-21" \
    -H "content-type: application/json" \
    -d '{
      "model": "claude-opus-5-5",
      "max_tokens": 4096,
      "speed": "fast",
      "messages": [{
        "role": "user",
        "content": "Refactor this module to use dependency injection"
      }]
    }'
  ```

  ```bash CLI
  ant messages create <<'YAML'
  model: claude-opus-5-5
  max_tokens: 4096
  speed: fast
  messages:
    - role: user
      content: Refactor this module to use dependency injection
  YAML
  ```

  ```python Python
  import anthropic

  client = anthropic.Anthropic()

  response = client.messages.create(
      model="claude-opus-5-5",
      max_tokens=4096,
      speed="fast",
      messages=[
          {"role": "user", "content": "Refactor this module to use dependency injection"}
      ],
  )

  for block in response.content:
      if block.type == "text":
          print(block.text)
  ```

  ```typescript TypeScript
  import Anthropic from "@anthropic-ai/sdk";

  const client = new Anthropic();

  const response = await client.messages.create({
    model: "claude-opus-5-5",
    max_tokens: 4096,
    speed: "fast",
    messages: [
      {
        role: "user",
        content: "Refactor this module to use dependency injection"
      }
    ]
  });

  const textBlock = response.content.find((block) => block.type === "text");
  console.log(textBlock?.text);
  ```

  ```csharp C#
  using Anthropic;
  using Anthropic.Models.Messages;

  AnthropicClient client = new();

  var response = await client.Messages.Create(new MessageCreateParams
  {
      Model = Model.ClaudeOpus5_5,
      MaxTokens = 4096,
      Speed = Speed.Fast,
      Messages = [
          new UserMessageParam { Content = "Refactor this module to use dependency injection" }
      ],
  });

  foreach (var block in response.Content)
  {
      if (block.TryPickText(out var textBlock))
      {
          Console.WriteLine(textBlock.Text);
      }
  }
  ```

  ```go Go
  package main

  import (
  	"context"
  	"fmt"
  	"log"

  	"github.com/anthropics/anthropic-sdk-go/v2"
  )

  func main() {
  	client := anthropic.NewClient()

  	response, err := client.Messages.New(context.TODO(), anthropic.MessageNewParams{
  		Model:     anthropic.ModelClaudeOpus5_5,
  		MaxTokens: 4096,
  		Speed:     anthropic.MessageNewParamsSpeedFast,
  		Messages: []anthropic.MessageParam{
  			anthropic.NewUserMessage(anthropic.NewTextBlock("Refactor this module to use dependency injection")),
  		},
  	})
  	if err != nil {
  		log.Fatal(err)
  	}
  	for _, block := range response.Content {
  		if textBlock, ok := block.AsAny().(anthropic.TextBlock); ok {
  			fmt.Println(textBlock.Text)
  		}
  	}
  }
  ```

  ```java Java
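  import com.anthropic.client.AnthropicClient;
  import com.anthropic.client.okhttp.AnthropicOkHttpClient;
  import com.anthropic.models.messages.Message;
  import com.anthropic.models.messages.MessageCreateParams;
  import com.anthropic.models.messages.Model;

  void main() {
      AnthropicClient client = AnthropicOkHttpClient.fromEnv();

      Message response = client.messages().create(
          MessageCreateParams.builder()
              .model(Model.CLAUDE_OPUS_5_5)
              .maxTokens(4096L)
              .speed(MessageCreateParams.Speed.FAST)
              .addUserMessage("Refactor this module to use dependency injection")
              .build());

      response.content().stream()
          .flatMap(block -> block.text().stream())
          .forEach(textBlock -> IO.println(textBlock.text()));
  }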
  ```

  ```php PHP
  use Anthropic\Client;
  use Anthropic\Messages\Model;

  $client = new Client();

  $response = $client->messages->create(
      model: Model::CLAUDE_OPUS_5_5,
      maxTokens: 4096,
      speed: 'fast',
      messages: [
          ['role' => 'user', 'content' => 'Refactor this module to use dependency injection'],
      ],
  );

  foreach ($response->content as $block) {
      if ($block instanceof \Anthropic\Messages\TextBlock) {
          echo $block->text, PHP_EOL;
      }
  }
  ```

  ```ruby Ruby
  require "anthropic"

  client = Anthropic::Client.new

  response = client.messages.create(
    model: Anthropic::Model::CLAUDE_OPUS_5_5,
    max_tokens: 4096,
    speed: "fast",
    messages: [{ role: "user", content: "Refactor this module to use dependency injection" }]
  )

  response.content.each do |block|
    puts block.text if block.is_a?(Anthropic::Models::TextBlock)
  end
  ```

  ```rust Rust
  let client = Client::from_env()?;

  let question = MessageParam::user("Refactor this module to use dependency injection");
  let params = MessageCreateParams::builder()
      .model(Model::ClaudeOpus5_5)
      .max_tokens(4096)
      .messages([question])
      .speed(Speed::Fast)
      .build();
  let response = client.messages().create(params).await?;
  println!("{}", response.text());
  ```
</CodeGroup>

### Fast mode on Microsoft Foundry

On [Claude in Microsoft Foundry](https://platform.claude.com/docs/en/build-with-claude/claude-in-microsoft-foundry), fast mode has its own model IDs, and the deployment sets the speed. Send fast mode requests to a deployment of the fast mode model, and leave out `speed`:

| Model | Fast mode model ID |
| ----- | ----- |
| Claude Fable 5.2 | `claude-fable-5-2-fast` |
| Claude Mythos 5.2 | `claude-mythos-5-2-fast` |
| Claude Opus 5.5 | `claude-opus-5-5-fast` |

A deployment returns an error for a `speed` value it does not support, even if the model supports that speed. For example, a `claude-opus-5-5` deployment rejects `"fast"`, so use `claude-opus-5-5-fast` instead.
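
If one codebase targets both Microsoft Foundry and other platforms, you can select the fast mode parameters in one place. This is a minimal sketch: the `fast_params` helper is hypothetical, and it assumes each Foundry deployment is named after its model ID:

```python
# Fast mode model IDs on Microsoft Foundry
FOUNDRY_FAST_IDS = {
    "claude-fable-5-2": "claude-fable-5-2-fast",
    "claude-mythos-5-2": "claude-mythos-5-2-fast",
    "claude-opus-5-5": "claude-opus-5-5-fast",
}


def fast_params(model: str, on_foundry: bool) -> dict[str, str]:
    """Hypothetical helper: return the request fields that select fast mode."""
    if not on_foundry:
        return {"model": model, "speed": "fast"}
    if model not in FOUNDRY_FAST_IDS:
        raise ValueError(f"No fast mode model ID on Foundry for {model}")
    # Assumption: the deployment name matches the model ID. No `speed` field here.
    return {"model": FOUNDRY_FAST_IDS[model]}


print(fast_params("claude-opus-5-5", on_foundry=False))
print(fast_params("claude-opus-5-5", on_foundry=True))
```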

## Rate limits

Fast mode has a dedicated rate limit that is separate from standard rate limits. When you exceed it, the API returns a `429` error with a `retry-after` header that indicates when capacity will be available. On [Claude Models on Google Cloud (Google managed)](https://platform.claude.com/docs/en/build-with-claude/claude-models-on-google-cloud/google-managed#rate-limits), Google Cloud manages rate limits and quotas.

Claude Fable 5.2, Claude Mythos 5.2, and Claude Opus 5.5 have a default fast mode rate limit. The default limit applies in the Start, Build, and Scale [usage tiers](https://platform.claude.com/docs/en/api/rate-limits). You don’t need to request fast mode access for these models. Organizations in the Evaluation tier can use fast mode with these models once they move to the Start, Build, or Scale tier.

Claude Opus 5.6 and Claude Opus 5.5 share one fast mode rate limit on [platforms where both have fast mode](https://platform.claude.com/docs/en/build-with-claude/fast-mode#feature-availability).

The response includes headers that indicate your fast mode rate limit status:

| Header | Description |
| ----- | ----- |
| `anthropic-fast-input-tokens-limit` | Maximum fast mode input tokens per minute |
| `anthropic-fast-input-tokens-remaining` | Remaining fast mode input tokens |
| `anthropic-fast-input-tokens-reset` | Time when the fast mode input token limit resets |
| `anthropic-fast-output-tokens-limit` | Maximum fast mode output tokens per minute |
| `anthropic-fast-output-tokens-remaining` | Remaining fast mode output tokens |
| `anthropic-fast-output-tokens-reset` | Time when the fast mode output token limit resets |
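
One way to use these headers is to check how much fast mode capacity is left before choosing the speed of the next request. This is a minimal sketch, assuming the `limit` and `remaining` values are integers. The helper names, the 10% threshold, and the sample values are hypothetical:

```python
from collections.abc import Mapping


def fast_headroom(headers: Mapping[str, str]) -> dict[str, float]:
    """Return the remaining fraction of each fast mode token limit."""
    normalized = {name.lower(): value for name, value in headers.items()}
    headroom = {}
    for kind in ("input", "output"):
        limit = normalized.get(f"anthropic-fast-{kind}-tokens-limit")
        remaining = normalized.get(f"anthropic-fast-{kind}-tokens-remaining")
        # Assumption: both headers hold integer token counts
        if limit is not None and remaining is not None and int(limit) > 0:
            headroom[kind] = int(remaining) / int(limit)
    return headroom


def choose_speed(headers: Mapping[str, str], threshold: float = 0.1) -> str:
    """Pick standard speed when either limit drops below the (hypothetical) threshold."""
    low = any(value < threshold for value in fast_headroom(headers).values())
    return "standard" if low else "fast"


# Hypothetical header values from a previous response
sample = {
    "anthropic-fast-input-tokens-limit": "100000",
    "anthropic-fast-input-tokens-remaining": "80000",
    "anthropic-fast-output-tokens-limit": "20000",
    "anthropic-fast-output-tokens-remaining": "1000",
}
print(choose_speed(sample))  # standard
```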

To see your fast mode rate limits, go to the [Rate limits](https://platform.claude.com/spending/rate-limits) page in the Claude Console.

Fast mode also has its own [ramp limits](https://platform.claude.com/docs/en/api/rate-limits#ramp-limits). After a sharp increase in fast mode usage, requests can return a `429` error even while you’re under your fast mode rate limit.
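
Increasing traffic in steps rather than all at once can help you avoid a sharp increase. The following sketch builds a schedule of per-minute token budgets that grows by a fixed step, because each minute your usage can go up to a step above your recent peak. The `ramp_schedule` helper and the sample numbers are for illustration, not documented ramp limit values. The actual step varies by model and can change:

```python
def ramp_schedule(start_tpm: int, target_tpm: int, step_tpm: int) -> list[int]:
    """Hypothetical helper: per-step token budgets that grow from start to target."""
    if start_tpm <= 0 or step_tpm <= 0:
        raise ValueError("start_tpm and step_tpm must be positive")
    steps = []
    current = start_tpm
    while current < target_tpm:
        steps.append(current)
        # Tune step_tpm to your own limits
        current += step_tpm
    steps.append(target_tpm)
    return steps


print(ramp_schedule(10_000, 40_000, 10_000))  # [10000, 20000, 30000, 40000]
```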

## Checking which speed was used

The response `usage` object includes a `speed` field that shows whether the request ran at `"fast"` or `"standard"` speed:

<CodeGroup>
  ```bash cURL
  curl https://api.anthropic.com/v1/messages \
    -H "x-api-key: $ANTHROPIC_API_KEY" \
    -H "anthropic-version: 2026-10-21" \
    -H "content-type: application/json" \
    -d '{
      "model": "claude-opus-5-5",
      "max_tokens": 1024,
      "speed": "fast",
      "messages": [{"role": "user", "content": "Hello"}]
    }'
  ```

  ```bash CLI
  ant messages create <<'YAML'
  model: claude-opus-5-5
  max_tokens: 1024
  speed: fast
  messages:
    - role: user
      content: Hello
  YAML
  ```

  ```python Python
  import anthropic

  client = anthropic.Anthropic()

  response = client.messages.create(
      model="claude-opus-5-5",
      max_tokens=1024,
      speed="fast",
      messages=[{"role": "user", "content": "Hello"}],
  )

  print(response.usage.speed)  # "fast" or "standard"
  ```

  ```typescript TypeScript
  import Anthropic from "@anthropic-ai/sdk";

  const client = new Anthropic();

  const response = await client.messages.create({
    model: "claude-opus-5-5",
    max_tokens: 1024,
    speed: "fast",
    messages: [{ role: "user", content: "Hello" }]
  });

  console.log(response.usage.speed); // "fast" or "standard"
  ```

  ```csharp C#
  using Anthropic;
  using Anthropic.Models.Messages;

  AnthropicClient client = new();

  var response = await client.Messages.Create(new MessageCreateParams
  {
      Model = Model.ClaudeOpus5_5,
      MaxTokens = 1024,
      Speed = Speed.Fast,
      Messages = [new UserMessageParam { Content = "Hello" }],
  });

  Console.WriteLine(response.Usage.Speed);  // "fast" or "standard"
  ```

  ```go Go
  package main

  import (
  	"context"
  	"fmt"
  	"log"

  	"github.com/anthropics/anthropic-sdk-go/v2"
  )

  func main() {
  	client := anthropic.NewClient()

  	response, err := client.Messages.New(context.TODO(), anthropic.MessageNewParams{
  		Model:     anthropic.ModelClaudeOpus5_5,
  		MaxTokens: 1024,
  		Speed:     anthropic.MessageNewParamsSpeedFast,
  		Messages: []anthropic.MessageParam{
  			anthropic.NewUserMessage(anthropic.NewTextBlock("Hello")),
  		},
  	})
  	if err != nil {
  		log.Fatal(err)
  	}
  	fmt.Println(response.Usage.Speed) // "fast" or "standard"
  }
  ```

  ```java Java
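  import com.anthropic.client.AnthropicClient;
  import com.anthropic.client.okhttp.AnthropicOkHttpClient;
  import com.anthropic.models.messages.Message;
  import com.anthropic.models.messages.MessageCreateParams;
  import com.anthropic.models.messages.Model;

  void main() {
      AnthropicClient client = AnthropicOkHttpClient.fromEnv();

      MessageCreateParams params = MessageCreateParams.builder()
          .model(Model.CLAUDE_OPUS_5_5)
          .maxTokens(1024L)
          .speed(MessageCreateParams.Speed.FAST)
          .addUserMessage("Hello")
          .build();

      Message response = client.messages().create(params);
      IO.println(response.usage().speed().orElseThrow());  // "fast" or "standard"
  }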
  ```

  ```php PHP
  use Anthropic\Client;
  use Anthropic\Messages\Model;

  $client = new Client();

  $response = $client->messages->create(
      model: Model::CLAUDE_OPUS_5_5,
      maxTokens: 1024,
      speed: 'fast',
      messages: [['role' => 'user', 'content' => 'Hello']],
  );

  echo $response->usage->speed;  // "fast" or "standard"
  ```

  ```ruby Ruby
  require "anthropic"

  client = Anthropic::Client.new

  response = client.messages.create(
    model: Anthropic::Model::CLAUDE_OPUS_5_5,
    max_tokens: 1024,
    speed: "fast",
    messages: [{ role: "user", content: "Hello" }]
  )

  puts(response.usage.speed)  # "fast" or "standard"
  ```

  ```rust Rust
  let client = Client::from_env()?;

  let question = MessageParam::user("Hello");
  let params = MessageCreateParams::builder()
      .model(Model::ClaudeOpus5_5)
      .max_tokens(1024)
      .messages([question])
      .speed(Speed::Fast)
      .build();
  let response = client.messages().create(params).await?;

  if let Some(speed) = response.usage.speed {
      println!("{speed}"); // "fast" or "standard"
  }
  ```
</CodeGroup>

```json Output
{
  "id": "msg_01XFDUDYJgAACzvnptvVoYEL",
  "type": "message",
  "role": "assistant",
  // ...
  "usage": {
    "input_tokens": 8,
    "output_tokens": 12,
    "speed": "fast"
  }
}
```

A request with `speed: "fast"` can have these outcomes:

* **Supported model:** When the request runs at fast speed, `usage.speed` is `"fast"`.
* **Unsupported model:** A request to a [model that doesn’t support fast mode](https://platform.claude.com/docs/en/build-with-claude/fast-mode#feature-availability) returns an error.
* **Limits or capacity exceeded:** A request that exceeds fast mode’s rate limits, ramp limits, or capacity returns a `429` or `529` error.
* **Claude Opus 4.6 with the beta header:** Claude Opus 4.6 doesn’t support fast mode. Instead of returning an error, a request with the `fast-mode-2026-02-01` beta header succeeds but runs at standard speed, and `usage.speed` shows `"standard"`. On Claude Models on Google Cloud (Anthropic managed), the request returns a `400` error even with the header.
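
These outcomes mean that a successful status code alone doesn't confirm fast speed, so check `usage.speed` as well. This is a minimal sketch that works on the HTTP status and the parsed JSON body. The `classify_outcome` helper and its return labels are hypothetical:

```python
def classify_outcome(status: int, body: dict) -> str:
    """Hypothetical helper: summarize what happened to a `speed: "fast"` request."""
    if status in (429, 529):
        return "limited"  # rate limit, ramp limit, or capacity exceeded
    if status >= 400:
        return "error"  # for example, a model that doesn't support fast mode
    # `usage.speed` is "fast", "standard", or null
    speed = body.get("usage", {}).get("speed")
    return speed or "unknown"


print(classify_outcome(200, {"usage": {"speed": "fast"}}))  # fast
print(classify_outcome(200, {"usage": {"speed": "standard"}}))  # standard
print(classify_outcome(529, {}))  # limited
```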

To track fast mode usage and costs across your organization, see the [Usage and Cost Analytics API](https://platform.claude.com/docs/en/manage-claude/usage-cost-analytics-api).

## Retries and fallbacks

### Automatic retries

By default, the SDK automatically retries fast mode `429` errors up to two times. To change this, set `max_retries` (TypeScript and PHP: `maxRetries`; Java: `.maxRetries()`; C#: `MaxRetries`; Go: `option.WithMaxRetries()`; Rust: `.max_retries()`). Before each retry, the SDK waits for the delay in the `retry-after` header. Because fast mode rate limits use continuous token replenishment, the `retry-after` delay is typically short, and requests succeed once capacity is available.
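
If you call the API without an SDK, you can approximate this behavior yourself. The following is a simplified sketch, not the SDK's implementation. It assumes `retry-after` holds a number of seconds, and the `send` callback and one-second fallback delay are hypothetical:

```python
import time
from collections.abc import Callable


def send_with_retries(
    send: Callable[[], tuple[int, dict[str, str]]],
    max_retries: int = 2,
    sleep: Callable[[float], None] = time.sleep,
) -> int:
    """Call `send` until it stops returning 429 or the retries run out."""
    status, headers = send()
    for _ in range(max_retries):
        if status != 429:
            break
        # Assumption: `retry-after` is in seconds; wait 1 second if it is missing
        sleep(float(headers.get("retry-after", "1")))
        status, headers = send()
    return status


# Simulated responses: one rate limit error, then success
responses = iter([(429, {"retry-after": "0.5"}), (200, {})])
waits: list[float] = []
final_status = send_with_retries(lambda: next(responses), sleep=waits.append)
print(final_status, waits)  # 200 [0.5]
```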

### Falling back to standard speed

If you’d prefer to fall back to standard speed rather than wait for fast mode capacity, catch the rate limit error and retry without `speed: "fast"`. On Claude in Microsoft Foundry, the deployment sets the speed, so retry on a deployment of the standard model instead. Set `max_retries` (typescript, php: `maxRetries`; java: `.maxRetries()`; csharp: `MaxRetries`; go: `option.WithMaxRetries()`; rust: `.max_retries()`) to `0` on the initial fast request to skip automatic retries and fail immediately on rate limit errors.

<Note>
  Falling back from fast to standard speed results in a [prompt cache](https://platform.claude.com/docs/en/build-with-claude/prompt-caching) miss. Requests at different speeds do not share cached prefixes.
</Note>
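
One way to picture this is a cache whose key includes the speed as well as the prefix. The following toy model is an assumption for illustration only, not a description of how prompt caching is implemented:

```python
class ToyPrefixCache:
    """Hypothetical model: entries are keyed by (speed, prefix)."""

    def __init__(self) -> None:
        self._entries: set[tuple[str, str]] = set()

    def lookup(self, prefix: str, speed: str) -> bool:
        """Return True on a hit, and store the entry for later lookups."""
        key = (speed, prefix)
        hit = key in self._entries
        self._entries.add(key)
        return hit


cache = ToyPrefixCache()
results = [
    cache.lookup("system prompt", "fast"),  # first use: miss
    cache.lookup("system prompt", "fast"),  # same speed: hit
    cache.lookup("system prompt", "standard"),  # fallback: miss
]
print(results)  # [False, True, False]
```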

If Claude refuses a fast mode request, [Fallback with fast mode](https://platform.claude.com/docs/en/build-with-claude/refusals-and-fallback/reference/fast-mode) shows how to fall back at standard speed.

Because setting `max_retries` (typescript, php: `maxRetries`; java: `.maxRetries()`; csharp: `MaxRetries`; go: `option.WithMaxRetries()`; rust: `.max_retries()`) to `0` also disables retries for other transient errors (overloaded, internal server errors), the following examples resend the request after those errors.

<CodeGroup exclude="shell:cURL, shell:CLI">
  ```python Python
  import anthropic

  client = anthropic.Anthropic()


  def create_message_with_fast_fallback(max_retries=0, max_attempts=3, **params):
      try:
          return client.with_options(max_retries=max_retries).messages.create(**params)
      except anthropic.RateLimitError:
          if params.get("speed") == "fast":
              del params["speed"]
              return create_message_with_fast_fallback(max_retries=max_retries, **params)
          raise
      except (
          anthropic.APIStatusError,
          anthropic.APIConnectionError,
      ) as error:
          if isinstance(error, anthropic.APIStatusError) and error.status_code < 500:
              raise
          if max_attempts > 1:
              return create_message_with_fast_fallback(
                  max_retries=max_retries, max_attempts=max_attempts - 1, **params
              )
          raise


  message = create_message_with_fast_fallback(
      model="claude-opus-5-5",
      max_tokens=1024,
      messages=[{"role": "user", "content": "Hello"}],
      speed="fast",
      max_retries=0,
  )
  ```

  ```typescript TypeScript
  import Anthropic from "@anthropic-ai/sdk";

  const client = new Anthropic();

  async function createMessageWithFastFallback(
    params: Anthropic.MessageCreateParamsNonStreaming,
    requestOptions?: Anthropic.RequestOptions,
    maxAttempts: number = 3
  ): Promise<Anthropic.Message> {
    try {
      return await client.messages.create(params, requestOptions);
    } catch (e) {
      if (e instanceof Anthropic.RateLimitError && params.speed === "fast") {
        const { speed, ...rest } = params;
        return createMessageWithFastFallback(rest);
      }
      if (
        e instanceof Anthropic.InternalServerError ||
        e instanceof Anthropic.APIConnectionError
      ) {
        if (maxAttempts > 1) {
          return createMessageWithFastFallback(params, undefined, maxAttempts - 1);
        }
      }
      throw e;
    }
  }

  const message = await createMessageWithFastFallback(
    {
      model: "claude-opus-5-5",
      max_tokens: 1024,
      messages: [{ role: "user", content: "Hello" }],
      speed: "fast"
    },
    { maxRetries: 0 }
  );
  ```

  ```csharp C#
  using Anthropic;
  using Anthropic.Exceptions;
  using Anthropic.Models.Messages;

  AnthropicClient client = new();

  async Task<Message> CreateMessageWithFastFallback(
      MessageCreateParams parameters,
      int? maxRetries = null,
      int maxAttempts = 3)
  {
      try
      {
          var requestClient = maxRetries is int retries
              ? client.WithOptions(options => options with { MaxRetries = retries })
              : client;
          return await requestClient.Messages.Create(parameters);
      }
      catch (AnthropicRateLimitException)
      {
          if (parameters.Speed is not null)
          {
              return await CreateMessageWithFastFallback(
                  parameters with { Speed = null });
          }
          throw;
      }
      catch (Anthropic5xxException)
      {
          if (maxAttempts > 1)
          {
              return await CreateMessageWithFastFallback(
                  parameters, maxAttempts: maxAttempts - 1);
          }
          throw;
      }
  }

  var message = await CreateMessageWithFastFallback(
      new MessageCreateParams
      {
          Model = Model.ClaudeOpus5_5,
          MaxTokens = 1024,
          Messages = [new UserMessageParam { Content = "Hello" }],
          Speed = Speed.Fast,
      },
      maxRetries: 0);
  ```

  ```go Go
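  package main

  import (
  	"context"
  	"errors"
  	"fmt"

  	"github.com/anthropics/anthropic-sdk-go/v2"
  	"github.com/anthropics/anthropic-sdk-go/v2/option"
  )

  func createMessageWithFastFallback(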
  	ctx context.Context,
  	client *anthropic.Client,
  	params anthropic.MessageNewParams,
  	maxAttempts int,
  	opts ...option.RequestOption,
  ) (*anthropic.Message, error) {
  	message, err := client.Messages.New(ctx, params, opts...)
  	if err != nil {
  		var apierr *anthropic.Error
  		if errors.As(err, &apierr) && apierr.StatusCode == 429 && params.Speed != "" {
  			params.Speed = ""
  			return createMessageWithFastFallback(ctx, client, params, maxAttempts)
  		}
  		if (errors.As(err, &apierr) && apierr.StatusCode >= 500) || !errors.As(err, &apierr) {
  			if maxAttempts > 1 {
  				return createMessageWithFastFallback(ctx, client, params, maxAttempts-1)
  			}
  		}
  		return nil, err
  	}
  	return message, nil
  }

  func main() {
  	client := anthropic.NewClient()
  	message, err := createMessageWithFastFallback(
  		context.TODO(),
  		&client,
  		anthropic.MessageNewParams{
  			Model:     anthropic.ModelClaudeOpus5_5,
  			MaxTokens: 1024,
  			Messages: []anthropic.MessageParam{
  				anthropic.NewUserMessage(anthropic.NewTextBlock("Hello")),
  			},
  			Speed: anthropic.MessageNewParamsSpeedFast,
  		},
  		3,
  		option.WithMaxRetries(0),
  	)
  	if err != nil {
  		panic(err)
  	}
  	fmt.Println(message)
  }
  ```

  ```java Java
  import com.anthropic.errors.InternalServerException;
  import com.anthropic.errors.RateLimitException;
  // ...
  // Disable SDK auto-retry so the fallback logic that follows handles it
  AnthropicClient client =
      AnthropicOkHttpClient.builder()
          .fromEnv()
          .maxRetries(0)
          .build();

  Message createMessageWithFastFallback(
          MessageCreateParams params, int maxAttempts) {
      try {
          return client.messages().create(params);
      } catch (RateLimitException e) {
          if (params.speed().isPresent()) {
              MessageCreateParams retryParams = params.toBuilder()
                  .speed(Optional.empty())
                  .build();
              return createMessageWithFastFallback(retryParams, maxAttempts);
          }
          throw e;
      } catch (InternalServerException e) {
          if (maxAttempts > 1) {
              return createMessageWithFastFallback(params, maxAttempts - 1);
          }
          throw e;
      }
  }

  void main() {
      Message message = createMessageWithFastFallback(
          MessageCreateParams.builder()
              .model(Model.CLAUDE_OPUS_5_5)
              .maxTokens(1024L)
              .addUserMessage("Hello")
              .speed(MessageCreateParams.Speed.FAST)
              .build(),
          3);
      message.content().stream()
          .flatMap(block -> block.text().stream())
          .forEach(textBlock -> IO.println(textBlock.text()));
  }
  ```

  ```php PHP
  use Anthropic\Client;
  use Anthropic\Core\Exceptions\APIConnectionException;
  use Anthropic\Core\Exceptions\InternalServerException;
  use Anthropic\Core\Exceptions\RateLimitException;
  use Anthropic\Messages\Model;
  use Anthropic\RequestOptions;

  $client = new Client();

  function createMessageWithFastFallback(
      Client $client,
      array $params,
      ?RequestOptions $requestOptions = null,
      int $maxAttempts = 3,
  ) {
      try {
          return $client->messages->create(
              ...$params,
              requestOptions: $requestOptions,
          );
      } catch (RateLimitException $e) {
          if (isset($params['speed'])) {
              unset($params['speed']);
              return createMessageWithFastFallback($client, $params);
          }
          throw $e;
      } catch (InternalServerException | APIConnectionException $e) {
          if ($maxAttempts > 1) {
              return createMessageWithFastFallback(
                  $client, $params, maxAttempts: $maxAttempts - 1
              );
          }
          throw $e;
      }
  }

  $message = createMessageWithFastFallback(
      $client,
      [
          'model' => Model::CLAUDE_OPUS_5_5,
          'maxTokens' => 1024,
          'messages' => [['role' => 'user', 'content' => 'Hello']],
          'speed' => 'fast',
      ],
      RequestOptions::with(maxRetries: 0),
  );
  ```

  ```ruby Ruby
  require "anthropic"

  client = Anthropic::Client.new

  def create_message_with_fast_fallback(client, request_options: {}, max_attempts: 3, **params)
    client.messages.create(**params, request_options: request_options)
  rescue Anthropic::Errors::RateLimitError
    raise unless params[:speed] == "fast"
    params.delete(:speed)
    create_message_with_fast_fallback(client, **params)
  rescue Anthropic::Errors::InternalServerError, Anthropic::Errors::APIConnectionError
    raise unless max_attempts > 1
    create_message_with_fast_fallback(client, max_attempts: max_attempts - 1, **params)
  end

  message = create_message_with_fast_fallback(
    client,
    model: Anthropic::Model::CLAUDE_OPUS_5_5,
    max_tokens: 1024,
    messages: [{ role: "user", content: "Hello" }],
    speed: "fast",
    request_options: { max_retries: 0 }
  )
  ```

  ```rust Rust
  async fn create_message_with_fast_fallback(
      client: &Client,
      mut params: MessageCreateParams,
      mut max_attempts: u32,
  ) -> anthropic::Result<Message> {
      loop {
          let is_fast = params.speed == Nullable::Some(Speed::Fast);
          let max_retries = if is_fast { 0 } else { 2 };
          let call = client.messages().create(&params).max_retries(max_retries);
          match call.await {
              Ok(message) => return Ok(message),
              Err(CallError::Api(error)) if error.kind() == ApiErrorKind::RateLimit && is_fast => {
                  params.speed = Nullable::Unset;
              }
              Err(CallError::Api(error)) if error.status().is_server_error() && max_attempts > 1 => {
                  max_attempts -= 1;
              }
              Err(CallError::Connection(_) | CallError::Timeout(_)) if max_attempts > 1 => {
                  max_attempts -= 1;
              }
              Err(error) => return Err(error.into()),
          }
      }
  }

  #[tokio::main]
  async fn main() -> anthropic::Result<()> {
      let client = Client::from_env()?;

      let question = MessageParam::user("Hello");
      let params = MessageCreateParams::builder()
          .model(Model::ClaudeOpus5_5)
          .max_tokens(1024)
          .messages([question])
          .speed(Speed::Fast)
          .build();
      let message = create_message_with_fast_fallback(&client, params, 3).await?;
      println!("{}", message.text());
      Ok(())
  }
  ```
</CodeGroup>

## Considerations

* **Batch API:** Fast mode is not available with the [Batch API](https://platform.claude.com/docs/en/build-with-claude/batch-processing).
* **Priority Tier:** Fast mode is not available with a [Priority Tier](https://platform.claude.com/docs/en/api/service-tiers) commitment.

## Pricing

Fast mode is priced at a multiplier on standard rates across the full context window, including requests over 200k input tokens:

| Model | Input | Output |
| ----- | ----- | ----- |
| Claude Fable 5.2 | $16 USD / MTok | $80 USD / MTok |
| Claude Mythos 5.2 | $16 USD / MTok | $80 USD / MTok |
| Claude Opus 5.6 | $8 USD / MTok | $40 USD / MTok |
| Claude Opus 5.5 | $8 USD / MTok | $40 USD / MTok |
| Claude Opus 5 | $10 USD / MTok | $50 USD / MTok |

[Prompt caching multipliers](https://platform.claude.com/docs/en/about-claude/pricing#prompt-caching) and the [data residency multiplier](https://platform.claude.com/docs/en/about-claude/pricing#data-residency-pricing) apply on top of fast mode prices. For complete pricing details, see the [Pricing](https://platform.claude.com/docs/en/about-claude/pricing#fast-mode-pricing) page.
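
To estimate the cost of a request, multiply each token count by its per-million price. This is a minimal sketch that uses the prices in the table and assumes no prompt caching or data residency multiplier applies. The `fast_cost_usd` helper and the token counts are hypothetical:

```python
# (input, output) fast mode prices in USD per million tokens
FAST_PRICES = {
    "claude-fable-5-2": (16, 80),
    "claude-mythos-5-2": (16, 80),
    "claude-opus-5-6": (8, 40),
    "claude-opus-5-5": (8, 40),
    "claude-opus-5": (10, 50),
}


def fast_cost_usd(model: str, input_tokens: int, output_tokens: int) -> float:
    """Estimate cost. Assumption: no caching or data residency multipliers apply."""
    input_price, output_price = FAST_PRICES[model]
    return (input_tokens * input_price + output_tokens * output_price) / 1_000_000


# The same rates apply to a request with more than 200k input tokens
print(f"${fast_cost_usd('claude-opus-5-5', 250_000, 10_000):.2f}")  # $2.40
```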

On Claude Models on Google Cloud (Google managed), Google Cloud sets fast mode prices. For those prices, see [Cloud platform pricing](https://platform.claude.com/docs/en/about-claude/pricing#cloud-platform-pricing).

## Availability

Fast mode is available or in research preview on select models and eligible for zero data retention and HIPAA readiness.

### API support

To access fast mode on Claude Opus 5, contact your account manager.

* **[Messages API](https://platform.claude.com/docs/en/build-with-claude/working-with-messages)**: Set `speed: "fast"` on the request.
* **[Managed Agents](https://platform.claude.com/docs/en/managed-agents/overview)**: Set `speed: "fast"` on the agent’s model object.

#### Claude API

| API | Status | Models |
| ----- | ----- | ----- |
| [Messages API](https://platform.claude.com/docs/en/build-with-claude/working-with-messages) | Available | [Claude Fable 5.2](https://platform.claude.com/docs/en/models/fable-5-2/overview), [Claude Mythos 5.2](https://platform.claude.com/docs/en/models/mythos-5-2/overview), [Claude Opus 5.5](https://platform.claude.com/docs/en/models/opus-5-5/overview) |
| [Messages API](https://platform.claude.com/docs/en/build-with-claude/working-with-messages) | Research preview | [Claude Opus 5](https://platform.claude.com/docs/en/models/opus-5/overview) |
| [Managed Agents](https://platform.claude.com/docs/en/managed-agents/overview) | Available | Claude Opus 5.5 |
| [Managed Agents](https://platform.claude.com/docs/en/managed-agents/overview) | Research preview | Claude Opus 5 |

#### [Claude Models on Google Cloud (Anthropic managed)](https://platform.claude.com/docs/en/build-with-claude/claude-models-on-google-cloud/anthropic-managed)

| API | Status | Models |
| ----- | ----- | ----- |
| [Messages API](https://platform.claude.com/docs/en/build-with-claude/working-with-messages) | Available | Claude Fable 5.2, Claude Mythos 5.2, [Claude Opus 5.6](https://platform.claude.com/docs/en/models/opus-5-6/overview), Claude Opus 5.5 |
| [Managed Agents](https://platform.claude.com/docs/en/managed-agents/overview) | Available | Claude Opus 5.6, Claude Opus 5.5 |

#### [Claude Models on Google Cloud (Google managed)](https://platform.claude.com/docs/en/build-with-claude/claude-models-on-google-cloud/google-managed)

| API | Status | Models |
| ----- | ----- | ----- |
| [Messages API](https://platform.claude.com/docs/en/build-with-claude/working-with-messages) | Available | Claude Fable 5.2, Claude Mythos 5.2, Claude Opus 5.6 |

#### [Microsoft Foundry (hosted on Azure)](https://platform.claude.com/docs/en/build-with-claude/claude-in-microsoft-foundry)

| API | Status | Models |
| ----- | ----- | ----- |
| [Messages API](https://platform.claude.com/docs/en/build-with-claude/working-with-messages) | Available<sup>1</sup> | Claude Opus 5.5 |

1. On Microsoft Foundry, fast mode has its own model IDs, which end in `-fast`. Send requests to a deployment of the fast mode model, and leave out `speed`.

#### [Microsoft Foundry (hosted on Anthropic)](https://platform.claude.com/docs/en/build-with-claude/claude-in-microsoft-foundry)

| API | Status | Models |
| ----- | ----- | ----- |
| [Messages API](https://platform.claude.com/docs/en/build-with-claude/working-with-messages) | Available<sup>1</sup> | Claude Fable 5.2, Claude Mythos 5.2 |

1. On Microsoft Foundry, fast mode has its own model IDs, which end in `-fast`. Send requests to a deployment of the fast mode model, and leave out `speed`.
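
The Messages API rows in these tables can be encoded as a lookup that you check before sending a fast mode request. This is a minimal sketch: the platform keys and the `supports_fast_mode` helper are hypothetical, and the data is a snapshot that you would need to keep in sync with this page:

```python
# Hypothetical platform keys; models copied from the Messages API rows
FAST_MODE_MODELS = {
    "claude-api": {
        "claude-fable-5-2",
        "claude-mythos-5-2",
        "claude-opus-5-5",
        "claude-opus-5",  # research preview
    },
    "google-cloud-anthropic-managed": {
        "claude-fable-5-2",
        "claude-mythos-5-2",
        "claude-opus-5-6",
        "claude-opus-5-5",
    },
    "google-cloud-google-managed": {
        "claude-fable-5-2",
        "claude-mythos-5-2",
        "claude-opus-5-6",
    },
    "foundry-azure-hosted": {"claude-opus-5-5"},
    "foundry-anthropic-hosted": {"claude-fable-5-2", "claude-mythos-5-2"},
}


def supports_fast_mode(platform: str, model: str) -> bool:
    """Return True if the lookup lists the model for the platform."""
    return model in FAST_MODE_MODELS.get(platform, set())


print(supports_fast_mode("claude-api", "claude-opus-5-5"))  # True
print(supports_fast_mode("claude-api", "claude-opus-5-6"))  # False
```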

### Required beta headers

[Beta headers overview](https://platform.claude.com/docs/en/api/beta-headers)

Beta headers allow you to access experimental features and new model capabilities before they become part of the standard API.

| Header | APIs | Models |
| ----- | ----- | ----- |
| `fast-mode-2026-02-01` | [Messages API](https://platform.claude.com/docs/en/build-with-claude/working-with-messages) | Claude Opus 5 |
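
Beta names go in the `anthropic-beta` request header. The following sketch builds the headers and JSON body for a fast mode request and adds the beta header only for models that need it. The `build_fast_request` helper and the placeholder API key are hypothetical, and the code does not send the request:

```python
import json

BETA_HEADER_MODELS = {"claude-opus-5"}  # models that need the fast mode beta header


def build_fast_request(model: str, prompt: str, api_key: str) -> tuple[dict, str]:
    """Hypothetical helper: return (headers, JSON body) for POST /v1/messages."""
    headers = {
        "x-api-key": api_key,
        "anthropic-version": "2026-10-21",
        "content-type": "application/json",
    }
    if model in BETA_HEADER_MODELS:
        headers["anthropic-beta"] = "fast-mode-2026-02-01"
    body = {
        "model": model,
        "max_tokens": 1024,
        "speed": "fast",
        "messages": [{"role": "user", "content": prompt}],
    }
    return headers, json.dumps(body)


headers, body = build_fast_request("claude-opus-5", "Hello", "placeholder-key")
print(headers["anthropic-beta"])  # fast-mode-2026-02-01
```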

### Data handling

[Data handling overview](https://platform.claude.com/docs/en/manage-claude/api-and-data-retention#feature-eligibility)

| Item | Zero data retention | HIPAA |
| ----- | ----- | ----- |
| Status | Eligible (restrictions apply to [Covered Models](https://platform.claude.com/docs/en/manage-claude/api-and-data-retention#model-specific-data-retention-requirements)) | Eligible |
| Details | Same Messages API endpoint with faster inference. ZDR applies regardless of speed setting. | — |

Applicable endpoints:

* `/v1/messages` with `speed: "fast"`

## Next steps

<CardGroup cols={2}>
  <Card title="Structured outputs" icon="code-brackets" href="https://platform.claude.com/docs/en/build-with-claude/structured-outputs">
    Get validated JSON results from agent workflows.
  </Card>

  <Card title="Pricing" icon="calculator" href="https://platform.claude.com/docs/en/about-claude/pricing#fast-mode-pricing">
    Learn about Anthropic’s pricing structure for models and features.
  </Card>

  <Card title="Effort" icon="gauge" href="https://platform.claude.com/docs/en/build-with-claude/effort">
    Use the effort parameter to control how many tokens Claude uses when responding, trading off response thoroughness against token efficiency.
  </Card>

  <Card title="Streaming messages" icon="arrow-right" href="https://platform.claude.com/docs/en/build-with-claude/streaming">
    Stream Messages API responses incrementally with server-sent events, including text, tool use, and extended thinking deltas.
  </Card>
</CardGroup>