---
title: Multilingual support
url: https://platform.claude.com/docs/en/build-with-claude/multilingual-support
description: Claude excels at tasks across multiple languages, maintaining strong cross-lingual performance relative to English.
featureMetadata:
  status: stable
  supportedModels:
    - claude-fable-5-2
    - claude-mythos-5-2
    - claude-fable-5-1
    - claude-mythos-5-1
    - claude-fable-5
    - claude-mythos-5
    - claude-mythos-preview
    - claude-opus-5-6
    - claude-opus-5-5
    - claude-opus-5
    - claude-sonnet-5-6
    - claude-sonnet-5-5
    - claude-sonnet-5
    - claude-haiku-5-5
    - claude-haiku-4-5-20251001
    - claude-opus-4-8
    - claude-opus-4-7
    - claude-opus-4-6
    - claude-sonnet-4-6
    - claude-opus-4-5-20251101
  supportedPlatforms:
    Claude API: stable
    Amazon Bedrock: stable
    Amazon Bedrock (bedrock-runtime): stable
    Claude Platform on AWS: stable
    Claude Models on Google Cloud (Anthropic managed): stable
    Claude Models on Google Cloud (Google managed): stable
    Microsoft Foundry: stable
---

## Overview

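Claude performs well across many languages, including on zero-shot tasks (tasks given without worked examples in the prompt). On the benchmark in the following section, most listed languages score within a few percentage points of the same model's English score.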

Claude also works in many languages that the following table doesn't cover. Test Claude in each language your use case requires.
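
One way to run such a test is to score the same kind of task in each language and compare the results. The following is a minimal sketch, assuming exact-match grading. The `accuracy_by_language` helper, the test cases, and the `stub_ask` function (a stand-in for a real call to Claude) are hypothetical.

```python
from collections import defaultdict
from typing import Callable


def accuracy_by_language(
    cases: list[dict[str, str]],
    ask: Callable[[str], str],
) -> dict[str, float]:
    """Hypothetical helper: share of exact-match answers for each language."""
    correct: dict[str, int] = defaultdict(int)
    total: dict[str, int] = defaultdict(int)
    for case in cases:
        total[case["language"]] += 1
        # Assumption: grading ignores case and surrounding whitespace only.
        answer = ask(case["prompt"]).strip().casefold()
        if answer == case["expected"].casefold():
            correct[case["language"]] += 1
    return {lang: correct[lang] / total[lang] for lang in total}


# Hypothetical test cases: the same question in two languages.
cases = [
    {
        "language": "es",
        "prompt": "¿Cuál es la capital de Francia? Responde con una sola palabra.",
        "expected": "París",
    },
    {
        "language": "de",
        "prompt": "Was ist die Hauptstadt von Frankreich? Antworte mit einem Wort.",
        "expected": "Paris",
    },
]


def stub_ask(prompt: str) -> str:
    """Hypothetical stand-in; replace it with a call to the Messages API."""
    return "Paris"


print(accuracy_by_language(cases, stub_ask))  # {'es': 0.0, 'de': 1.0}
```

Exact matching is strict: the stub's `Paris` fails the Spanish case because the expected answer is `París`. Open-ended tasks usually need a more tolerant grader.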

## Performance data

The following table shows zero-shot scores for Claude models on [Global-MMLU](https://arxiv.org/abs/2412.03304), which extends the [MMLU (Massive Multitask Language Understanding)](https://en.wikipedia.org/wiki/MMLU) test set to 42 languages. Each score is a percentage of the same model’s English score:

| Language | Claude Fable 5.2 | Claude Opus 5.6 | Claude Sonnet 5.6 | Claude Haiku 5.5 |
| ----- | ----- | ----- | ----- | ----- |
| English | 100% | 100% | 100% | 100% |
| Spanish | 99.8% | 99.6% | 99.2% | 98.1% |
| Portuguese (Brazil) | 99.4% | 99.3% | 99.1% | 98.1% |
| Italian | 99.5% | 99.3% | 99.0% | 97.7% |
| French | 99.6% | 99.2% | 99.0% | 97.7% |
| Indonesian | 99.4% | 99.2% | 98.6% | 97.1% |
| German | 99.5% | 99.1% | 98.8% | 97.4% |
| Arabic | 99.6% | 99.2% | 98.7% | 96.6% |
| Chinese (Simplified) | 99.6% | 99.2% | 98.9% | 97.7% |
| Korean | 99.6% | 99.0% | 98.5% | 97.0% |
| Japanese | 99.5% | 99.0% | 98.7% | 97.4% |
| Hindi | 99.4% | 99.2% | 98.8% | 96.6% |
| Bengali | 99.2% | 98.8% | 98.0% | 95.4% |
| Swahili | 99.2% | 98.4% | 97.7% | 94.0% |
| Yoruba | 98.5% | 97.2% | 95.0% | 87.0% |

All scores use [adaptive thinking](https://platform.claude.com/docs/en/build-with-claude/thinking) at the `max` [effort level](https://platform.claude.com/docs/en/build-with-claude/effort). Scores exclude questions that safety classifiers blocked or that went unanswered. For each score in the table, at most 1.7 percent of the questions are excluded.
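
To see how a relative score of this kind is computed, consider the following sketch. It assumes that excluded questions are dropped from each language's denominator before dividing by the English accuracy. The function names and question counts are hypothetical and don't come from the evaluation.

```python
def accuracy(correct: int, total: int, excluded: int) -> float:
    """Hypothetical helper: accuracy over the questions that were scored."""
    # Assumption: blocked or unanswered questions leave the denominator.
    return correct / (total - excluded)


def relative_score(language_accuracy: float, english_accuracy: float) -> float:
    """Express a language's accuracy as a percentage of English accuracy."""
    return 100 * language_accuracy / english_accuracy


# Hypothetical counts, for illustration only.
english = accuracy(correct=900, total=1000, excluded=0)
other = accuracy(correct=871, total=1000, excluded=10)

print(f"{relative_score(other, english):.1f}%")  # 97.8%
```

In this example, the relative score is 97.8% even though the absolute accuracy in the other language is about 88%.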

<Note>
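  Use the table to compare languages within a model, not to rank models. Each score is relative to that model's own English score, so a higher percentage doesn't imply higher absolute accuracy than another model. Differences of less than about 1 percentage point are within measurement noise.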
</Note>
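
The following sketch applies that rule of thumb to a few Claude Haiku 5.5 scores from the table. The `meaningfully_different` helper is hypothetical, and treating "about 1 percentage point" as a hard cutoff of 1.0 is an assumption.

```python
# Claude Haiku 5.5 scores from the table (percentage of its English score).
haiku_scores = {"Spanish": 98.1, "French": 97.7, "Yoruba": 87.0}

# Assumption: "about 1 percentage point" is treated as exactly 1.0.
NOISE_THRESHOLD = 1.0


def meaningfully_different(scores: dict[str, float], a: str, b: str) -> bool:
    """Hypothetical helper: compare two languages within a single model."""
    return abs(scores[a] - scores[b]) >= NOISE_THRESHOLD


print(meaningfully_different(haiku_scores, "Spanish", "French"))  # False
print(meaningfully_different(haiku_scores, "Spanish", "Yoruba"))  # True
```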

***

## Set the response language

Claude infers the response language from the conversation, but for production applications you should state the target language explicitly. The most reliable place to do this is the system prompt, which keeps the instruction stable across every turn of a conversation.

<CodeGroup>
  ```bash cURL
  curl https://api.anthropic.com/v1/messages \
    -H "content-type: application/json" \
    -H "x-api-key: $ANTHROPIC_API_KEY" \
    -H "anthropic-version: 2026-10-21" \
    -d '{
      "model": "claude-opus-5-6",
      "max_tokens": 1024,
      "system": "Always respond in French, regardless of the language the user writes in.",
      "messages": [
        {"role": "user", "content": "How do I reset my password?"}
      ]
    }'
  ```

  ```bash CLI
  ant messages create \
    --model claude-opus-5-6 \
    --max-tokens 1024 \
    --system "Always respond in French, regardless of the language the user writes in." \
    --message '{role: user, content: "How do I reset my password?"}'
  ```

  ```python Python
  import anthropic

  client = anthropic.Anthropic()

  message = client.messages.create(
      model="claude-opus-5-6",
      max_tokens=1024,
      system="Always respond in French, regardless of the language the user writes in.",
      messages=[{"role": "user", "content": "How do I reset my password?"}],
  )

  print(message.content)
  ```

  ```typescript TypeScript
  import Anthropic from "@anthropic-ai/sdk";

  const client = new Anthropic();

  const message = await client.messages.create({
    model: "claude-opus-5-6",
    max_tokens: 1024,
    system: "Always respond in French, regardless of the language the user writes in.",
    messages: [{ role: "user", content: "How do I reset my password?" }]
  });

  console.log(message.content);
  ```

  ```csharp C#
  using Anthropic;
  using Anthropic.Models.Messages;

  AnthropicClient client = new();

  var parameters = new MessageCreateParams
  {
      Model = Model.ClaudeOpus5_6,
      MaxTokens = 1024,
      System = "Always respond in French, regardless of the language the user writes in.",
      Messages = [new UserMessageParam { Content = "How do I reset my password?" }]
  };

  var message = await client.Messages.Create(parameters);
  Console.WriteLine(message);
  ```

  ```go Go
  package main

  import (
  	"context"
  	"fmt"
  	"log"

  	"github.com/anthropics/anthropic-sdk-go/v2"
  )

  func main() {
  	client := anthropic.NewClient()

  	message, err := client.Messages.New(context.TODO(), anthropic.MessageNewParams{
  		Model:     anthropic.ModelClaudeOpus5_6,
  		MaxTokens: 1024,
  		System: []anthropic.TextBlockParam{
  			{Text: "Always respond in French, regardless of the language the user writes in."},
  		},
  		Messages: []anthropic.MessageParam{
  			anthropic.NewUserMessage(anthropic.NewTextBlock("How do I reset my password?")),
  		},
  	})
  	if err != nil {
  		log.Fatal(err)
  	}
  	fmt.Println(message.Content)
  }
  ```

  ```java Java
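  import com.anthropic.client.AnthropicClient;
  import com.anthropic.client.okhttp.AnthropicOkHttpClient;
  import com.anthropic.models.messages.Message;
  import com.anthropic.models.messages.MessageCreateParams;
  import com.anthropic.models.messages.Model;

  public class Main {
      public static void main(String[] args) {
          AnthropicClient client = AnthropicOkHttpClient.fromEnv();

          MessageCreateParams params = MessageCreateParams.builder()
              .model(Model.CLAUDE_OPUS_5_6)
              .maxTokens(1024)
              .system("Always respond in French, regardless of the language the user writes in.")
              .addUserMessage("How do I reset my password?")
              .build();

          Message message = client.messages().create(params);
          System.out.println(message.content());
      }
  }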
  ```

  ```php PHP
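  <?php

  require __DIR__ . '/vendor/autoload.php';

  use Anthropic\Client;
  use Anthropic\Messages\Model;

  $client = new Client();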

  $message = $client->messages->create(
      maxTokens: 1024,
      messages: [
          ['role' => 'user', 'content' => 'How do I reset my password?']
      ],
      model: Model::CLAUDE_OPUS_5_6,
      system: 'Always respond in French, regardless of the language the user writes in.',
  );

  echo json_encode($message->content, JSON_PRETTY_PRINT), PHP_EOL;
  ```

  ```ruby Ruby
  require "anthropic"

  client = Anthropic::Client.new

  message = client.messages.create(
    model: Anthropic::Model::CLAUDE_OPUS_5_6,
    max_tokens: 1024,
    system: "Always respond in French, regardless of the language the user writes in.",
    messages: [
      { role: "user", content: "How do I reset my password?" }
    ]
  )

  puts message.content
  ```

  ```rust Rust
  // Place this inside an async function that returns a Result (it uses `.await` and `?`).
  let client = Client::from_env()?;

  let question = MessageParam::user("How do I reset my password?");
  let params = MessageCreateParams::builder()
      .model(Model::ClaudeOpus5_6)
      .max_tokens(1024)
      .messages([question])
      .system("Always respond in French, regardless of the language the user writes in.")
      .build();
  let message = client.messages().create(params).await?;

  println!("{:#?}", message.content);
  ```
</CodeGroup>

If your application lets users pick a language at runtime, interpolate that choice into the system prompt rather than relying on Claude to infer it from the user’s message. To translate between two specific languages, name both: `Translate the user's message from German to Korean. Respond with only the translation.`
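
Both patterns can be sketched as small prompt builders. The prompt wording comes from this page; the `SUPPORTED_LANGUAGES` allowlist, the language codes, and the function names are hypothetical.

```python
# Hypothetical allowlist that maps UI language codes to language names.
SUPPORTED_LANGUAGES = {"de": "German", "fr": "French", "ko": "Korean"}


def language_name(code: str) -> str:
    """Look up a language name and reject codes that aren't on the allowlist."""
    if code not in SUPPORTED_LANGUAGES:
        raise ValueError(f"Unsupported language code: {code!r}")
    return SUPPORTED_LANGUAGES[code]


def response_language_prompt(code: str) -> str:
    """Build a system prompt for a language the user picked at runtime."""
    return (
        f"Always respond in {language_name(code)}, "
        "regardless of the language the user writes in."
    )


def translation_prompt(source: str, target: str) -> str:
    """Build a system prompt that names both the source and target languages."""
    return (
        f"Translate the user's message from {language_name(source)} "
        f"to {language_name(target)}. Respond with only the translation."
    )


print(response_language_prompt("fr"))
print(translation_prompt("de", "ko"))
```

Pass the returned string as the `system` parameter of your request. Mapping codes through an allowlist keeps arbitrary user input out of the system prompt.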

***

## Best practices

When working with multilingual content:

1. **Provide clear language context:** Although Claude can infer the target language, stating the input and output languages explicitly improves reliability. For more fluent output, prompt Claude to use “idiomatic speech as if it were a native speaker.”
2. **Use native scripts:** For best results, submit text in its native script rather than in transliteration.
3. **Consider cultural context:** A literal translation can miss cultural and regional differences, so tell Claude which audience or region the text is for.
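
The three practices above can be combined in a single request. The following is a minimal sketch that builds the request parameters without sending them. The `build_request` helper, its parameters, and the exact prompt wording are hypothetical starting points to adapt.

```python
def build_request(
    text: str, input_language: str, output_language: str, audience: str
) -> dict:
    """Hypothetical helper: assemble Messages API parameters."""
    # Assumed prompt wording: names both languages, asks for idiomatic
    # speech, and describes the audience for cultural context.
    system = (
        f"The user writes in {input_language}. Respond in {output_language}, "
        "using idiomatic speech as a native speaker would. "
        f"Write for {audience}."
    )
    return {
        "model": "claude-opus-5-6",
        "max_tokens": 1024,
        "system": system,
        "messages": [{"role": "user", "content": text}],
    }


request = build_request(
    # "How do I reset my password?" in native Japanese script, not romanized.
    text="パスワードをリセットするにはどうすればいいですか？",
    input_language="Japanese",
    output_language="Japanese",
    audience="business customers in Japan who expect a polite register",
)

print(request["system"])
```

With the Python SDK, you can send the result with `client.messages.create(**request)`.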

Also follow the general guidance in [Prompt engineering overview](https://platform.claude.com/docs/en/build-with-claude/prompt-engineering/overview) to further improve output quality.

***

## Language support considerations

* Claude processes input and generates output in most world languages written with standard Unicode characters.
* Performance varies by language and is strongest in widely spoken languages.
* Claude remains capable in languages with fewer digital resources. For example, every model in the performance table scores at least 94.0% of its English score in Swahili and at least 87.0% in Yoruba.
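
If you build request bodies yourself instead of using an SDK, check that non-Latin text survives serialization. The following sketch encodes a body as UTF-8 JSON and confirms that the text round-trips unchanged. The `encode_body` helper and the sample greetings are hypothetical.

```python
import json


def encode_body(text: str) -> bytes:
    """Hypothetical helper: serialize a Messages API body as UTF-8 JSON."""
    body = {
        "model": "claude-opus-5-6",
        "max_tokens": 1024,
        "messages": [{"role": "user", "content": text}],
    }
    # ensure_ascii=False writes characters directly instead of as escape sequences.
    return json.dumps(body, ensure_ascii=False).encode("utf-8")


# Hypothetical samples: greetings in Arabic, Hindi, and Korean.
samples = ["مرحبا", "नमस्ते", "안녕하세요"]

round_trips = [
    json.loads(encode_body(text))["messages"][0]["content"] == text
    for text in samples
]
print(all(round_trips))  # True
```

Escaped and unescaped output are both valid JSON and decode to the same text. The unescaped form is easier to read in logs.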

## Next steps

<CardGroup cols={2}>
  <Card title="Prompt engineering overview" icon="edit" href="https://platform.claude.com/docs/en/build-with-claude/prompt-engineering/overview">
    Apply general prompting techniques to improve multilingual output quality.
  </Card>

  <Card title="Customer support agent" icon="headset" href="https://platform.claude.com/docs/en/about-claude/use-case-guides/customer-support-chat">
    Build a customer support chatbot. One chatbot can serve customers in many languages.
  </Card>

  <Card title="Models overview" icon="table" href="https://platform.claude.com/docs/en/models/overview">
    Compare model tiers to balance multilingual quality against cost and latency.
  </Card>

  <Card title="Define success criteria and build evaluations" icon="scales" href="https://platform.claude.com/docs/en/test-and-evaluate/develop-tests">
    Apply general evaluation methods to measure output quality in each language you support.
  </Card>
</CardGroup>

## Availability

Multilingual support is available on every model.

### API support

* **[Messages API](https://platform.claude.com/docs/en/build-with-claude/working-with-messages)**: Always on.
* **[Managed Agents](https://platform.claude.com/docs/en/managed-agents/overview)**: Always on.

#### Claude API, [Claude Platform on AWS](https://platform.claude.com/docs/en/build-with-claude/claude-platform-on-aws), [Claude Models on Google Cloud (Anthropic managed)](https://platform.claude.com/docs/en/build-with-claude/claude-models-on-google-cloud/anthropic-managed)

| API | Status | Models |
| ----- | ----- | ----- |
| [Messages API](https://platform.claude.com/docs/en/build-with-claude/working-with-messages) | Available | [All models](https://platform.claude.com/docs/en/models/overview) |
| [Managed Agents](https://platform.claude.com/docs/en/managed-agents/overview) | Available | All models |

#### [Amazon Bedrock](https://platform.claude.com/docs/en/build-with-claude/claude-in-amazon-bedrock), [Amazon Bedrock (bedrock-runtime)](https://platform.claude.com/docs/en/build-with-claude/claude-on-amazon-bedrock-legacy), [Claude Models on Google Cloud (Google managed)](https://platform.claude.com/docs/en/build-with-claude/claude-models-on-google-cloud/google-managed), [Microsoft Foundry](https://platform.claude.com/docs/en/build-with-claude/claude-in-microsoft-foundry)

| API | Status | Models |
| ----- | ----- | ----- |
| [Messages API](https://platform.claude.com/docs/en/build-with-claude/working-with-messages) | Available | All models |