---
title: Search results
url: https://platform.claude.com/docs/en/build-with-claude/search-results
description: Get natural citations for RAG applications by providing search results with source attribution
featureMetadata:
  status: stable
  zdr:
    eligibility: eligible
    note: Restrictions apply to [Covered Models](https://platform.claude.com/docs/en/manage-claude/api-and-data-retention#model-specific-data-retention-requirements).
  supportedModels:
    - claude-fable-5-2
    - claude-mythos-5-2
    - claude-fable-5-1
    - claude-mythos-5-1
    - claude-fable-5
    - claude-mythos-5
    - claude-mythos-preview
    - claude-opus-5-6
    - claude-opus-5-5
    - claude-opus-5
    - claude-sonnet-5-6
    - claude-sonnet-5-5
    - claude-sonnet-5
    - claude-haiku-5-5
    - claude-haiku-4-5-20251001
    - claude-opus-4-8
    - claude-opus-4-7
    - claude-opus-4-6
    - claude-sonnet-4-6
    - claude-opus-4-5-20251101
  supportedPlatforms:
    Claude API: stable
    Amazon Bedrock: stable
    Amazon Bedrock (bedrock-runtime): stable
    Claude Platform on AWS: stable
    Claude Models on Google Cloud (Anthropic managed): stable
    Claude Models on Google Cloud (Google managed): stable
    Microsoft Foundry: stable
---

**API support**: Usage differs by product.

* **Messages API**: Send `search_result` blocks in a tool result or directly in a user message.
* **Managed Agents**: Send `search_result` blocks only in tool results, and set `citations.enabled` to `true` in each block. `agent.message` events don't include citations.

Search result content blocks let Claude cite your own content the same way it cites web search results: each citation carries the source and title you provided. Use them in retrieval-augmented generation (RAG) applications where Claude needs to attribute answers to your documents.

## How it works

You can provide search results in two ways:

1. **From tool calls:** Your custom tools return search results, which lets you build dynamic RAG applications.
2. **As top-level content:** You provide search results directly in user messages for pre-fetched or cached content.
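
The block itself has the same shape in either case; only its position in the message changes. Here is a minimal sketch of the two placements using plain dictionaries. The article text, the question, and the `toolu_placeholder` ID are hypothetical.

```python
import json

# Hypothetical search result, reused in both placements
result = {
    "type": "search_result",
    "source": "kb://article-1234",
    "title": "Refund policy",
    "content": [{"type": "text", "text": "Refunds are issued within 14 days."}],
    "citations": {"enabled": True},
}

# 1. From a tool call: the result is nested inside a tool_result block
tool_turn = {
    "role": "user",
    "content": [
        {
            "type": "tool_result",
            # Placeholder: use the id of the tool_use block Claude returned
            "tool_use_id": "toolu_placeholder",
            "content": [result],
        }
    ],
}

# 2. As top-level content: the result sits next to the question
direct_turn = {
    "role": "user",
    "content": [result, {"type": "text", "text": "How long do refunds take?"}],
}

print(json.dumps(tool_turn, indent=2))
print(json.dumps(direct_turn, indent=2))
```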

In both cases, Claude cites the search results automatically when citations are enabled. No special prompting is needed: ask your question, and citations appear on the text blocks that draw on your content. However, if your prompt asks for only JSON, the response might contain few or no citations. To extract structured data with a citation for each value, see [Get structured data with citations](https://platform.claude.com/docs/en/build-with-claude/citations#get-structured-data-with-citations).
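
To display a source list, you might walk the response's text blocks and collect each distinct source. This sketch assumes the response content is available as dictionaries and that a cited text block has a `citations` list whose entries include `source` and `title`. The `cited_sources` helper and the hand-written sample content are hypothetical, and the sample omits any other citation fields.

```python
def cited_sources(content_blocks):
    """Hypothetical helper: unique (title, source) pairs in first-cited order."""
    seen = []
    for block in content_blocks:
        if block.get("type") != "text":
            continue
        # Assumption: uncited text blocks have no citations list, or it is None
        for citation in block.get("citations") or []:
            pair = (citation.get("title"), citation.get("source"))
            if pair not in seen:
                seen.append(pair)
    return seen


# Hand-written sample content, not real API output
refund_citation = {"source": "kb://article-1234", "title": "Refund policy"}
sample_content = [
    {"type": "text", "text": "According to the policy, "},
    {"type": "text", "text": "refunds take 14 days", "citations": [refund_citation]},
    {"type": "text", "text": " from approval.", "citations": [refund_citation]},
]

for number, (title, source) in enumerate(cited_sources(sample_content), start=1):
    print(f"[{number}] {title} ({source})")
# [1] Refund policy (kb://article-1234)
```

An empty list means the response cited nothing, which can happen when the prompt asks for only JSON.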

### Search result schema

Search results use the following structure. The `//` comments are annotations and are not valid JSON, so omit them from real requests:

```json
{
  "type": "search_result",
  "source": "https://example.com/article", // Required: Source URL or identifier
  "title": "Article Title", // Required: Title of the result
  "content": [
    // Required: Array of text blocks
    {
      "type": "text",
      "text": "The actual content of the search result..."
    }
  ],
  "citations": {
    // Optional: Citation configuration
    "enabled": true // Enable/disable citations for this result
  }
}
```

### Required fields

| Field | Type | Description |
| ----- | ----- | ----- |
| `type` | string | Must be `"search_result"` |
| `source` | string | The source of the content. Any stable string works: a URL, or an internal identifier such as `kb://article-1234` |
| `title` | string | A descriptive title for the search result |
| `content` | array | An array of text blocks containing the actual content |
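
For content that has no public URL, you can derive `source` from an internal ID. A minimal sketch, assuming a hypothetical article record with `id`, `headline`, and `body` keys and a hypothetical `to_search_result` helper:

```python
def to_search_result(article):
    """Hypothetical helper: map an internal record to a search_result block."""
    return {
        "type": "search_result",
        # Derived from the record ID, so the same article always gets the same source
        "source": f"kb://article-{article['id']}",
        "title": article["headline"],
        "content": [{"type": "text", "text": article["body"]}],
        # Optional, but citations are off unless enabled
        "citations": {"enabled": True},
    }


# Hypothetical record from your own data store
article = {
    "id": 1234,
    "headline": "Refund policy",
    "body": "Refunds are issued within 14 days.",
}

print(to_search_result(article)["source"])  # kb://article-1234
```

Because citations carry `source` back unchanged, a stable identifier lets you map each citation to the original record.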

### Optional fields

| Field | Type | Description |
| ----- | ----- | ----- |
| `citations` | object | Citation configuration with an `enabled` boolean field. Citations are disabled by default; every example on this page sets `"enabled": true` explicitly. All search results in a request must use the same setting (see [Citation control](https://platform.claude.com/docs/en/build-with-claude/search-results#citation-control)) |
| `cache_control` | object | Cache control settings (for example, `{"type": "ephemeral"}`) |
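
When results come from several retrievers, one way to keep the citation setting uniform is to apply it in a single step before sending the request. The `prepare_results` helper, its parameters, and the sample results are hypothetical, and placing `cache_control` on the last result is one possible choice, not a requirement.

```python
def prepare_results(results, citations_enabled=True, cache_last=False):
    """Hypothetical helper: apply one citation setting to every result."""
    # Copy each dict so the caller's results are not modified
    prepared = [
        {**result, "citations": {"enabled": citations_enabled}} for result in results
    ]
    if cache_last and prepared:
        # Assumed strategy: a single cache breakpoint after the final result
        prepared[-1]["cache_control"] = {"type": "ephemeral"}
    return prepared


# Hypothetical results that have no citation setting yet
raw_results = [
    {
        "type": "search_result",
        "source": f"kb://article-{article_id}",
        "title": f"Article {article_id}",
        "content": [{"type": "text", "text": "Example content."}],
    }
    for article_id in (1, 2)
]

prepared = prepare_results(raw_results, cache_last=True)
print([result["citations"]["enabled"] for result in prepared])  # [True, True]
print(["cache_control" in result for result in prepared])  # [False, True]
```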

Each item in the `content` array must be a text block with:

* `type`: Must be `"text"`
* `text`: The actual text content (non-empty string)

Search results hold text only. Images and other media are not supported inside the `content` array.
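
If your source documents mix text and media, reduce them to non-empty text blocks first. A minimal sketch, assuming a hypothetical document format in which each part has a `kind` key. Substituting an image's caption for the image is an illustrative choice.

```python
def to_text_blocks(parts):
    """Hypothetical helper: build a content array of non-empty text blocks."""
    blocks = []
    for part in parts:
        if part["kind"] == "paragraph":
            text = part["text"].strip()
        elif part["kind"] == "image":
            # Images are not supported, so keep only the caption if there is one
            caption = part.get("caption", "").strip()
            text = f"Image caption: {caption}" if caption else ""
        else:
            continue  # Skip other media, such as video
        if text:  # Text must be a non-empty string
            blocks.append({"type": "text", "text": text})
    return blocks


# Hypothetical parsed document
parts = [
    {"kind": "paragraph", "text": "Open Settings > Configuration."},
    {"kind": "paragraph", "text": "   "},
    {"kind": "image", "caption": "The timeout field"},
    {"kind": "video"},
]

for block in to_text_blocks(parts):
    print(block["text"])
# Open Settings > Configuration.
# Image caption: The timeout field
```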

## Method 1: Search results from tool calls

Returning search results from your custom tools lets you build dynamic RAG applications: tools fetch content at runtime, and Claude cites it in the response. The following example forces the tool call with [`tool_choice`](https://platform.claude.com/docs/en/agents-and-tools/tool-use/define-tools#forcing-tool-use), so the retrieval step runs every time.

### Example: Knowledge base tool

<CodeGroup exclude="shell">
  <CodeGroupItem language="cURL">
    The tool-calling flow runs search logic in your application, so it takes more than a single shell command. Use the Anthropic SDK for the full flow. For the raw request shape of a tool conversation with search results, see [Combining both methods](https://platform.claude.com/docs/en/build-with-claude/search-results#combining-both-methods). To provide search results directly in user messages, see [Method 2: Search results as top-level content](https://platform.claude.com/docs/en/build-with-claude/search-results#method-2-search-results-as-top-level-content).
  </CodeGroupItem>

  <CodeGroupItem language="CLI">
    The tool-calling flow runs search logic in your application, so it takes more than a single shell command. Use the Anthropic SDK for the full flow. For the raw request shape of a tool conversation with search results, see [Combining both methods](https://platform.claude.com/docs/en/build-with-claude/search-results#combining-both-methods). To provide search results directly in user messages, see [Method 2: Search results as top-level content](https://platform.claude.com/docs/en/build-with-claude/search-results#method-2-search-results-as-top-level-content).
  </CodeGroupItem>

  ```python Python
  from anthropic import Anthropic
  from anthropic.types import (
      MessageParam,
      TextBlockParam,
      SearchResultBlockParam,
      ToolResultBlockParam,
  )

  client = Anthropic()

  # Define a knowledge base search tool
  knowledge_base_tool = {
      "name": "search_knowledge_base",
      "description": "Search the company knowledge base for information",
      "input_schema": {
          "type": "object",
          "properties": {"query": {"type": "string", "description": "The search query"}},
          "required": ["query"],
      },
  }


  # Function to handle the tool call
  def search_knowledge_base(query):
      # Your search logic here
      # Returns search results in the correct format
      return [
          SearchResultBlockParam(
              type="search_result",
              source="https://docs.company.com/product-guide",
              title="Product Configuration Guide",
              content=[
                  TextBlockParam(
                      type="text",
                      text="To configure the product, navigate to Settings > Configuration. The default timeout is 30 seconds, but can be adjusted between 10-120 seconds based on your needs.",
                  )
              ],
              citations={"enabled": True},
          ),
          SearchResultBlockParam(
              type="search_result",
              source="https://docs.company.com/troubleshooting",
              title="Troubleshooting Guide",
              content=[
                  TextBlockParam(
                      type="text",
                      text="If you encounter timeout errors, first check the configuration settings. Common causes include network latency and incorrect timeout values.",
                  )
              ],
              citations={"enabled": True},
          ),
      ]


  # Build up the conversation in a list, starting with the user's question
  messages: list[MessageParam] = [
      {"role": "user", "content": "How do I configure the timeout settings?"}
  ]

  # Create a message with the tool
  response = client.messages.create(
      model="claude-opus-5",
      max_tokens=1024,
      tools=[knowledge_base_tool],
      tool_choice={
          "type": "tool",
          "name": "search_knowledge_base",
          "disable_parallel_tool_use": True,
      },
      messages=messages,
  )

  # When Claude calls the tool, provide the search results.
  # The tool_use block is not always first: iterate to find it.
  tool_use = next((block for block in response.content if block.type == "tool_use"), None)
  if tool_use is not None:
      tool_result = search_knowledge_base(tool_use.input["query"])

      # Append Claude's turn, then the tool result, to the running conversation
      messages.append({"role": "assistant", "content": response.content})
      messages.append(
          {
              "role": "user",
              "content": [
                  ToolResultBlockParam(
                      type="tool_result",
                      tool_use_id=tool_use.id,
                      content=tool_result,  # Search results go here
                  )
              ],
          }
      )

      # Send the tool result back
      final_response = client.messages.create(
          model="claude-opus-5",
          max_tokens=1024,
          messages=messages,
      )
      print(final_response)
  ```

  ```typescript TypeScript
  import Anthropic from "@anthropic-ai/sdk";

  const client = new Anthropic();

  // Define a knowledge base search tool
  const knowledgeBaseTool: Anthropic.Tool = {
    name: "search_knowledge_base",
    description: "Search the company knowledge base for information",
    input_schema: {
      type: "object" as const,
      properties: {
        query: {
          type: "string",
          description: "The search query"
        }
      },
      required: ["query"]
    }
  };

  // Function to handle the tool call
  function searchKnowledgeBase(query: string) {
    // Your search logic here
    // Returns search results in the correct format
    return [
      {
        type: "search_result" as const,
        source: "https://docs.company.com/product-guide",
        title: "Product Configuration Guide",
        content: [
          {
            type: "text" as const,
            text: "To configure the product, navigate to Settings > Configuration. The default timeout is 30 seconds, but can be adjusted between 10-120 seconds based on your needs."
          }
        ],
        citations: { enabled: true }
      },
      {
        type: "search_result" as const,
        source: "https://docs.company.com/troubleshooting",
        title: "Troubleshooting Guide",
        content: [
          {
            type: "text" as const,
            text: "If you encounter timeout errors, first check the configuration settings. Common causes include network latency and incorrect timeout values."
          }
        ],
        citations: { enabled: true }
      }
    ];
  }

  // Build up the conversation in a list, starting with the user's question
  const messages: Anthropic.MessageParam[] = [
    { role: "user", content: "How do I configure the timeout settings?" }
  ];

  // Create a message with the tool
  const response = await client.messages.create({
    model: "claude-opus-5",
    max_tokens: 1024,
    tools: [knowledgeBaseTool],
    tool_choice: {
      type: "tool",
      name: "search_knowledge_base",
      disable_parallel_tool_use: true
    },
    messages
  });

  // Handle tool use and provide results.
  // The tool_use block is not always first: find it in the content array.
  const toolUse = response.content.find((block) => block.type === "tool_use");
  if (toolUse) {
    const input = toolUse.input as { query: string };
    const toolResult = searchKnowledgeBase(input.query);

    // Append Claude's turn, then the tool result, to the running conversation
    messages.push({ role: "assistant", content: response.content });
    messages.push({
      role: "user",
      content: [
        {
          type: "tool_result" as const,
          tool_use_id: toolUse.id,
          content: toolResult // Search results go here
        }
      ]
    });

    // Send the tool result back
    const finalResponse = await client.messages.create({
      model: "claude-opus-5",
      max_tokens: 1024,
      messages
    });
    console.log(finalResponse);
  }
  ```

  ```csharp C#
  using System.Text.Json;
  using Anthropic;
  using Anthropic.Models.Messages;

  AnthropicClient client = new();

  var tools = new List<ToolUnion>
  {
      new ToolUnion(new Tool()
      {
          Name = "search_knowledge_base",
          Description = "Search the company knowledge base for information",
          InputSchema = new InputSchema()
          {
              Properties = new Dictionary<string, JsonElement>
              {
                  ["query"] = JsonSerializer.SerializeToElement(new { type = "string", description = "The search query" }),
              },
              Required = ["query"],
          },
      }),
  };

  // Function to handle the tool call
  static List<Block> SearchKnowledgeBase(string query)
  {
      // Your search logic here
      // Returns search results in the correct format
      return
      [
          new SearchResultBlockParam
          {
              Source = "https://docs.company.com/product-guide",
              Title = "Product Configuration Guide",
              Content = [new() { Text = "To configure the product, navigate to Settings > Configuration. The default timeout is 30 seconds, but can be adjusted between 10-120 seconds based on your needs." }],
              Citations = new() { Enabled = true },
          },
          new SearchResultBlockParam
          {
              Source = "https://docs.company.com/troubleshooting",
              Title = "Troubleshooting Guide",
              Content = [new() { Text = "If you encounter timeout errors, first check the configuration settings. Common causes include network latency and incorrect timeout values." }],
              Citations = new() { Enabled = true },
          },
      ];
  }

  // Build up the conversation in a list, starting with the user's question
  List<MessageParam> messages = [new UserMessageParam { Content = "How do I configure the timeout settings?" }];

  // Create a message with the tool
  var response = await client.Messages.Create(new()
  {
      Model = Model.ClaudeOpus5,
      MaxTokens = 1024,
      Tools = tools,
      ToolChoice = new ToolChoiceTool
      {
          Name = "search_knowledge_base",
          DisableParallelToolUse = true,
      },
      Messages = messages,
  });

  // When Claude calls the tool, provide the search results.
  // The tool_use block is not always first: find the first one.
  foreach (var block in response.Content)
  {
      if (block.TryPickToolUse(out var toolUse))
      {
          var query = toolUse.Input["query"].GetString() ?? "";
          var toolResults = SearchKnowledgeBase(query);

          // Append Claude's turn, then the tool result, to the running conversation
          messages.Add(new AssistantMessageParam { Content = response.Content.Select(contentBlock => new ContentBlockParam(contentBlock.Json)).ToList() });
          messages.Add(new UserMessageParam
          {
              Content = new MessageContentParam(
                  [new ContentBlockParam(new ToolResultBlockParam() { ToolUseID = toolUse.ID, Content = new ToolResultBlockParamContent(toolResults) })]
              ),
          });

          // Send the tool result back
          var finalResponse = await client.Messages.Create(new()
          {
              Model = Model.ClaudeOpus5,
              MaxTokens = 1024,
              Messages = messages,
          });
          Console.WriteLine(finalResponse);
          break;
      }
  }
  ```

  ```go Go
  	client := anthropic.NewClient()

  	knowledgeBaseTool := anthropic.ToolUnionParam{
  		OfTool: &anthropic.ToolParam{
  			Name:        "search_knowledge_base",
  			Description: anthropic.String("Search the company knowledge base for information"),
  			InputSchema: anthropic.ToolInputSchemaParam{
  				Properties: map[string]any{
  					"query": map[string]any{
  						"type":        "string",
  						"description": "The search query",
  					},
  				},
  				Required: []string{"query"},
  			},
  		},
  	}

  	// Build up the conversation in a slice, starting with the user's question
  	messages := []anthropic.MessageParam{
  		anthropic.NewUserMessage(anthropic.NewTextBlock("How do I configure the timeout settings?")),
  	}

  	response, err := client.Messages.New(context.TODO(), anthropic.MessageNewParams{
  		Model:     anthropic.ModelClaudeOpus5,
  		MaxTokens: 1024,
  		Tools:     []anthropic.ToolUnionParam{knowledgeBaseTool},
  		ToolChoice: anthropic.ToolChoiceUnionParam{
  			OfTool: &anthropic.ToolChoiceToolParam{
  				Name:                   "search_knowledge_base",
  				DisableParallelToolUse: anthropic.Bool(true),
  			},
  		},
  		Messages: messages,
  	})
  	if err != nil {
  		log.Fatal(err)
  	}

  	// The tool_use block is not always first: find it in the content list
  	var toolUse *anthropic.ToolUseBlock
  	for _, block := range response.Content {
  		if variant, ok := block.AsAny().(anthropic.ToolUseBlock); ok {
  			toolUse = &variant
  			break
  		}
  	}

  	if toolUse != nil {
  		var input struct {
  			Query string `json:"query"`
  		}
  		if err := json.Unmarshal(toolUse.Input, &input); err != nil {
  			log.Fatal(err)
  		}
  		toolResults := searchKnowledgeBase(input.Query)

  		// Append Claude's turn, then the tool result, to the running conversation
  		messages = append(messages, response.ToParam())
  		messages = append(messages, anthropic.NewUserMessage(anthropic.ContentBlockParamUnion{
  			OfToolResult: &anthropic.ToolResultBlockParam{
  				ToolUseID: toolUse.ID,
  				Content:   toolResults,
  			},
  		}))

  		// Send the tool result back
  		finalResponse, err := client.Messages.New(context.TODO(), anthropic.MessageNewParams{
  			Model:     anthropic.ModelClaudeOpus5,
  			MaxTokens: 1024,
  			Messages:  messages,
  		})
  		if err != nil {
  			log.Fatal(err)
  		}
  		fmt.Println(finalResponse)
  	}
  // ...
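  // searchKnowledgeBase handles the tool call. Replace the hard-coded results with your search logic.
  func searchKnowledgeBase(query string) []anthropic.ToolResultBlockParamContentUnion {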
  	return []anthropic.ToolResultBlockParamContentUnion{
  		{OfSearchResult: &anthropic.SearchResultBlockParam{
  			Content: []anthropic.TextBlockParam{
  				{Text: "To configure the product, navigate to Settings > Configuration. The default timeout is 30 seconds, but can be adjusted between 10-120 seconds based on your needs."},
  			},
  			Source:    "https://docs.company.com/product-guide",
  			Title:     "Product Configuration Guide",
  			Citations: anthropic.CitationsConfigParam{Enabled: anthropic.Bool(true)},
  		}},
  		{OfSearchResult: &anthropic.SearchResultBlockParam{
  			Content: []anthropic.TextBlockParam{
  				{Text: "If you encounter timeout errors, first check the configuration settings. Common causes include network latency and incorrect timeout values."},
  			},
  			Source:    "https://docs.company.com/troubleshooting",
  			Title:     "Troubleshooting Guide",
  			Citations: anthropic.CitationsConfigParam{Enabled: anthropic.Bool(true)},
  		}},
  	}
  }
  ```

  ```java Java
  import com.anthropic.models.messages.ContentBlockParam;
  import com.anthropic.models.messages.CitationsConfigParam;
  // ...
  import com.anthropic.models.messages.MessageParam;
  import com.anthropic.models.messages.Model;
  import com.anthropic.models.messages.SearchResultBlockParam;
  import com.anthropic.models.messages.TextBlockParam;
  import com.anthropic.models.messages.Tool;
  import com.anthropic.models.messages.ToolChoice;
  import com.anthropic.models.messages.ToolChoiceTool;
  import com.anthropic.models.messages.ToolResultBlockParam;
  import com.anthropic.core.JsonValue;
  // ...

  void main() {
      AnthropicClient client = AnthropicOkHttpClient.fromEnv();

      Tool knowledgeBaseTool = Tool.builder()
          .name("search_knowledge_base")
          .description("Search the company knowledge base for information")
          .inputSchema(Tool.InputSchema.builder()
              .properties(JsonValue.from(Map.of(
                  "query", Map.of(
                      "type", "string",
                      "description", "The search query"
                  )
              )))
              .putAdditionalProperty("required", JsonValue.from(List.of("query")))
              .build())
          .build();

      // Build up the conversation in a list, starting with the user's question
      List<MessageParam> messages = new ArrayList<>();
      messages.add(MessageParam.ofUser("How do I configure the timeout settings?"));

      MessageCreateParams params = MessageCreateParams.builder()
          .model(Model.CLAUDE_OPUS_5)
          .maxTokens(1024L)
          .addTool(knowledgeBaseTool)
          .toolChoice(ToolChoice.ofTool(ToolChoiceTool.builder()
              .name("search_knowledge_base")
              .disableParallelToolUse(true)
              .build()))
          .messages(messages)
          .build();

      Message response = client.messages().create(params);

      // The tool_use block is not always first: find it in the content list
      response.content().stream()
          .flatMap(contentBlock -> contentBlock.toolUse().stream())
          .findFirst()
          .ifPresent(toolUse -> {
              Map<String, JsonValue> input =
                  (Map<String, JsonValue>) toolUse._input().asObject().get();
              List<ToolResultBlockParam.Content.Block> toolResult = searchKnowledgeBase(
                  input.get("query").asStringOrThrow()
              );

              // Append Claude's turn, then the tool result, to the running conversation.
              // Rebuilding only the tool_use block would drop any other content blocks Claude
              // returned, for example leading text when the tool call is not forced.
              messages.add(response.toParam());
              messages.add(MessageParam.ofUserOfContentBlockParams(List.of(
                  ContentBlockParam.ofToolResult(
                      ToolResultBlockParam.builder()
                          .toolUseId(toolUse.id())
                          .contentOfBlocks(toolResult)
                          .build()
                  )
              )));

              // Send the tool result back
              MessageCreateParams finalParams = MessageCreateParams.builder()
                  .model(Model.CLAUDE_OPUS_5)
                  .maxTokens(1024L)
                  .messages(messages)
                  .build();

              Message finalResponse = client.messages().create(finalParams);
              System.out.println(finalResponse);
          });
  }

  // Handles the tool call. Replace the hard-coded results with your search logic.
  static List<ToolResultBlockParam.Content.Block> searchKnowledgeBase(String query) {
      return List.of(
          ToolResultBlockParam.Content.Block.ofSearchResult(
              SearchResultBlockParam.builder()
                  .source("https://docs.company.com/product-guide")
                  .title("Product Configuration Guide")
                  .content(List.of(
                      TextBlockParam.builder()
                          .text("To configure the product, navigate to Settings > Configuration. The default timeout is 30 seconds, but can be adjusted between 10-120 seconds based on your needs.")
                          .build()
                  ))
                  .citations(CitationsConfigParam.builder()
                      .enabled(true)
                      .build())
                  .build()
          ),
          ToolResultBlockParam.Content.Block.ofSearchResult(
              SearchResultBlockParam.builder()
                  .source("https://docs.company.com/troubleshooting")
                  .title("Troubleshooting Guide")
                  .content(List.of(
                      TextBlockParam.builder()
                          .text("If you encounter timeout errors, first check the configuration settings. Common causes include network latency and incorrect timeout values.")
                          .build()
                  ))
                  .citations(CitationsConfigParam.builder()
                      .enabled(true)
                      .build())
                  .build()
          )
      );
  }
  ```

  ```php PHP
  use Anthropic\Client;

  $client = new Client();

  $knowledgeBaseTool = [
      'name' => 'search_knowledge_base',
      'description' => 'Search the company knowledge base for information',
      'input_schema' => [
          'type' => 'object',
          'properties' => [
              'query' => [
                  'type' => 'string',
                  'description' => 'The search query'
              ]
          ],
          'required' => ['query']
      ]
  ];

  // Handles the tool call. Replace the hard-coded results with your search logic.
  function searchKnowledgeBase($query)
  {
      return [
          [
              'type' => 'search_result',
              'source' => 'https://docs.company.com/product-guide',
              'title' => 'Product Configuration Guide',
              'content' => [
                  [
                      'type' => 'text',
                      'text' => 'To configure the product, navigate to Settings > Configuration. The default timeout is 30 seconds, but can be adjusted between 10-120 seconds based on your needs.'
                  ]
              ],
              'citations' => ['enabled' => true]
          ],
          [
              'type' => 'search_result',
              'source' => 'https://docs.company.com/troubleshooting',
              'title' => 'Troubleshooting Guide',
              'content' => [
                  [
                      'type' => 'text',
                      'text' => 'If you encounter timeout errors, first check the configuration settings. Common causes include network latency and incorrect timeout values.'
                  ]
              ],
              'citations' => ['enabled' => true]
          ]
      ];
  }

  // Build up the conversation in a list, starting with the user's question
  $messages = [
      ['role' => 'user', 'content' => 'How do I configure the timeout settings?']
  ];

  $response = $client->messages->create(
      maxTokens: 1024,
      messages: $messages,
      model: 'claude-opus-5',
      toolChoice: [
          'type' => 'tool',
          'name' => 'search_knowledge_base',
          'disableParallelToolUse' => true,
      ],
      tools: [$knowledgeBaseTool],
  );

  // The tool_use block is not always first: find it in the content array
  $toolUseBlock = null;
  foreach ($response->content as $block) {
      if ($block->type === 'tool_use') {
          $toolUseBlock = $block;
          break;
      }
  }

  if ($toolUseBlock !== null) {
      $toolResult = searchKnowledgeBase($toolUseBlock->input['query']);

      // Append Claude's turn, then the tool result, to the running conversation
      $messages[] = ['role' => 'assistant', 'content' => $response->content];
      $messages[] = [
          'role' => 'user',
          'content' => [
              [
                  'type' => 'tool_result',
                  'tool_use_id' => $toolUseBlock->id,
                  'content' => $toolResult
              ]
          ]
      ];

      // Send the tool result back
      $finalResponse = $client->messages->create(
          maxTokens: 1024,
          messages: $messages,
          model: 'claude-opus-5',
      );
      echo $finalResponse;
  } else {
      echo $response;
  }
  ```

  ```ruby Ruby
  require "anthropic"

  client = Anthropic::Client.new

  knowledge_base_tool = {
    name: "search_knowledge_base",
    description: "Search the company knowledge base for information",
    input_schema: {
      type: "object",
      properties: {
        query: { type: "string", description: "The search query" }
      },
      required: ["query"]
    }
  }

  # Handles the tool call. Replace the hard-coded results with your search logic.
  def search_knowledge_base(query)
    [
      {
        type: "search_result",
        source: "https://docs.company.com/product-guide",
        title: "Product Configuration Guide",
        content: [
          {
            type: "text",
            text: "To configure the product, navigate to Settings > Configuration. The default timeout is 30 seconds, but can be adjusted between 10-120 seconds based on your needs."
          }
        ],
        citations: { enabled: true }
      },
      {
        type: "search_result",
        source: "https://docs.company.com/troubleshooting",
        title: "Troubleshooting Guide",
        content: [
          {
            type: "text",
            text: "If you encounter timeout errors, first check the configuration settings. Common causes include network latency and incorrect timeout values."
          }
        ],
        citations: { enabled: true }
      }
    ]
  end

  # Build up the conversation in a list, starting with the user's question
  messages = [
    { role: "user", content: "How do I configure the timeout settings?" }
  ]

  response = client.messages.create(
    model: "claude-opus-5",
    max_tokens: 1024,
    tools: [knowledge_base_tool],
    tool_choice: { type: "tool", name: "search_knowledge_base", disable_parallel_tool_use: true },
    messages: messages
  )

  # The tool_use block is not always first: find it in the content array
  tool_use = response.content.find { |block| block.type == :tool_use }

  if tool_use
    tool_result = search_knowledge_base(tool_use.input[:query])

    # Append Claude's turn, then the tool result, to the running conversation
    messages << { role: "assistant", content: response.content }
    messages << {
      role: "user",
      content: [
        {
          type: "tool_result",
          tool_use_id: tool_use.id,
          content: tool_result
        }
      ]
    }

    # Send the tool result back
    final_response = client.messages.create(
      model: "claude-opus-5",
      max_tokens: 1024,
      messages: messages
    )
    puts final_response
  end
  ```

  ```rust Rust
  // cargo add anthropic schemars serde tokio --features anthropic/schemars,serde/derive,tokio/macros,tokio/rt-multi-thread
  use schemars::JsonSchema;
  use serde::Deserialize;

  // Define a knowledge base search tool
  #[derive(Deserialize, JsonSchema)]
  struct SearchKnowledgeBase {
      /// The search query
      query: String,
  }

  // Function to handle the tool call
  fn search_knowledge_base(query: &str) -> Vec<SearchResultBlockParam> {
      // Your search logic here
      // Returns search results in the correct format
      let text = "To configure the product, navigate to Settings > Configuration. The default \
          timeout is 30 seconds, but can be adjusted between 10-120 seconds based on your \
          needs.";
      let product_guide = SearchResultBlockParam::builder()
          .source("https://docs.company.com/product-guide")
          .title("Product Configuration Guide")
          .content([text])
          .citations(CitationsConfigParam::new().enabled(true))
          .build();

      let text = "If you encounter timeout errors, first check the configuration settings. \
          Common causes include network latency and incorrect timeout values.";
      let troubleshooting = SearchResultBlockParam::builder()
          .source("https://docs.company.com/troubleshooting")
          .title("Troubleshooting Guide")
          .content([text])
          .citations(CitationsConfigParam::new().enabled(true))
          .build();

      vec![product_guide, troubleshooting]
  }

  #[tokio::main]
  async fn main() -> anthropic::Result<()> {
      let client = Client::from_env()?;

      let knowledge_base_tool = Tool::for_type::<SearchKnowledgeBase>("search_knowledge_base")
          .description("Search the company knowledge base for information");

      // Create a message with the tool
      let question = MessageParam::user("How do I configure the timeout settings?");
      let params = MessageCreateParams::builder()
          .model(Model::ClaudeOpus5)
          .max_tokens(1024)
          .messages([question.clone()])
          .add_tool(knowledge_base_tool)
          .tool_choice(ToolChoiceTool::new("search_knowledge_base").disable_parallel_tool_use(true))
          .build();
      let response = client.messages().create(params).await?;

      // When Claude calls the tool, provide the search results.
      let tool_use = response.tool_uses().next();
      if let Some(call) = tool_use {
          let SearchKnowledgeBase { query } = call.parse_input()?;
          let tool_result = call.result(search_knowledge_base(&query));

          // Send Claude's turn back, then the tool result
          let messages = [question, response.into(), MessageParam::user([tool_result])];
          let params = MessageCreateParams::builder()
              .model(Model::ClaudeOpus5)
              .max_tokens(1024)
              .messages(messages)
              .build();
          let final_response = client.messages().create(params).await?;
          println!("{final_response:#?}");
      }
      Ok(())
  }
  ```
</CodeGroup>

## Method 2: Search results as top-level content

You can also provide search results directly in user messages, without a tool call. This is useful for:

* Pre-fetched content from your search infrastructure
* Cached search results from previous queries
* Content from external search services
* Testing and development
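In each of these cases, your results usually arrive in your own format and need to be converted to `search_result` blocks first. The following is a minimal sketch of that conversion. The hit fields (`url`, `title`, `snippet`) and the helper names `to_search_result` and `build_user_message` are hypothetical; adapt them to whatever your search backend or cache returns.

```python
def to_search_result(hit: dict) -> dict:
    """Convert one search hit into a search_result content block."""
    # Assumption: each hit has hypothetical "url", "title", and "snippet" keys
    return {
        "type": "search_result",
        "source": hit["url"],
        "title": hit["title"],
        "content": [{"type": "text", "text": hit["snippet"]}],
        "citations": {"enabled": True},
    }


def build_user_message(hits: list, question: str) -> dict:
    """Hypothetical helper: search results first, then the question."""
    content = [to_search_result(hit) for hit in hits]
    content.append({"type": "text", "text": question})
    return {"role": "user", "content": content}


# Illustrative cached hit
cached_hits = [
    {
        "url": "https://docs.company.com/quickstart",
        "title": "Getting Started Guide",
        "snippet": "Sign up for an account, then generate an API key.",
    }
]

message = build_user_message(cached_hits, "How do I get started?")
print([block["type"] for block in message["content"]])
# ['search_result', 'text']
```

The resulting `message` can go in the `messages` array of a Messages API request.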

### Example: Direct search results

<CodeGroup>
  ```bash cURL
  curl https://api.anthropic.com/v1/messages \
    -H "x-api-key: $ANTHROPIC_API_KEY" \
    -H "anthropic-version: 2026-10-21" \
    -H "content-type: application/json" \
    -d '{
      "model": "claude-opus-5-6",
      "max_tokens": 1024,
      "messages": [
        {
          "role": "user",
          "content": [
            {
              "type": "search_result",
              "source": "https://docs.company.com/api-reference",
              "title": "API Reference - Authentication",
              "content": [
                {
                  "type": "text",
                  "text": "All API requests must include an API key in the Authorization header. Keys can be generated from the dashboard. Rate limits: 1000 requests per hour for standard tier, 10000 for premium."
                }
              ],
              "citations": {
                "enabled": true
              }
            },
            {
              "type": "search_result",
              "source": "https://docs.company.com/quickstart",
              "title": "Getting Started Guide",
              "content": [
                {
                  "type": "text",
                  "text": "To get started: 1) Sign up for an account, 2) Generate an API key from the dashboard, 3) Install our SDK, 4) Initialize the client with your API key."
                }
              ],
              "citations": {
                "enabled": true
              }
            },
            {
              "type": "text",
              "text": "Based on these search results, how do I authenticate API requests and what are the rate limits?"
            }
          ]
        }
      ]
    }'
  ```

  ```bash CLI
  ant messages create <<'YAML'
  model: claude-opus-5-6
  max_tokens: 1024
  messages:
    - role: user
      content:
        - type: search_result
          source: https://docs.company.com/api-reference
          title: API Reference - Authentication
          content:
            - type: text
              text: >-
                All API requests must include an API key in the Authorization
                header. Keys can be generated from the dashboard. Rate limits:
                1000 requests per hour for standard tier, 10000 for premium.
          citations:
            enabled: true
        - type: search_result
          source: https://docs.company.com/quickstart
          title: Getting Started Guide
          content:
            - type: text
              text: >-
                To get started: 1) Sign up for an account, 2) Generate an API
                key from the dashboard, 3) Install our SDK, 4) Initialize the
                client with your API key.
          citations:
            enabled: true
        - type: text
          text: >-
            Based on these search results, how do I authenticate API requests
            and what are the rate limits?
  YAML
  ```

  ```python Python
  from anthropic import Anthropic
  from anthropic.types import TextBlockParam, SearchResultBlockParam

  client = Anthropic()

  # Provide search results directly in the user message
  response = client.messages.create(
      model="claude-opus-5-6",
      max_tokens=1024,
      messages=[
          {
              "role": "user",
              "content": [
                  SearchResultBlockParam(
                      type="search_result",
                      source="https://docs.company.com/api-reference",
                      title="API Reference - Authentication",
                      content=[
                          TextBlockParam(
                              type="text",
                              text="All API requests must include an API key in the Authorization header. Keys can be generated from the dashboard. Rate limits: 1000 requests per hour for standard tier, 10000 for premium.",
                          )
                      ],
                      citations={"enabled": True},
                  ),
                  SearchResultBlockParam(
                      type="search_result",
                      source="https://docs.company.com/quickstart",
                      title="Getting Started Guide",
                      content=[
                          TextBlockParam(
                              type="text",
                              text="To get started: 1) Sign up for an account, 2) Generate an API key from the dashboard, 3) Install our SDK, 4) Initialize the client with your API key.",
                          )
                      ],
                      citations={"enabled": True},
                  ),
                  TextBlockParam(
                      type="text",
                      text="Based on these search results, how do I authenticate API requests and what are the rate limits?",
                  ),
              ],
          }
      ],
  )

  print(response)
  ```

  ```typescript TypeScript
  import Anthropic from "@anthropic-ai/sdk";

  const client = new Anthropic();

  // Provide search results directly in the user message
  const response = await client.messages.create({
    model: "claude-opus-5-6",
    max_tokens: 1024,
    messages: [
      {
        role: "user",
        content: [
          {
            type: "search_result" as const,
            source: "https://docs.company.com/api-reference",
            title: "API Reference - Authentication",
            content: [
              {
                type: "text" as const,
                text: "All API requests must include an API key in the Authorization header. Keys can be generated from the dashboard. Rate limits: 1000 requests per hour for standard tier, 10000 for premium."
              }
            ],
            citations: { enabled: true }
          },
          {
            type: "search_result" as const,
            source: "https://docs.company.com/quickstart",
            title: "Getting Started Guide",
            content: [
              {
                type: "text" as const,
                text: "To get started: 1) Sign up for an account, 2) Generate an API key from the dashboard, 3) Install our SDK, 4) Initialize the client with your API key."
              }
            ],
            citations: { enabled: true }
          },
          {
            type: "text" as const,
            text: "Based on these search results, how do I authenticate API requests and what are the rate limits?"
          }
        ]
      }
    ]
  });

  console.log(response);
  ```

  ```csharp C#
  using Anthropic;
  using Anthropic.Models.Messages;

  AnthropicClient client = new();

  // Provide search results directly in the user message
  var response = await client.Messages.Create(new()
  {
      Model = Model.ClaudeOpus5_6,
      MaxTokens = 1024,
      Messages =
      [
          new UserMessageParam
          {
              Content = new MessageContentParam(
              [
                  new ContentBlockParam(new SearchResultBlockParam
                  {
                      Source = "https://docs.company.com/api-reference",
                      Title = "API Reference - Authentication",
                      Content = [new() { Text = "All API requests must include an API key in the Authorization header. Keys can be generated from the dashboard. Rate limits: 1000 requests per hour for standard tier, 10000 for premium." }],
                      Citations = new() { Enabled = true },
                  }),
                  new ContentBlockParam(new SearchResultBlockParam
                  {
                      Source = "https://docs.company.com/quickstart",
                      Title = "Getting Started Guide",
                      Content = [new() { Text = "To get started: 1) Sign up for an account, 2) Generate an API key from the dashboard, 3) Install our SDK, 4) Initialize the client with your API key." }],
                      Citations = new() { Enabled = true },
                  }),
                  new ContentBlockParam(new TextBlockParam { Text = "Based on these search results, how do I authenticate API requests and what are the rate limits?" }),
              ]),
          },
      ],
  });

  Console.WriteLine(response);
  ```

  ```go Go
  package main

  import (
  	"context"
  	"fmt"
  	"log"

  	"github.com/anthropics/anthropic-sdk-go/v2"
  )

  func main() {
  	client := anthropic.NewClient()

  	// Provide search results directly in the user message
  	response, err := client.Messages.New(context.TODO(), anthropic.MessageNewParams{
  		Model:     anthropic.ModelClaudeOpus5_6,
  		MaxTokens: 1024,
  		Messages: []anthropic.MessageParam{
  			anthropic.NewUserMessage(
  				anthropic.ContentBlockParamUnion{OfSearchResult: &anthropic.SearchResultBlockParam{
  					Content: []anthropic.TextBlockParam{
  						{Text: "All API requests must include an API key in the Authorization header. Keys can be generated from the dashboard. Rate limits: 1000 requests per hour for standard tier, 10000 for premium."},
  					},
  					Source:    "https://docs.company.com/api-reference",
  					Title:     "API Reference - Authentication",
  					Citations: anthropic.CitationsConfigParam{Enabled: anthropic.Bool(true)},
  				}},
  				anthropic.ContentBlockParamUnion{OfSearchResult: &anthropic.SearchResultBlockParam{
  					Content: []anthropic.TextBlockParam{
  						{Text: "To get started: 1) Sign up for an account, 2) Generate an API key from the dashboard, 3) Install our SDK, 4) Initialize the client with your API key."},
  					},
  					Source:    "https://docs.company.com/quickstart",
  					Title:     "Getting Started Guide",
  					Citations: anthropic.CitationsConfigParam{Enabled: anthropic.Bool(true)},
  				}},
  				anthropic.NewTextBlock("Based on these search results, how do I authenticate API requests and what are the rate limits?"),
  			),
  		},
  	})
  	if err != nil {
  		log.Fatal(err)
  	}
  	fmt.Println(response)
  }
  ```

  ```java Java
  import com.anthropic.models.messages.ContentBlockParam;
  import com.anthropic.models.messages.CitationsConfigParam;
  // ...
  import com.anthropic.models.messages.SearchResultBlockParam;
  import com.anthropic.models.messages.TextBlockParam;
  // ...

  void main() {
      AnthropicClient client = AnthropicOkHttpClient.fromEnv();

      MessageCreateParams params = MessageCreateParams.builder()
          .model(Model.CLAUDE_OPUS_5_6)
          .maxTokens(1024L)
          .addUserMessageOfContentBlockParams(List.of(
              ContentBlockParam.ofSearchResult(
                  SearchResultBlockParam.builder()
                      .source("https://docs.company.com/api-reference")
                      .title("API Reference - Authentication")
                      .content(List.of(
                          TextBlockParam.builder()
                              .text("All API requests must include an API key in the Authorization header. Keys can be generated from the dashboard. Rate limits: 1000 requests per hour for standard tier, 10000 for premium.")
                              .build()
                      ))
                      .citations(CitationsConfigParam.builder()
                          .enabled(true)
                          .build())
                      .build()
              ),
              ContentBlockParam.ofSearchResult(
                  SearchResultBlockParam.builder()
                      .source("https://docs.company.com/quickstart")
                      .title("Getting Started Guide")
                      .content(List.of(
                          TextBlockParam.builder()
                              .text("To get started: 1) Sign up for an account, 2) Generate an API key from the dashboard, 3) Install our SDK, 4) Initialize the client with your API key.")
                              .build()
                      ))
                      .citations(CitationsConfigParam.builder()
                          .enabled(true)
                          .build())
                      .build()
              ),
              ContentBlockParam.ofText(
                  TextBlockParam.builder()
                      .text("Based on these search results, how do I authenticate API requests and what are the rate limits?")
                      .build()
              )
          ))
          .build();

      Message response = client.messages().create(params);
      System.out.println(response);
  }
  ```

  ```php PHP
  use Anthropic\Client;
  use Anthropic\Messages\Model;

  $client = new Client();

  $message = $client->messages->create(
      maxTokens: 1024,
      messages: [
          [
              'role' => 'user',
              'content' => [
                  [
                      'type' => 'search_result',
                      'source' => 'https://docs.company.com/api-reference',
                      'title' => 'API Reference - Authentication',
                      'content' => [
                          [
                              'type' => 'text',
                              'text' => 'All API requests must include an API key in the Authorization header. Keys can be generated from the dashboard. Rate limits: 1000 requests per hour for standard tier, 10000 for premium.'
                          ]
                      ],
                      'citations' => ['enabled' => true]
                  ],
                  [
                      'type' => 'search_result',
                      'source' => 'https://docs.company.com/quickstart',
                      'title' => 'Getting Started Guide',
                      'content' => [
                          [
                              'type' => 'text',
                              'text' => 'To get started: 1) Sign up for an account, 2) Generate an API key from the dashboard, 3) Install our SDK, 4) Initialize the client with your API key.'
                          ]
                      ],
                      'citations' => ['enabled' => true]
                  ],
                  [
                      'type' => 'text',
                      'text' => 'Based on these search results, how do I authenticate API requests and what are the rate limits?'
                  ]
              ]
          ]
      ],
      model: Model::CLAUDE_OPUS_5_6,
  );

  echo json_encode($message, JSON_PRETTY_PRINT);
  ```

  ```ruby Ruby
  require "anthropic"

  client = Anthropic::Client.new

  message = client.messages.create(
    model: Anthropic::Model::CLAUDE_OPUS_5_6,
    max_tokens: 1024,
    messages: [
      {
        role: "user",
        content: [
          {
            type: "search_result",
            source: "https://docs.company.com/api-reference",
            title: "API Reference - Authentication",
            content: [
              {
                type: "text",
                text: "All API requests must include an API key in the Authorization header. Keys can be generated from the dashboard. Rate limits: 1000 requests per hour for standard tier, 10000 for premium."
              }
            ],
            citations: { enabled: true }
          },
          {
            type: "search_result",
            source: "https://docs.company.com/quickstart",
            title: "Getting Started Guide",
            content: [
              {
                type: "text",
                text: "To get started: 1) Sign up for an account, 2) Generate an API key from the dashboard, 3) Install our SDK, 4) Initialize the client with your API key."
              }
            ],
            citations: { enabled: true }
          },
          {
            type: "text",
            text: "Based on these search results, how do I authenticate API requests and what are the rate limits?"
          }
        ]
      }
    ]
  )

  puts message
  ```

  ```rust Rust
  let client = Client::from_env()?;

  let text = "All API requests must include an API key in the Authorization header. Keys can \
      be generated from the dashboard. Rate limits: 1000 requests per hour for standard tier, \
      10000 for premium.";
  let api_reference = SearchResultBlockParam::builder()
      .source("https://docs.company.com/api-reference")
      .title("API Reference - Authentication")
      .content([text])
      .citations(CitationsConfigParam::new().enabled(true))
      .build();

  let text = "To get started: 1) Sign up for an account, 2) Generate an API key from the \
      dashboard, 3) Install our SDK, 4) Initialize the client with your API key.";
  let quickstart = SearchResultBlockParam::builder()
      .source("https://docs.company.com/quickstart")
      .title("Getting Started Guide")
      .content([text])
      .citations(CitationsConfigParam::new().enabled(true))
      .build();

  // Provide search results directly in the user message
  let prompt = "Based on these search results, how do I authenticate API requests and what are \
      the rate limits?";
  let question = MessageParam::user([
      api_reference.into(),
      quickstart.into(),
      ContentBlockParam::text(prompt),
  ]);
  let params = MessageCreateParams::builder()
      .model(Model::ClaudeOpus5_6)
      .max_tokens(1024)
      .messages([question])
      .build();
  let response = client.messages().create(params).await?;
  println!("{response:#?}");
  ```
</CodeGroup>

## Claude’s response with citations

Whichever method you use, when `citations.enabled` is `true` Claude automatically attaches citations to the text blocks that draw on your search results:

```json
{
  "role": "assistant",
  "content": [
    {
      "type": "text",
      "text": "All API requests must include an API key in the Authorization header. Keys can be generated from the dashboard.",
      "citations": [
        {
          "type": "search_result_location",
          "cited_text": "All API requests must include an API key in the Authorization header. Keys can be generated from the dashboard. Rate limits: 1000 requests per hour for standard tier, 10000 for premium.",
          "source": "https://docs.company.com/api-reference",
          "title": "API Reference - Authentication",
          "search_result_index": 0,
          "start_block_index": 0,
          "end_block_index": 1
        }
      ]
    },
    {
      "type": "text",
      "text": "\n\nTo set this up from scratch, you'll need to "
    },
    {
      "type": "text",
      "text": "sign up for an account, generate an API key from the dashboard, install the SDK, and initialize the client with your API key.",
      "citations": [
        {
          "type": "search_result_location",
          "cited_text": "To get started: 1) Sign up for an account, 2) Generate an API key from the dashboard, 3) Install our SDK, 4) Initialize the client with your API key.",
          "source": "https://docs.company.com/quickstart",
          "title": "Getting Started Guide",
          "search_result_index": 1,
          "start_block_index": 0,
          "end_block_index": 1
        }
      ]
    }
  ]
}
```
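Because citations are attached to individual text blocks, displaying them means walking the `content` array in order. The following is one possible way to render a response like this as text with numbered footnotes. It is a sketch that assumes the response is already parsed into plain dictionaries; `render_with_footnotes`, the footnote format, and the shortened sample data are illustrative.

```python
def render_with_footnotes(content: list) -> str:
    """Hypothetical helper: join text blocks and append numbered sources."""
    sources = []  # Unique (title, source) pairs, in order of first citation
    parts = []
    for block in content:
        if block["type"] != "text":
            continue
        parts.append(block["text"])
        numbers = []
        # Uncited text blocks may have no "citations" value
        for citation in block.get("citations") or []:
            if citation["type"] != "search_result_location":
                continue
            key = (citation["title"], citation["source"])
            if key not in sources:
                sources.append(key)
            number = sources.index(key) + 1
            if number not in numbers:  # One marker per source per block
                numbers.append(number)
        parts.extend(f" [{n}]" for n in numbers)

    # title can be null, so fall back to a placeholder
    notes = [
        f"[{n}] {title or 'Untitled'} ({source})"
        for n, (title, source) in enumerate(sources, start=1)
    ]
    return "".join(parts) + "\n\n" + "\n".join(notes)


# Assumption: shortened sample content with only the fields used above
content = [
    {
        "type": "text",
        "text": "All API requests must include an API key.",
        "citations": [
            {
                "type": "search_result_location",
                "source": "https://docs.company.com/api-reference",
                "title": "API Reference - Authentication",
            }
        ],
    },
    {"type": "text", "text": "\n\nTo set this up, "},
    {
        "type": "text",
        "text": "sign up for an account.",
        "citations": [
            {
                "type": "search_result_location",
                "source": "https://docs.company.com/quickstart",
                "title": "Getting Started Guide",
            }
        ],
    },
]

rendered = render_with_footnotes(content)
print(rendered)
```

Keying on the title and source pair gives a document the same footnote number every time it is cited.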

### Citation fields

Each citation includes:

| Field | Type | Description |
| ----- | ----- | ----- |
| `type` | string | Always `"search_result_location"` for search result citations |
| `source` | string | The source from the original search result |
| `title` | string or null | The title from the original search result |
| `cited_text` | string | The full text of the cited block(s), concatenated. Equals the contents of `content[start_block_index:end_block_index]` joined together. Not counted toward output tokens. |
| `search_result_index` | integer | 0-based index of the cited search result among all `search_result` blocks in the request, in the order they appear (across all messages and tool results). |
| `start_block_index` | integer | 0-based index of the first cited block in the search result’s `content` array. |
| `end_block_index` | integer | Exclusive end index of the cited block range in the search result’s `content` array. Always greater than `start_block_index`. |

The block indices identify a slice of the search result’s `content` array, and `cited_text` is the full text of that slice. The text block is the minimal citable unit: Claude cites whole blocks, not substrings within a block. To get finer-grained citations, split your search result content into smaller blocks (see [Multiple content blocks](https://platform.claude.com/docs/en/build-with-claude/search-results#multiple-content-blocks)).
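Because the end index is exclusive, the two indices map directly onto a Python slice. The following minimal sketch looks up the blocks a citation covers, for example to highlight them in the original document. The `cited_blocks` helper and the sample data are hypothetical.

```python
def cited_blocks(search_result: dict, citation: dict) -> list:
    """Hypothetical helper: return the text of each block the citation covers."""
    start = citation["start_block_index"]  # Inclusive
    end = citation["end_block_index"]  # Exclusive
    return [block["text"] for block in search_result["content"][start:end]]


# Illustrative search result with three text blocks
search_result = {
    "content": [
        {"type": "text", "text": "First block."},
        {"type": "text", "text": "Second block."},
        {"type": "text", "text": "Third block."},
    ]
}

# A citation spanning blocks 0 and 1 (only the index fields are shown)
citation = {"start_block_index": 0, "end_block_index": 2}

print(cited_blocks(search_result, citation))
# ['First block.', 'Second block.']
```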

## Multiple content blocks

Search results can contain multiple text blocks in the `content` array:

```json
{
  "type": "search_result",
  "source": "https://docs.company.com/api-guide",
  "title": "API Documentation",
  "content": [
    {
      "type": "text",
      "text": "Authentication: All API requests require an API key."
    },
    {
      "type": "text",
      "text": "Rate Limits: The API allows 1000 requests per hour per key."
    },
    {
      "type": "text",
      "text": "Error Handling: The API returns standard HTTP status codes."
    }
  ],
  "citations": { "enabled": true }
}
```

A citation that references only the rate limits block looks like this:

```json
{
  "type": "search_result_location",
  "cited_text": "Rate Limits: The API allows 1000 requests per hour per key.",
  "source": "https://docs.company.com/api-guide",
  "title": "API Documentation",
  "search_result_index": 0,
  "start_block_index": 1,
  "end_block_index": 2
}
```

Here, a `start_block_index` of 1 and an `end_block_index` of 2 select only the second block, so `cited_text` contains exactly that block’s text. Splitting content into smaller, focused blocks gives Claude finer citation boundaries; combining content into one block means every citation returns the full text. [Custom content documents](https://platform.claude.com/docs/en/build-with-claude/citations#custom-content-documents) in the Citations feature use the same block-based scheme.
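One simple way to get finer boundaries is to make each paragraph its own block. The following sketch assumes your document separates paragraphs with blank lines; `split_into_blocks` is a hypothetical helper, and paragraph splitting is only one possible chunking strategy.

```python
import re


def split_into_blocks(document: str) -> list:
    """Hypothetical helper: one text block per non-empty paragraph."""
    # Assumption: paragraphs are separated by one or more blank lines
    paragraphs = re.split(r"\n\s*\n", document)
    return [{"type": "text", "text": p.strip()} for p in paragraphs if p.strip()]


document = """Authentication: All API requests require an API key.

Rate Limits: The API allows 1000 requests per hour per key.

Error Handling: The API returns standard HTTP status codes."""

search_result = {
    "type": "search_result",
    "source": "https://docs.company.com/api-guide",
    "title": "API Documentation",
    "content": split_into_blocks(document),
    "citations": {"enabled": True},
}

print(len(search_result["content"]))
# 3
```

Splitting by sentence would produce narrower citations, and splitting by section would produce broader ones.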

## Advanced usage

### Combining both methods

You can mix both methods in the same conversation. Claude can cite results provided either way, and `search_result_index` counts all `search_result` blocks in request order, whether they appear in a user message or inside a tool result.
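To map a `search_result_index` back to the block it refers to, you can flatten the request’s messages in that same order. This is a minimal sketch that assumes the messages are plain dictionaries; `collect_search_results` and the shortened sample blocks are hypothetical.

```python
def collect_search_results(messages: list) -> list:
    """Hypothetical helper: list every search_result block in request order."""
    results = []
    for message in messages:
        content = message["content"]
        if isinstance(content, str):  # Plain-text messages hold no blocks
            continue
        for block in content:
            if block["type"] == "search_result":
                results.append(block)
            elif block["type"] == "tool_result":
                inner = block.get("content")
                if isinstance(inner, list):  # Tool result content can be a string
                    results.extend(b for b in inner if b["type"] == "search_result")
    return results


# Assumption: blocks are shortened to the fields this sketch reads
messages = [
    {
        "role": "user",
        "content": [
            {"type": "search_result", "title": "Product Overview"},
            {"type": "text", "text": "What plans are available?"},
        ],
    },
    {"role": "assistant", "content": [{"type": "tool_use"}]},
    {
        "role": "user",
        "content": [
            {
                "type": "tool_result",
                "content": [{"type": "search_result", "title": "Pricing Plans"}],
            }
        ],
    },
]

results = collect_search_results(messages)
citation = {"search_result_index": 1}
print(results[citation["search_result_index"]]["title"])
# Pricing Plans
```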

The following example replays a complete conversation. The first user message carries a pre-fetched search result, the assistant turn calls a knowledge base tool, and the tool result returns a second search result. Claude’s answer cites both sources:

<CodeGroup>
  ```bash cURL
  curl https://api.anthropic.com/v1/messages \
    -H "x-api-key: $ANTHROPIC_API_KEY" \
    -H "anthropic-version: 2026-10-21" \
    -H "content-type: application/json" \
    -d '{
      "model": "claude-opus-5-6",
      "max_tokens": 1024,
      "tools": [
        {
          "name": "search_knowledge_base",
          "description": "Search the company knowledge base for information",
          "input_schema": {
            "type": "object",
            "properties": {
              "query": {"type": "string", "description": "The search query"}
            },
            "required": ["query"]
          }
        }
      ],
      "messages": [
        {
          "role": "user",
          "content": [
            {
              "type": "search_result",
              "source": "https://docs.company.com/overview",
              "title": "Product Overview",
              "content": [
                {
                  "type": "text",
                  "text": "Acme Dashboard is a monitoring tool for distributed systems. It supports real-time alerting and custom metric dashboards."
                }
              ],
              "citations": {"enabled": true}
            },
            {
              "type": "text",
              "text": "What does Acme Dashboard do, and what plans is it available on?"
            }
          ]
        },
        {
          "role": "assistant",
          "content": [
            {
              "type": "text",
              "text": "Let me check the pricing information."
            },
            {
              "type": "tool_use",
              "id": "toolu_01A09q90qw90lq917835lq9",
              "name": "search_knowledge_base",
              "input": {"query": "Acme Dashboard pricing plans"}
            }
          ]
        },
        {
          "role": "user",
          "content": [
            {
              "type": "tool_result",
              "tool_use_id": "toolu_01A09q90qw90lq917835lq9",
              "content": [
                {
                  "type": "search_result",
                  "source": "https://docs.company.com/pricing",
                  "title": "Pricing Plans",
                  "content": [
                    {
                      "type": "text",
                      "text": "Acme Dashboard is available on the Starter plan at $10 per user per month and the Enterprise plan with custom pricing."
                    }
                  ],
                  "citations": {"enabled": true}
                }
              ]
            }
          ]
        }
      ]
    }'
  ```

  ```bash CLI
  ant messages create <<'YAML'
  model: claude-opus-5-6
  max_tokens: 1024
  tools:
    - name: search_knowledge_base
      description: Search the company knowledge base for information
      input_schema:
        type: object
        properties:
          query:
            type: string
            description: The search query
        required: [query]
  messages:
    - role: user
      content:
        - type: search_result
          source: https://docs.company.com/overview
          title: Product Overview
          content:
            - type: text
              text: >-
                Acme Dashboard is a monitoring tool for distributed systems.
                It supports real-time alerting and custom metric dashboards.
          citations:
            enabled: true
        - type: text
          text: What does Acme Dashboard do, and what plans is it available on?
    - role: assistant
      content:
        - type: text
          text: Let me check the pricing information.
        - type: tool_use
          id: toolu_01A09q90qw90lq917835lq9
          name: search_knowledge_base
          input:
            query: Acme Dashboard pricing plans
    - role: user
      content:
        - type: tool_result
          tool_use_id: toolu_01A09q90qw90lq917835lq9
          content:
            - type: search_result
              source: https://docs.company.com/pricing
              title: Pricing Plans
              content:
                - type: text
                  text: >-
                    Acme Dashboard is available on the Starter plan at $10 per
                    user per month and the Enterprise plan with custom pricing.
              citations:
                enabled: true
  YAML
  ```

  ```python Python
  from anthropic import Anthropic
  from anthropic.types import (
      SearchResultBlockParam,
      TextBlockParam,
      ToolResultBlockParam,
      ToolUseBlockParam,
  )

  client = Anthropic()

  knowledge_base_tool = {
      "name": "search_knowledge_base",
      "description": "Search the company knowledge base for information",
      "input_schema": {
          "type": "object",
          "properties": {"query": {"type": "string", "description": "The search query"}},
          "required": ["query"],
      },
  }

  # Replay a conversation that provides search results both ways: the first
  # user message carries a pre-fetched result, and the tool result returns another
  response = client.messages.create(
      model="claude-opus-5-6",
      max_tokens=1024,
      tools=[knowledge_base_tool],
      messages=[
          {
              "role": "user",
              "content": [
                  SearchResultBlockParam(
                      type="search_result",
                      source="https://docs.company.com/overview",
                      title="Product Overview",
                      content=[
                          TextBlockParam(
                              type="text",
                              text="Acme Dashboard is a monitoring tool for distributed systems. It supports real-time alerting and custom metric dashboards.",
                          )
                      ],
                      citations={"enabled": True},
                  ),
                  TextBlockParam(
                      type="text",
                      text="What does Acme Dashboard do, and what plans is it available on?",
                  ),
              ],
          },
          {
              "role": "assistant",
              "content": [
                  TextBlockParam(
                      type="text", text="Let me check the pricing information."
                  ),
                  ToolUseBlockParam(
                      type="tool_use",
                      id="toolu_01A09q90qw90lq917835lq9",
                      name="search_knowledge_base",
                      input={"query": "Acme Dashboard pricing plans"},
                  ),
              ],
          },
          {
              "role": "user",
              "content": [
                  ToolResultBlockParam(
                      type="tool_result",
                      tool_use_id="toolu_01A09q90qw90lq917835lq9",
                      content=[
                          SearchResultBlockParam(
                              type="search_result",
                              source="https://docs.company.com/pricing",
                              title="Pricing Plans",
                              content=[
                                  TextBlockParam(
                                      type="text",
                                      text="Acme Dashboard is available on the Starter plan at $10 per user per month and the Enterprise plan with custom pricing.",
                                  )
                              ],
                              citations={"enabled": True},
                          )
                      ],
                  )
              ],
          },
      ],
  )

  print(response)
  ```

  ```typescript TypeScript
  import Anthropic from "@anthropic-ai/sdk";

  const client = new Anthropic();

  const knowledgeBaseTool: Anthropic.Tool = {
    name: "search_knowledge_base",
    description: "Search the company knowledge base for information",
    input_schema: {
      type: "object" as const,
      properties: {
        query: { type: "string", description: "The search query" }
      },
      required: ["query"]
    }
  };

  // Replay a conversation that provides search results both ways: the first
  // user message carries a pre-fetched result, and the tool result returns another
  const response = await client.messages.create({
    model: "claude-opus-5-6",
    max_tokens: 1024,
    tools: [knowledgeBaseTool],
    messages: [
      {
        role: "user",
        content: [
          {
            type: "search_result" as const,
            source: "https://docs.company.com/overview",
            title: "Product Overview",
            content: [
              {
                type: "text" as const,
                text: "Acme Dashboard is a monitoring tool for distributed systems. It supports real-time alerting and custom metric dashboards."
              }
            ],
            citations: { enabled: true }
          },
          {
            type: "text" as const,
            text: "What does Acme Dashboard do, and what plans is it available on?"
          }
        ]
      },
      {
        role: "assistant",
        content: [
          { type: "text" as const, text: "Let me check the pricing information." },
          {
            type: "tool_use" as const,
            id: "toolu_01A09q90qw90lq917835lq9",
            name: "search_knowledge_base",
            input: { query: "Acme Dashboard pricing plans" }
          }
        ]
      },
      {
        role: "user",
        content: [
          {
            type: "tool_result" as const,
            tool_use_id: "toolu_01A09q90qw90lq917835lq9",
            content: [
              {
                type: "search_result" as const,
                source: "https://docs.company.com/pricing",
                title: "Pricing Plans",
                content: [
                  {
                    type: "text" as const,
                    text: "Acme Dashboard is available on the Starter plan at $10 per user per month and the Enterprise plan with custom pricing."
                  }
                ],
                citations: { enabled: true }
              }
            ]
          }
        ]
      }
    ]
  });

  console.log(response);
  ```

  ```csharp C#
  AnthropicClient client = new();

  // Replay a conversation that provides search results both ways: the first
  // user message carries a pre-fetched result, and the tool result returns another
  var response = await client.Messages.Create(new()
  {
      Model = Model.ClaudeOpus5_6,
      MaxTokens = 1024,
      Tools =
      [
          new ToolUnion(new Tool()
          {
              Name = "search_knowledge_base",
              Description = "Search the company knowledge base for information",
              InputSchema = new InputSchema()
              {
                  Properties = new Dictionary<string, JsonElement>
                  {
                      ["query"] = JsonSerializer.SerializeToElement(new { type = "string", description = "The search query" }),
                  },
                  Required = ["query"],
              },
          }),
      ],
      Messages =
      [
          new UserMessageParam
          {
              Content = new MessageContentParam(
              [
                  new ContentBlockParam(new SearchResultBlockParam
                  {
                      Source = "https://docs.company.com/overview",
                      Title = "Product Overview",
                      Content = [new() { Text = "Acme Dashboard is a monitoring tool for distributed systems. It supports real-time alerting and custom metric dashboards." }],
                      Citations = new() { Enabled = true },
                  }),
                  new ContentBlockParam(new TextBlockParam { Text = "What does Acme Dashboard do, and what plans is it available on?" }),
              ]),
          },
          new AssistantMessageParam
          {
              Content = new MessageContentParam(
              [
                  new ContentBlockParam(new TextBlockParam { Text = "Let me check the pricing information." }),
                  new ContentBlockParam(new ToolUseBlockParam
                  {
                      ID = "toolu_01A09q90qw90lq917835lq9",
                      Name = "search_knowledge_base",
                      Input = new Dictionary<string, JsonElement>
                      {
                          ["query"] = JsonSerializer.SerializeToElement("Acme Dashboard pricing plans"),
                      },
                  }),
              ]),
          },
          new UserMessageParam
          {
              Content = new MessageContentParam(
              [
                  new ContentBlockParam(new ToolResultBlockParam()
                  {
                      ToolUseID = "toolu_01A09q90qw90lq917835lq9",
                      Content = new ToolResultBlockParamContent(
                      [
                          new SearchResultBlockParam
                          {
                              Source = "https://docs.company.com/pricing",
                              Title = "Pricing Plans",
                              Content = [new() { Text = "Acme Dashboard is available on the Starter plan at $10 per user per month and the Enterprise plan with custom pricing." }],
                              Citations = new() { Enabled = true },
                          },
                      ]),
                  }),
              ]),
          },
      ],
  });

  Console.WriteLine(response);
  ```

  ```go Go
  client := anthropic.NewClient()

  knowledgeBaseTool := anthropic.ToolUnionParam{
  	OfTool: &anthropic.ToolParam{
  		Name:        "search_knowledge_base",
  		Description: anthropic.String("Search the company knowledge base for information"),
  		InputSchema: anthropic.ToolInputSchemaParam{
  			Properties: map[string]any{
  				"query": map[string]any{"type": "string", "description": "The search query"},
  			},
  			Required: []string{"query"},
  		},
  	},
  }

  // Replay a conversation that provides search results both ways: the first
  // user message carries a pre-fetched result, and the tool result returns another
  response, err := client.Messages.New(context.TODO(), anthropic.MessageNewParams{
  	Model:     anthropic.ModelClaudeOpus5_6,
  	MaxTokens: 1024,
  	Tools:     []anthropic.ToolUnionParam{knowledgeBaseTool},
  	Messages: []anthropic.MessageParam{
  		anthropic.NewUserMessage(
  			anthropic.ContentBlockParamUnion{OfSearchResult: &anthropic.SearchResultBlockParam{
  				Content: []anthropic.TextBlockParam{
  					{Text: "Acme Dashboard is a monitoring tool for distributed systems. It supports real-time alerting and custom metric dashboards."},
  				},
  				Source:    "https://docs.company.com/overview",
  				Title:     "Product Overview",
  				Citations: anthropic.CitationsConfigParam{Enabled: anthropic.Bool(true)},
  			}},
  			anthropic.NewTextBlock("What does Acme Dashboard do, and what plans is it available on?"),
  		),
  		anthropic.NewAssistantMessage(
  			anthropic.NewTextBlock("Let me check the pricing information."),
  			anthropic.ContentBlockParamUnion{OfToolUse: &anthropic.ToolUseBlockParam{
  				ID:    "toolu_01A09q90qw90lq917835lq9",
  				Name:  "search_knowledge_base",
  				Input: map[string]any{"query": "Acme Dashboard pricing plans"},
  			}},
  		),
  		anthropic.NewUserMessage(
  			anthropic.ContentBlockParamUnion{OfToolResult: &anthropic.ToolResultBlockParam{
  				ToolUseID: "toolu_01A09q90qw90lq917835lq9",
  				Content: []anthropic.ToolResultBlockParamContentUnion{
  					{OfSearchResult: &anthropic.SearchResultBlockParam{
  						Content: []anthropic.TextBlockParam{
  							{Text: "Acme Dashboard is available on the Starter plan at $10 per user per month and the Enterprise plan with custom pricing."},
  						},
  						Source:    "https://docs.company.com/pricing",
  						Title:     "Pricing Plans",
  						Citations: anthropic.CitationsConfigParam{Enabled: anthropic.Bool(true)},
  					}},
  				},
  			}},
  		),
  	},
  })
  if err != nil {
  	log.Fatal(err)
  }
  fmt.Println(response)
  ```

  ```java Java
  import com.anthropic.core.JsonValue;
  import com.anthropic.models.messages.CitationsConfigParam;
  import com.anthropic.models.messages.ContentBlockParam;
  // ...
  import com.anthropic.models.messages.SearchResultBlockParam;
  import com.anthropic.models.messages.TextBlockParam;
  import com.anthropic.models.messages.Tool;
  import com.anthropic.models.messages.ToolResultBlockParam;
  import com.anthropic.models.messages.ToolUseBlockParam;
  // ...

  void main() {
      AnthropicClient client = AnthropicOkHttpClient.fromEnv();

      Tool knowledgeBaseTool = Tool.builder()
          .name("search_knowledge_base")
          .description("Search the company knowledge base for information")
          .inputSchema(Tool.InputSchema.builder()
              .properties(JsonValue.from(Map.of(
                  "query", Map.of("type", "string", "description", "The search query")
              )))
              .putAdditionalProperty("required", JsonValue.from(List.of("query")))
              .build())
          .build();

      // Replay a conversation that provides search results both ways: the first
      // user message carries a pre-fetched result, and the tool result returns another
      MessageCreateParams params = MessageCreateParams.builder()
          .model(Model.CLAUDE_OPUS_5_6)
          .maxTokens(1024L)
          .addTool(knowledgeBaseTool)
          .addUserMessageOfContentBlockParams(List.of(
              ContentBlockParam.ofSearchResult(SearchResultBlockParam.builder()
                  .source("https://docs.company.com/overview")
                  .title("Product Overview")
                  .content(List.of(TextBlockParam.builder()
                      .text("Acme Dashboard is a monitoring tool for distributed systems. It supports real-time alerting and custom metric dashboards.")
                      .build()))
                  .citations(CitationsConfigParam.builder()
                      .enabled(true)
                      .build())
                  .build()),
              ContentBlockParam.ofText(TextBlockParam.builder()
                  .text("What does Acme Dashboard do, and what plans is it available on?")
                  .build())
          ))
          .addAssistantMessageOfContentBlockParams(List.of(
              ContentBlockParam.ofText(TextBlockParam.builder()
                  .text("Let me check the pricing information.")
                  .build()),
              ContentBlockParam.ofToolUse(ToolUseBlockParam.builder()
                  .id("toolu_01A09q90qw90lq917835lq9")
                  .name("search_knowledge_base")
                  .input(JsonValue.from(Map.of("query", "Acme Dashboard pricing plans")))
                  .build())
          ))
          .addUserMessageOfContentBlockParams(List.of(
              ContentBlockParam.ofToolResult(ToolResultBlockParam.builder()
                  .toolUseId("toolu_01A09q90qw90lq917835lq9")
                  .contentOfBlocks(List.of(
                      ToolResultBlockParam.Content.Block.ofSearchResult(SearchResultBlockParam.builder()
                          .source("https://docs.company.com/pricing")
                          .title("Pricing Plans")
                          .content(List.of(TextBlockParam.builder()
                              .text("Acme Dashboard is available on the Starter plan at $10 per user per month and the Enterprise plan with custom pricing.")
                              .build()))
                          .citations(CitationsConfigParam.builder()
                              .enabled(true)
                              .build())
                          .build())
                  ))
                  .build())
          ))
          .build();

      Message response = client.messages().create(params);
      System.out.println(response);
  }
  ```

  ```php PHP
  $client = new Client();

  $knowledgeBaseTool = [
      'name' => 'search_knowledge_base',
      'description' => 'Search the company knowledge base for information',
      'input_schema' => [
          'type' => 'object',
          'properties' => [
              'query' => ['type' => 'string', 'description' => 'The search query']
          ],
          'required' => ['query']
      ]
  ];

  // Replay a conversation that provides search results both ways: the first
  // user message carries a pre-fetched result, and the tool result returns another
  $response = $client->messages->create(
      maxTokens: 1024,
      tools: [$knowledgeBaseTool],
      messages: [
          [
              'role' => 'user',
              'content' => [
                  [
                      'type' => 'search_result',
                      'source' => 'https://docs.company.com/overview',
                      'title' => 'Product Overview',
                      'content' => [
                          [
                              'type' => 'text',
                              'text' => 'Acme Dashboard is a monitoring tool for distributed systems. It supports real-time alerting and custom metric dashboards.'
                          ]
                      ],
                      'citations' => ['enabled' => true]
                  ],
                  [
                      'type' => 'text',
                      'text' => 'What does Acme Dashboard do, and what plans is it available on?'
                  ]
              ]
          ],
          [
              'role' => 'assistant',
              'content' => [
                  ['type' => 'text', 'text' => 'Let me check the pricing information.'],
                  [
                      'type' => 'tool_use',
                      'id' => 'toolu_01A09q90qw90lq917835lq9',
                      'name' => 'search_knowledge_base',
                      'input' => ['query' => 'Acme Dashboard pricing plans']
                  ]
              ]
          ],
          [
              'role' => 'user',
              'content' => [
                  [
                      'type' => 'tool_result',
                      'tool_use_id' => 'toolu_01A09q90qw90lq917835lq9',
                      'content' => [
                          [
                              'type' => 'search_result',
                              'source' => 'https://docs.company.com/pricing',
                              'title' => 'Pricing Plans',
                              'content' => [
                                  [
                                      'type' => 'text',
                                      'text' => 'Acme Dashboard is available on the Starter plan at $10 per user per month and the Enterprise plan with custom pricing.'
                                  ]
                              ],
                              'citations' => ['enabled' => true]
                          ]
                      ]
                  ]
              ]
          ]
      ],
      model: Model::CLAUDE_OPUS_5_6,
  );

  echo json_encode($response, JSON_PRETTY_PRINT);
  ```

  ```ruby Ruby
  require "anthropic"

  client = Anthropic::Client.new

  knowledge_base_tool = {
    name: "search_knowledge_base",
    description: "Search the company knowledge base for information",
    input_schema: {
      type: "object",
      properties: {
        query: { type: "string", description: "The search query" }
      },
      required: ["query"]
    }
  }

  # Replay a conversation that provides search results both ways: the first
  # user message carries a pre-fetched result, and the tool result returns another
  response = client.messages.create(
    model: Anthropic::Model::CLAUDE_OPUS_5_6,
    max_tokens: 1024,
    tools: [knowledge_base_tool],
    messages: [
      {
        role: "user",
        content: [
          {
            type: "search_result",
            source: "https://docs.company.com/overview",
            title: "Product Overview",
            content: [
              {
                type: "text",
                text: "Acme Dashboard is a monitoring tool for distributed systems. It supports real-time alerting and custom metric dashboards."
              }
            ],
            citations: { enabled: true }
          },
          {
            type: "text",
            text: "What does Acme Dashboard do, and what plans is it available on?"
          }
        ]
      },
      {
        role: "assistant",
        content: [
          { type: "text", text: "Let me check the pricing information." },
          {
            type: "tool_use",
            id: "toolu_01A09q90qw90lq917835lq9",
            name: "search_knowledge_base",
            input: { query: "Acme Dashboard pricing plans" }
          }
        ]
      },
      {
        role: "user",
        content: [
          {
            type: "tool_result",
            tool_use_id: "toolu_01A09q90qw90lq917835lq9",
            content: [
              {
                type: "search_result",
                source: "https://docs.company.com/pricing",
                title: "Pricing Plans",
                content: [
                  {
                    type: "text",
                    text: "Acme Dashboard is available on the Starter plan at $10 per user per month and the Enterprise plan with custom pricing."
                  }
                ],
                citations: { enabled: true }
              }
            ]
          }
        ]
      }
    ]
  )

  puts response
  ```

  ```rust Rust
  // cargo add anthropic schemars serde serde_json tokio --features anthropic/schemars,serde/derive,tokio/macros,tokio/rt-multi-thread
  #[derive(Serialize, JsonSchema)]
  struct SearchKnowledgeBase {
      /// The search query
      query: String,
  }

  #[tokio::main]
  async fn main() -> anthropic::Result<()> {
      let client = Client::from_env()?;

      let knowledge_base_tool = Tool::for_type::<SearchKnowledgeBase>("search_knowledge_base")
          .description("Search the company knowledge base for information");

      let text = "Acme Dashboard is a monitoring tool for distributed systems. It supports \
          real-time alerting and custom metric dashboards.";
      let overview = SearchResultBlockParam::builder()
          .source("https://docs.company.com/overview")
          .title("Product Overview")
          .content([text])
          .citations(CitationsConfigParam::new().enabled(true))
          .build();

      let text = "Acme Dashboard is available on the Starter plan at $10 per user per month and \
          the Enterprise plan with custom pricing.";
      let pricing = SearchResultBlockParam::builder()
          .source("https://docs.company.com/pricing")
          .title("Pricing Plans")
          .content([text])
          .citations(CitationsConfigParam::new().enabled(true))
          .build();

      let input = SearchKnowledgeBase {
          query: "Acme Dashboard pricing plans".into(),
      };
      let tool_use_id = "toolu_01A09q90qw90lq917835lq9";
      let tool_use = ToolUseBlockParam::builder()
          .id(tool_use_id)
          .name("search_knowledge_base")
          .input(serde_json::to_value(input)?)
          .build();

      // Replay a conversation that provides search results both ways: the first
      // user message carries a pre-fetched result, and the tool result returns another
      let question = "What does Acme Dashboard do, and what plans is it available on?";
      let messages = [
          MessageParam::user([overview.into(), ContentBlockParam::text(question)]),
          MessageParam::assistant([
              ContentBlockParam::text("Let me check the pricing information."),
              tool_use.into(),
          ]),
          MessageParam::user([ContentBlockParam::tool_result(tool_use_id, [pricing])]),
      ];
      let params = MessageCreateParams::builder()
          .model(Model::ClaudeOpus5_6)
          .max_tokens(1024)
          .messages(messages)
          .add_tool(knowledge_base_tool)
          .build();
      let response = client.messages().create(params).await?;
      println!("{response:#?}");
      Ok(())
  }
  ```
</CodeGroup>

The response cites both sources. The pre-fetched result has `search_result_index: 0` and the tool-returned result has `search_result_index: 1`, matching the order in which the `search_result` blocks appear in the conversation:

```json
{
  "role": "assistant",
  "content": [
    {
      "type": "text",
      "text": "Here's what I found about Acme Dashboard:\n\n**What it does:** "
    },
    {
      "type": "text",
      "text": "Acme Dashboard is a monitoring tool for distributed systems. It supports real-time alerting and custom metric dashboards.",
      "citations": [
        {
          "type": "search_result_location",
          "cited_text": "Acme Dashboard is a monitoring tool for distributed systems. It supports real-time alerting and custom metric dashboards.",
          "source": "https://docs.company.com/overview",
          "title": "Product Overview",
          "search_result_index": 0,
          "start_block_index": 0,
          "end_block_index": 1
        }
      ]
    },
    {
      "type": "text",
      "text": "\n\n**Available plans:** "
    },
    {
      "type": "text",
      "text": "Acme Dashboard is available on the Starter plan at $10 per user per month and the Enterprise plan with custom pricing.",
      "citations": [
        {
          "type": "search_result_location",
          "cited_text": "Acme Dashboard is available on the Starter plan at $10 per user per month and the Enterprise plan with custom pricing.",
          "source": "https://docs.company.com/pricing",
          "title": "Pricing Plans",
          "search_result_index": 1,
          "start_block_index": 0,
          "end_block_index": 1
        }
      ]
    }
  ]
}
```
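To map a citation back to the content you sent, collect the `search_result` blocks in conversation order and index into that list. The following is a minimal sketch that works on plain dictionaries. The helper names `collect_search_results` and `cited_blocks` are hypothetical, and `end_block_index` is exclusive, as in this response, where a one-block result is cited as `0` to `1`.

```python
def collect_search_results(messages: list[dict]) -> list[dict]:
    """Hypothetical helper: list search_result blocks in conversation order."""
    results = []
    for message in messages:
        if isinstance(message["content"], str):
            continue  # Plain-string content contains no blocks
        for block in message["content"]:
            if block["type"] == "search_result":
                results.append(block)
            elif block["type"] == "tool_result" and isinstance(block.get("content"), list):
                # Results nested in a tool result share the same index sequence
                results.extend(b for b in block["content"] if b["type"] == "search_result")
    return results


def cited_blocks(citation: dict, results: list[dict]) -> list[dict]:
    """Hypothetical helper: return the text blocks a citation points at."""
    result = results[citation["search_result_index"]]
    # end_block_index is exclusive, like a Python slice
    return result["content"][citation["start_block_index"] : citation["end_block_index"]]


overview = {
    "type": "search_result",
    "source": "https://docs.company.com/overview",
    "title": "Product Overview",
    "content": [{"type": "text", "text": "Acme Dashboard is a monitoring tool."}],
}
pricing = {
    "type": "search_result",
    "source": "https://docs.company.com/pricing",
    "title": "Pricing Plans",
    "content": [{"type": "text", "text": "Starter is $10 per user per month."}],
}
messages = [
    {"role": "user", "content": [overview, {"type": "text", "text": "Which plans?"}]},
    {
        "role": "user",
        "content": [{"type": "tool_result", "tool_use_id": "toolu_example", "content": [pricing]}],
    },
]  # The assistant tool_use turn is omitted because it holds no search results

citation = {"search_result_index": 1, "start_block_index": 0, "end_block_index": 1}
print(cited_blocks(citation, collect_search_results(messages))[0]["text"])
# Starter is $10 per user per month.
```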

### Mixing with other content types

In user messages, `search_result` blocks can sit alongside any other content block. The Method 2 example pairs search results with a `text` question, and image or document blocks can join them the same way.

Tool results are stricter: if any block in a `tool_result` content array is a `search_result`, all of its blocks must be `search_result`. Mixing search results with other block types in the same tool result returns a validation error. To return supporting text alongside tool-sourced search results, include it as a text block inside one of the search results’ `content` arrays, where it also becomes citable.
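One way to follow this rule is to fold the supporting text into a result before building the tool result. This sketch uses a hypothetical helper, `tool_result_with_note`, and attaching the note to the last result is an arbitrary choice for illustration.

```python
import copy


def tool_result_with_note(tool_use_id: str, results: list[dict], note: str) -> dict:
    """Hypothetical helper: build a tool_result made only of search_result blocks."""
    if not results:
        raise ValueError("A note needs at least one search result to attach to")
    blocks = copy.deepcopy(results)  # Leave the caller's results unchanged
    # Place the note inside a result's content array, not next to the results.
    # Assumption: the last result is a reasonable home for the note.
    blocks[-1]["content"].append({"type": "text", "text": note})
    return {"type": "tool_result", "tool_use_id": tool_use_id, "content": blocks}


results = [
    {
        "type": "search_result",
        "source": "https://docs.company.com/pricing",
        "title": "Pricing Plans",
        "content": [{"type": "text", "text": "Starter is $10 per user per month."}],
        "citations": {"enabled": True},
    }
]
tool_result = tool_result_with_note("toolu_example", results, "Prices exclude tax.")
```

Because the note becomes part of that result, a citation of it carries that result's source and title, so attach it to a result it actually describes.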

### Cache control

Add `cache_control` to a search result block to cache it for reuse across requests. It sits alongside `citations` on the same block:

```json
{
  "type": "search_result",
  "source": "https://docs.company.com/guide",
  "title": "User Guide",
  "content": [{ "type": "text", "text": "..." }],
  "citations": { "enabled": true },
  "cache_control": { "type": "ephemeral" }
}
```

See [Prompt caching](https://platform.claude.com/docs/en/build-with-claude/prompt-caching) for minimum cacheable lengths and other requirements.
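A cache breakpoint covers the prompt prefix up to and including the marked block, so a fixed set of results generally needs `cache_control` only on the last one. The following sketch assumes the results stay identical between requests and only the question changes. The `cached_user_message` helper is hypothetical.

```python
def cached_user_message(results: list[dict], question: str) -> dict:
    """Hypothetical helper: stable results first, changing question last."""
    content = [dict(result) for result in results]  # Shallow copies
    if content:
        # One breakpoint on the final result covers the results before it
        content[-1]["cache_control"] = {"type": "ephemeral"}
    # The question comes after the breakpoint, so it can vary between requests
    content.append({"type": "text", "text": question})
    return {"role": "user", "content": content}


guide_results = [
    {
        "type": "search_result",
        "source": f"https://docs.company.com/guide/{page}",  # Example URLs
        "title": f"User Guide: {page}",
        "content": [{"type": "text", "text": f"Contents of {page}"}],
        "citations": {"enabled": True},
    }
    for page in ("setup", "alerts")
]
message = cached_user_message(guide_results, "How do I configure alerts?")
```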

### Citation control

Citations are disabled by default for search results. To enable them, set `citations.enabled` to `true` on the block:

```json
{
  "type": "search_result",
  "source": "https://docs.company.com/guide",
  "title": "User Guide",
  "content": [{ "type": "text", "text": "Important documentation..." }],
  "citations": {
    "enabled": true
  }
}
```

When `citations.enabled` is set to `true`, Claude attaches citation references to the text blocks that draw on the search result.

<Warning>
  Citations are all-or-nothing: either all search results in a request must have citations enabled, or all must have them disabled. Mixing search results with different citation settings results in an error.
</Warning>
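When results come from several code paths, it can help to apply one setting to every block just before sending the request. This sketch uses a hypothetical `set_citations` helper that also reaches results nested inside tool results.

```python
def set_citations(messages: list[dict], enabled: bool) -> int:
    """Hypothetical helper: apply one citation setting to every search result.

    Modifies the blocks in place and returns how many were updated.
    """
    updated = 0
    for message in messages:
        if not isinstance(message["content"], list):
            continue  # Plain-string content contains no blocks
        for block in message["content"]:
            if block["type"] == "tool_result" and isinstance(block.get("content"), list):
                candidates = block["content"]  # Check blocks inside the tool result
            else:
                candidates = [block]
            for candidate in candidates:
                if candidate["type"] == "search_result":
                    candidate["citations"] = {"enabled": enabled}
                    updated += 1
    return updated


# One result enables citations and the other omits the field (disabled by
# default), which is the kind of mix the API rejects.
first = {"type": "search_result", "source": "a", "title": "A", "content": [],
         "citations": {"enabled": True}}
second = {"type": "search_result", "source": "b", "title": "B", "content": []}
messages = [
    {"role": "user", "content": [first]},
    {"role": "user", "content": [
        {"type": "tool_result", "tool_use_id": "toolu_example", "content": [second]}
    ]},
]
print(set_citations(messages, enabled=True))  # 2
```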

## Best practices

### For tool-based search (Method 1)

* **Dynamic content:** Use for real-time searches and dynamic RAG applications
* **Error handling:** Return a text block that describes the failure when a search fails
* **Result limits:** Return only the most relevant results to avoid overflowing the context window
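Result limits can be sketched as a cap on both count and total size. The hit shape (`url`, `title`, `text`, `score`), the default limits, and the `select_results` name are all assumptions, and character count is only a rough stand-in for tokens.

```python
def select_results(hits: list[dict], max_results: int = 5, max_chars: int = 8000) -> list[dict]:
    """Hypothetical helper: keep the best-scoring hits within a size budget.

    Assumes each hit has url, title, text, and score (higher is better).
    """
    selected, used = [], 0
    for hit in sorted(hits, key=lambda h: h["score"], reverse=True):
        if len(selected) == max_results:
            break
        if used + len(hit["text"]) > max_chars:
            continue  # Skip hits that exceed the budget; a smaller one may still fit
        used += len(hit["text"])
        selected.append(
            {
                "type": "search_result",
                "source": hit["url"],
                "title": hit["title"],
                "content": [{"type": "text", "text": hit["text"]}],
                "citations": {"enabled": True},
            }
        )
    return selected


hits = [
    {"url": "https://docs.company.com/a", "title": "A", "text": "a" * 40, "score": 0.5},
    {"url": "https://docs.company.com/b", "title": "B", "text": "b" * 90, "score": 0.7},
    {"url": "https://docs.company.com/c", "title": "C", "text": "c" * 50, "score": 0.9},
]
print([r["title"] for r in select_results(hits, max_chars=100)])  # ['C', 'A']
```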

### For top-level search (Method 2)

* **Pre-fetched content:** Use when you already have search results
* **Batch processing:** Use to process multiple search results at once
* **Testing:** Use to test citation behavior with known content

### General best practices

1. **Structure results effectively:**

   * Use clear, permanent source URLs
   * Provide descriptive titles
   * Break long content into logical text blocks to give Claude finer citation boundaries

2. **Maintain consistency:**

   * Use consistent source formats across your application
   * Ensure titles accurately reflect content
   * Keep text formatting consistent across results

3. **Handle errors gracefully:** When a search fails or finds nothing, return a plain text block describing the outcome (for example, `{"type": "text", "text": "No results found."}`) instead of raising an error. Claude can then explain the empty result to the user, and the conversation continues.
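A tool handler that applies the structuring and error-handling practices might look like the following sketch. The `search` callable, its document shape (`url`, `title`, `body`), and both helper names are hypothetical, and splitting on blank lines is one simple way to find logical text blocks.

```python
import re
from typing import Callable


def to_search_result(doc: dict) -> dict:
    """Hypothetical helper: one text block per paragraph for finer citations."""
    paragraphs = [p.strip() for p in re.split(r"\n\s*\n", doc["body"]) if p.strip()]
    return {
        "type": "search_result",
        "source": doc["url"],
        "title": doc["title"],
        "content": [{"type": "text", "text": p} for p in paragraphs],
        "citations": {"enabled": True},
    }


def run_search_tool(tool_use_id: str, query: str, search: Callable[[str], list[dict]]) -> dict:
    """Hypothetical handler: always returns a tool_result, even on failure."""
    try:
        docs = search(query)  # Assumed to return dicts with url, title, and body
    except Exception as error:
        content = [{"type": "text", "text": f"Search failed: {error}"}]
    else:
        # Skip empty documents, then fall back to plain text if nothing remains
        content = [to_search_result(d) for d in docs if d["body"].strip()]
        if not content:
            content = [{"type": "text", "text": "No results found."}]
    return {"type": "tool_result", "tool_use_id": tool_use_id, "content": content}


empty = run_search_tool("toolu_example", "unknown topic", lambda query: [])
print(empty["content"])  # [{'type': 'text', 'text': 'No results found.'}]
```

Each branch returns either only `search_result` blocks or only a text block, so the tool result never mixes block types.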

## Limitations

* Only text content is supported within search results (no images or other media).
* `search_result` blocks can only appear in user messages (including inside tool results). Assistant messages with search results are rejected.
* When the [web search tool](https://platform.claude.com/docs/en/agents-and-tools/tool-use/web-search-tool) is enabled in the same request, citations must be enabled on all `search_result` blocks.
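These limits can be checked on the client before a request is sent. The following is a minimal sketch: `check_limits` and its `web_search_enabled` flag are hypothetical, and it covers only the three rules listed here rather than the API's full validation.

```python
def check_limits(messages: list[dict], web_search_enabled: bool = False) -> list[str]:
    """Hypothetical preflight check: return one message per violated limit."""
    problems = []
    for message in messages:
        if not isinstance(message["content"], list):
            continue
        # Flatten top-level blocks and blocks nested inside tool results
        blocks = []
        for block in message["content"]:
            nested = block.get("content") if block["type"] == "tool_result" else None
            blocks.extend(nested if isinstance(nested, list) else [block])
        for block in blocks:
            if block["type"] != "search_result":
                continue
            title = block["title"]
            if message["role"] != "user":
                problems.append(f"{title}: not in a user message")
            if any(part["type"] != "text" for part in block["content"]):
                problems.append(f"{title}: contains non-text content")
            # A missing citations field means citations are disabled
            enabled = block.get("citations", {}).get("enabled", False)
            if web_search_enabled and not enabled:
                problems.append(f"{title}: citations must be enabled with web search")
    return problems


result = {
    "type": "search_result",
    "source": "https://docs.company.com/guide",
    "title": "User Guide",
    "content": [{"type": "text", "text": "Important documentation"}],
}
print(check_limits([{"role": "user", "content": [result]}], web_search_enabled=True))
# ['User Guide: citations must be enabled with web search']
```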

## Next steps

<CardGroup cols={2}>
  <Card title="Streaming refusals" icon="lock" href="https://platform.claude.com/docs/en/test-and-evaluate/strengthen-guardrails/handle-streaming-refusals">
    Detect and handle refusal stop reasons in streaming responses, and retry refused requests on a fallback model.
  </Card>

  <Card title="Citations" icon="book" href="https://platform.claude.com/docs/en/build-with-claude/citations">
    Ground Claude’s responses in your source documents. Citations return the exact passages that support each claim, so you can verify answers and surface sources to your users.
  </Card>

  <Card title="Web search tool" icon="magnifying-glass" href="https://platform.claude.com/docs/en/agents-and-tools/tool-use/web-search-tool">
    Give Claude access to current web content with cited sources, optional dynamic filtering, and domain controls.
  </Card>

  <Card title="Messages API reference" icon="code" href="https://platform.claude.com/docs/en/api/messages/create">
    See the complete Messages API documentation, including content block types.
  </Card>

  <Card title="Prompt caching" icon="database" href="https://platform.claude.com/docs/en/build-with-claude/prompt-caching">
    Cache search results with `cache_control` to reduce cost and latency on repeated requests.
  </Card>
</CardGroup>

## Availability

Search results are available on every model and eligible for zero data retention and HIPAA readiness.

### API support

* **[Messages API](https://platform.claude.com/docs/en/build-with-claude/working-with-messages)**: Send `search_result` blocks in a tool result or directly in a user message.
* **[Managed Agents](https://platform.claude.com/docs/en/managed-agents/overview)**: Accepted only in tool results, such as a `user.custom_tool_result` event, and not in `user.message` events. Each `search_result` block must include `citations` with `enabled` set to `true`. Even so, `agent.message` events don’t include citations.

#### Claude API, [Claude Platform on AWS](https://platform.claude.com/docs/en/build-with-claude/claude-platform-on-aws), [Claude Models on Google Cloud (Anthropic managed)](https://platform.claude.com/docs/en/build-with-claude/claude-models-on-google-cloud/anthropic-managed)

| API | Status | Models |
| ----- | ----- | ----- |
| [Messages API](https://platform.claude.com/docs/en/build-with-claude/working-with-messages) | Available | [All models](https://platform.claude.com/docs/en/models/overview) |
| [Managed Agents](https://platform.claude.com/docs/en/managed-agents/overview) | Available | All models |

#### [Amazon Bedrock](https://platform.claude.com/docs/en/build-with-claude/claude-in-amazon-bedrock), [Amazon Bedrock (bedrock-runtime)](https://platform.claude.com/docs/en/build-with-claude/claude-on-amazon-bedrock-legacy), [Claude Models on Google Cloud (Google managed)](https://platform.claude.com/docs/en/build-with-claude/claude-models-on-google-cloud/google-managed), [Microsoft Foundry](https://platform.claude.com/docs/en/build-with-claude/claude-in-microsoft-foundry)

| API | Status | Models |
| ----- | ----- | ----- |
| [Messages API](https://platform.claude.com/docs/en/build-with-claude/working-with-messages) | Available | All models |

### Data handling

[Data handling overview](https://platform.claude.com/docs/en/manage-claude/api-and-data-retention#feature-eligibility)

| Item | Zero data retention | HIPAA |
| ----- | ----- | ----- |
| Status | Eligible (restrictions apply to [Covered Models](https://platform.claude.com/docs/en/manage-claude/api-and-data-retention#model-specific-data-retention-requirements)) | Eligible |

Applicable endpoints:

* `/v1/messages` with `search_results` source