---
title: Streaming messages
url: https://platform.claude.com/docs/en/build-with-claude/streaming
description: Stream Messages API responses incrementally with server-sent events, including text, tool use, and thinking deltas.
featureMetadata:
  status: stable
  supportedModels:
    - claude-fable-5-2
    - claude-mythos-5-2
    - claude-fable-5-1
    - claude-mythos-5-1
    - claude-fable-5
    - claude-mythos-5
    - claude-mythos-preview
    - claude-opus-5-6
    - claude-opus-5-5
    - claude-opus-5
    - claude-sonnet-5-6
    - claude-sonnet-5-5
    - claude-sonnet-5
    - claude-haiku-5-5
    - claude-haiku-4-5-20251001
    - claude-opus-4-8
    - claude-opus-4-7
    - claude-opus-4-6
    - claude-sonnet-4-6
    - claude-opus-4-5-20251101
  supportedPlatforms:
    Claude API: stable
    Amazon Bedrock: stable
    Amazon Bedrock (bedrock-runtime):
      availability: stable
      note: Amazon Bedrock's `bedrock-runtime` endpoint does not stream plain server-sent events.
    Claude Platform on AWS: stable
    Claude Models on Google Cloud (Anthropic managed): stable
    Claude Models on Google Cloud (Google managed): stable
    Microsoft Foundry: stable
---

When creating a Message, you can set `"stream": true` to incrementally stream the response using [server-sent events](https://developer.mozilla.org/en-US/Web/API/Server-sent%5Fevents/Using%5Fserver-sent%5Fevents) (SSE).

## Streaming with SDKs

The [Python SDK](https://github.com/anthropics/anthropic-sdk-python) and [TypeScript SDK](https://github.com/anthropics/anthropic-sdk-typescript) offer multiple ways to stream, and the Python SDK supports both sync and async streams. The [PHP SDK](https://github.com/anthropics/anthropic-sdk-php) provides streaming through `createStream()`. See the documentation in each SDK for details.

<CodeGroup exclude="shell:cURL">
  ```bash CLI
  ant messages create --stream \
    --model claude-opus-5-6 \
    --max-tokens 1024 \
    --message '{role: user, content: "Hello"}'
  ```

  ```python Python
  import anthropic

  client = anthropic.Anthropic()

  with client.messages.stream(
      max_tokens=1024,
      messages=[{"role": "user", "content": "Hello"}],
      model="claude-opus-5-6",
  ) as stream:
      for text in stream.text_stream:
          print(text, end="", flush=True)
  ```

  ```typescript TypeScript
  const client = new Anthropic();

  await client.messages
    .stream({
      messages: [{ role: "user", content: "Hello" }],
      model: "claude-opus-5-6",
      max_tokens: 1024
    })
    .on("text", (text) => {
      console.log(text);
    });
  ```

  ```csharp C#
  AnthropicClient client = new();

  var parameters = new MessageCreateParams
  {
      Model = Model.ClaudeOpus5_6,
      MaxTokens = 1024,
      Messages = [new UserMessageParam { Content = "Hello" }]
  };

  await foreach (var msg in client.Messages.CreateStreaming(parameters))
  {
      Console.Write(msg);
  }
  ```

  ```go Go
  client := anthropic.NewClient()

  stream := client.Messages.NewStreaming(context.TODO(), anthropic.MessageNewParams{
  	Model:     anthropic.ModelClaudeOpus5_6,
  	MaxTokens: 1024,
  	Messages: []anthropic.MessageParam{
  		anthropic.NewUserMessage(anthropic.NewTextBlock("Hello")),
  	},
  })

  for stream.Next() {
  	event := stream.Current()
  	switch eventVariant := event.AsAny().(type) {
  	case anthropic.ContentBlockDeltaEvent:
  		switch deltaVariant := eventVariant.Delta.AsAny().(type) {
  		case anthropic.TextDelta:
  			fmt.Print(deltaVariant.Text)
  		}
  	}
  }
  if err := stream.Err(); err != nil {
  	log.Fatal(err)
  }
  ```

  ```java Java
  AnthropicClient client = AnthropicOkHttpClient.fromEnv();

  MessageCreateParams params = MessageCreateParams.builder()
      .model(Model.CLAUDE_OPUS_5_6)
      .maxTokens(1024L)
      .addUserMessage("Hello")
      .build();

  try (var streamResponse = client.messages().createStreaming(params)) {
      streamResponse.stream().forEach(event -> {
          event.contentBlockDelta().ifPresent(deltaEvent ->
              deltaEvent.delta().text().ifPresent(textDelta ->
                  System.out.print(textDelta.text())
              )
          );
      });
  }
  ```

  ```php PHP
  $client = new Client();

  $stream = $client->messages->createStream(
      maxTokens: 1024,
      messages: [
          ['role' => 'user', 'content' => 'Hello']
      ],
      model: Model::CLAUDE_OPUS_5_6,
  );

  foreach ($stream as $message) {
      echo $message;
  }
  ```

  ```ruby Ruby
  require "anthropic"

  client = Anthropic::Client.new

  stream = client.messages.stream(
    model: Anthropic::Model::CLAUDE_OPUS_5_6,
    max_tokens: 1024,
    messages: [{ role: "user", content: "Hello" }]
  )

  stream.text.each { |text| print(text) }
  ```

  ```rust Rust
  let client = anthropic::Client::from_env()?;

  let question = MessageParam::user("Hello");
  let params = MessageCreateParams::new(Model::ClaudeOpus5_6, [question], 1024);

  let mut stream = client.messages().create_stream(params).await?;
  while let Some(event) = stream.try_next().await? {
      if let Some(text) = event.text_delta() {
          print!("{text}");
          stdout().flush()?;
      }
  }
  ```
</CodeGroup>
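
For async code, the Python stream follows the same shape as the sync example. The following is a minimal sketch, assuming `client` is the SDK’s async client. The `print_stream` helper is hypothetical and exists only for illustration.

```python
from typing import Any


async def print_stream(client: Any, prompt: str) -> str:
    """Hypothetical helper: print text as it arrives and return the full text."""
    chunks: list[str] = []
    # Assumes an async client, so `async with` and `async for` replace `with` and `for`.
    async with client.messages.stream(
        max_tokens=1024,
        messages=[{"role": "user", "content": prompt}],
        model="claude-opus-5-6",
    ) as stream:
        async for text in stream.text_stream:
            print(text, end="", flush=True)
            chunks.append(text)
    return "".join(chunks)
```

To run it from a script, you could call `asyncio.run(print_stream(anthropic.AsyncAnthropic(), "Hello"))`.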

## Get the final message without handling events

If you don’t need to process text as it arrives, the SDK can stream internally and return the complete `Message` object, identical to what `client.messages.create()` (go: `client.Messages.New()`; java, rust: `client.messages().create()`; csharp: `client.Messages.Create()`; php: `$client->messages->create()`) returns. This is especially useful for requests with large `max_tokens` values, where the SDK requires streaming to avoid HTTP timeouts.

<CodeGroup exclude="shell:cURL">
  ```bash CLI
  # This command emits one event on each line and does not
  # accumulate into a final Message. For long generations, stream the
  # raw events:
  ant messages create --stream --format jsonl <<'YAML'
  model: claude-opus-5-6
  max_tokens: 128000
  messages:
    - role: user
      content: Write a detailed analysis...
  YAML
  ```

  ```python Python
  import anthropic

  client = anthropic.Anthropic()

  with client.messages.stream(
      max_tokens=128000,
      messages=[{"role": "user", "content": "Write a detailed analysis..."}],
      model="claude-opus-5-6",
  ) as stream:
      message = stream.get_final_message()

  for block in message.content:
      if block.type == "text":
          print(block.text)
  ```

  ```typescript TypeScript
  import Anthropic from "@anthropic-ai/sdk";

  const client = new Anthropic();

  const stream = client.messages.stream({
    max_tokens: 128000,
    messages: [{ role: "user", content: "Write a detailed analysis..." }],
    model: "claude-opus-5-6"
  });

  const message = await stream.finalMessage();
  const textBlock = message.content.find((block) => block.type === "text");
  if (textBlock && textBlock.type === "text") {
    console.log(textBlock.text);
  }
  ```

  ```csharp C#
  AnthropicClient client = new();

  var parameters = new MessageCreateParams
  {
      Model = Model.ClaudeOpus5_6,
      MaxTokens = 128000,
      Messages = [new UserMessageParam { Content = "Write a detailed analysis..." }]
  };

  // To handle events as they arrive as well, pass a MessageContentAggregator to CollectAsync() instead.
  var message = await client.Messages.CreateStreaming(parameters).Aggregate();
  Console.WriteLine(message);
  ```

  ```go Go
  client := anthropic.NewClient()

  stream := client.Messages.NewStreaming(context.TODO(), anthropic.MessageNewParams{
  	Model:     anthropic.ModelClaudeOpus5_6,
  	MaxTokens: 128000,
  	Messages: []anthropic.MessageParam{
  		anthropic.NewUserMessage(anthropic.NewTextBlock("Write a detailed analysis...")),
  	},
  })

  message := anthropic.Message{}
  for stream.Next() {
  	event := stream.Current()
  	if err := message.Accumulate(event); err != nil {
  		log.Fatal(err)
  	}
  }
  if err := stream.Err(); err != nil {
  	log.Fatal(err)
  }

  for _, block := range message.Content {
  	if textBlock, ok := block.AsAny().(anthropic.TextBlock); ok {
  		fmt.Println(textBlock.Text)
  	}
  }
  ```

  ```java Java
  AnthropicClient client = AnthropicOkHttpClient.fromEnv();

  MessageCreateParams params = MessageCreateParams.builder()
      .model(Model.CLAUDE_OPUS_5_6)
      .maxTokens(128000L)
      .addUserMessage("Write a detailed analysis...")
      .build();

  MessageAccumulator accumulator = MessageAccumulator.create();
  try (var streamResponse = client.messages().createStreaming(params)) {
      streamResponse.stream().forEach(accumulator::accumulate);
  }

  Message message = accumulator.message();
  message.content().stream()
      .flatMap(block -> block.text().stream())
      .forEach(textBlock -> System.out.println(textBlock.text()));
  ```

  ```php PHP
  use Anthropic\Lib\Streaming\MessageAccumulator;

  $client = new Client();

  $stream = $client->messages->createStream(
      maxTokens: 128000,
      messages: [
          ['role' => 'user', 'content' => 'Write a detailed analysis...']
      ],
      model: 'claude-opus-5-6',
  );

  $accumulator = MessageAccumulator::forMessages();
  foreach ($stream as $event) {
      $accumulator->accumulate($event);
      // Call $accumulator->message() here for a snapshot of the message so far.
  }

  echo array_find($accumulator->message()->content, static fn ($block): bool => $block->type === 'text')->text;
  ```

  ```ruby Ruby
  require "anthropic"

  client = Anthropic::Client.new

  message = client.messages.stream(
    model: Anthropic::Model::CLAUDE_OPUS_5_6,
    max_tokens: 128000,
    messages: [{ role: "user", content: "Write a detailed analysis..." }]
  ).accumulated_message

  message.content.each do |block|
    puts block.text if block.type == :text
  end
  ```

  ```rust Rust
  let client = anthropic::Client::from_env()?;

  let question = MessageParam::user("Write a detailed analysis...");
  let params = MessageCreateParams::new(Model::ClaudeOpus5_6, [question], 128_000);

  let stream = client.messages().create_stream(params).accumulate().await?;
  let message = stream.final_message().await?;
  println!("{}", message.text());
  ```
</CodeGroup>

With the SDK, the `.stream()` (java: `.createStreaming()`; csharp: `.CreateStreaming()`; go: `.NewStreaming()`; php: `->createStream()`; rust: `.create_stream()`) call keeps the HTTP connection alive with server-sent events. The SDK’s message-accumulation helper, `stream.get_final_message()` (typescript: `stream.finalMessage()`; ruby: `stream.accumulated_message`; csharp: `.Aggregate()`; go: `message.Accumulate()`; java, php: `MessageAccumulator`; rust: `.accumulate()`), then collects all events into the complete `Message` object.

## Event types

Each server-sent event has a named event type and associated JSON data. The type appears as the SSE event name (for example, `event: message_stop`) and again as the matching `type` field in the data.

Each stream uses the following event flow:

1. `message_start`: contains a `Message` object with empty `content`. Under the [`thinking-binding-controls-2026-08-01`](https://platform.claude.com/docs/en/build-with-claude/preserved-thinking/prefix-checks#preserved-thinking-controls) beta header, this `Message` object also carries the `input_transformations` array. After a mid-stream [server-side fallback](https://platform.claude.com/docs/en/build-with-claude/refusals-and-fallback/server-side-fallback), the final `message_delta` event carries the array again with the serving model’s entries.
2. A series of content blocks, each of which has a `content_block_start`, any number of `content_block_delta` events, and a `content_block_stop` event. Each content block has an `index` that corresponds to its index in the final Message `content` array. Some blocks arrive whole, with no deltas: `redacted_thinking` blocks (unless you [ask for token estimates](https://platform.claude.com/docs/en/build-with-claude/thinking/reference/blocks#showing-progress)), server tool results such as `web_search_tool_result`, and the `fallback` block at each model boundary of a [server-side fallback](https://platform.claude.com/docs/en/build-with-claude/refusals-and-fallback/server-side-fallback).
3. One or more `message_delta` events, indicating top-level changes to the final `Message` object.
4. A final `message_stop` event.

<Warning>
  The token counts shown in the `usage` field of the `message_delta` event are *cumulative*.
</Warning>
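
The event flow above can be sketched as a small accumulator. This is a minimal sketch rather than the SDK’s implementation: the `accumulate` function and the sample events (including their token counts) are hypothetical, events are assumed to be decoded into dictionaries already, and only text deltas are handled.

```python
import copy


def accumulate(events: list[dict]) -> dict:
    """Hypothetical helper: fold decoded stream events into a Message-like dict."""
    message: dict = {}
    for event in events:
        kind = event["type"]
        if kind == "message_start":
            message = copy.deepcopy(event["message"])
        elif kind == "content_block_start":
            # Assumes blocks start in index order, so list position equals `index`.
            message["content"].append(copy.deepcopy(event["content_block"]))
        elif kind == "content_block_delta" and event["delta"]["type"] == "text_delta":
            message["content"][event["index"]]["text"] += event["delta"]["text"]
        elif kind == "message_delta":
            message.update(event["delta"])
            # Usage counts are cumulative, so overwrite them instead of adding.
            message["usage"].update(event["usage"])
    return message


# Hypothetical sample events.
events = [
    {"type": "message_start", "message": {"content": [], "stop_reason": None, "usage": {"input_tokens": 25, "output_tokens": 1}}},
    {"type": "content_block_start", "index": 0, "content_block": {"type": "text", "text": ""}},
    {"type": "content_block_delta", "index": 0, "delta": {"type": "text_delta", "text": "Hello"}},
    {"type": "content_block_delta", "index": 0, "delta": {"type": "text_delta", "text": "!"}},
    {"type": "content_block_stop", "index": 0},
    {"type": "message_delta", "delta": {"stop_reason": None}, "usage": {"output_tokens": 10}},
    {"type": "message_delta", "delta": {"stop_reason": "end_turn"}, "usage": {"output_tokens": 15}},
    {"type": "message_stop"},
]

message = accumulate(events)
print(message["content"][0]["text"], message["usage"]["output_tokens"])  # Hello! 15
```

Summing the `output_tokens` values in this sample would give 1 + 10 + 15 = 26 and overcount. The last value, 15, is the total.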

If the request enables Resumable Messages, which are in beta, a `content_block_stop` event can have `incomplete: true`. That block isn’t part of the final `content`, so don’t parse its tool input or wait for its thinking signature. See [Stream events](https://platform.claude.com/docs/en/build-with-claude/resumption-responses#stream-events) in Resumable Messages responses and streams.
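
One way to respect this flag is to keep a block only when its stop event isn’t marked incomplete. The `completed_blocks` function and sample events are hypothetical, and deltas are ignored for brevity.

```python
def completed_blocks(events: list[dict]) -> list[dict]:
    """Hypothetical helper: return only the blocks that stopped normally."""
    open_blocks: dict[int, dict] = {}
    done: list[dict] = []
    for event in events:
        if event["type"] == "content_block_start":
            open_blocks[event["index"]] = event["content_block"]
        elif event["type"] == "content_block_stop":
            block = open_blocks.pop(event["index"])
            if not event.get("incomplete", False):
                done.append(block)
    return done


# Hypothetical sample: the second block is cut off.
events = [
    {"type": "content_block_start", "index": 0, "content_block": {"type": "text"}},
    {"type": "content_block_stop", "index": 0},
    {"type": "content_block_start", "index": 1, "content_block": {"type": "tool_use"}},
    {"type": "content_block_stop", "index": 1, "incomplete": True},
]

print(completed_blocks(events))  # [{'type': 'text'}]
```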

### Ping events

Event streams might also include any number of `ping` events.

### Error events

The API might occasionally send [errors](https://platform.claude.com/docs/en/api/errors) in the event stream. For example, during periods of high usage, you might receive an `overloaded_error`, which would normally correspond to an HTTP 529 in a non-streaming context:

```sse Example error
event: error
data: {"type": "error", "error": {"type": "overloaded_error", "message": "Overloaded"}}
```

If you use the SDK, your code doesn’t receive this event. The SDK ends the stream, and the code that reads the stream gets an error instead. To handle it, see [Handle an error in a stream](https://platform.claude.com/docs/en/api/handle-errors#handle-an-error-in-a-stream).
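
If you read the stream without an SDK, you can get similar behavior by raising an exception when an `error` event arrives. The following is a minimal sketch. `StreamError` and `decode_event` are hypothetical names.

```python
import json


class StreamError(Exception):
    """Hypothetical exception for an `error` event received mid-stream."""

    def __init__(self, error_type: str, message: str) -> None:
        super().__init__(f"{error_type}: {message}")
        self.error_type = error_type


def decode_event(data: str) -> dict:
    """Hypothetical helper: decode an event's JSON data and raise on `error` events."""
    event = json.loads(data)
    if event["type"] == "error":
        raise StreamError(event["error"]["type"], event["error"]["message"])
    return event


try:
    decode_event('{"type": "error", "error": {"type": "overloaded_error", "message": "Overloaded"}}')
except StreamError as err:
    print(err)  # overloaded_error: Overloaded
```

The HTTP status line is sent before the events, so checking the status code alone doesn’t catch errors that arrive inside the stream.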

### Other events

In accordance with the [versioning policy](https://platform.claude.com/docs/en/api/versioning), new event types may be added, and your code should handle unknown event types gracefully.
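
One possible approach is to filter events against the types your code knows and to skip the rest instead of failing. In this sketch, `handled_events` and the `future_event` type are hypothetical.

```python
import logging
from collections.abc import Iterable, Iterator

logger = logging.getLogger(__name__)

HANDLED_TYPES = {
    "message_start",
    "content_block_start",
    "content_block_delta",
    "content_block_stop",
    "message_delta",
    "message_stop",
    "error",
}


def handled_events(events: Iterable[dict]) -> Iterator[dict]:
    """Hypothetical helper: yield known events, dropping pings and unknown types."""
    for event in events:
        kind = event.get("type")
        if kind in HANDLED_TYPES:
            yield event
        elif kind != "ping":
            # Log unknown types so that new events are visible without breaking the stream.
            logger.debug("Skipping unknown event type: %s", kind)


# `future_event` is a made-up type standing in for one added later.
events = [{"type": "ping"}, {"type": "future_event"}, {"type": "message_stop"}]
print(list(handled_events(events)))  # [{'type': 'message_stop'}]
```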

## Content block delta types

Each `content_block_delta` event contains a typed `delta` that updates the content block at the given `index`.

### Text delta

A `text` content block delta looks like:

```sse Text delta
event: content_block_delta
data: {"type": "content_block_delta", "index": 0, "delta": {"type": "text_delta", "text": "ello frien"}}
```
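
As the sample shows, a delta can start or end in the middle of a word, so the pieces are joined without a separator. A minimal sketch, where the deltas surrounding `"ello frien"` are made up for illustration:

```python
from collections import defaultdict

# Hypothetical deltas around the sample fragment.
events = [
    {"index": 0, "delta": {"type": "text_delta", "text": "H"}},
    {"index": 0, "delta": {"type": "text_delta", "text": "ello frien"}},
    {"index": 0, "delta": {"type": "text_delta", "text": "d"}},
]

# Keep one buffer for each content block index.
text_by_index: defaultdict[int, str] = defaultdict(str)
for event in events:
    text_by_index[event["index"]] += event["delta"]["text"]

print(text_by_index[0])  # Hello friend
```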

### Input JSON delta

The deltas for `tool_use` content blocks correspond to updates for the `input` field of the block. To support maximum granularity, the deltas are *partial JSON strings*, whereas the final `tool_use.input` is always an *object*.

You can handle the partial strings in three ways: accumulate the string deltas and parse the JSON once you receive a `content_block_stop` event, use a library such as [Pydantic](https://docs.pydantic.dev/latest/concepts/json/#partial-json-parsing) to do partial JSON parsing, or use the SDK’s [streaming helpers](https://platform.claude.com/docs/en/build-with-claude/streaming#streaming-with-sdks). In the Python and TypeScript SDKs, these helpers also give you access to the parsed `input` incrementally, as it streams.

A `tool_use` content block delta looks like:

```sse Input JSON delta
event: content_block_delta
data: {"type": "content_block_delta","index": 1,"delta": {"type": "input_json_delta","partial_json": "{\"location\": \"San Fra"}}}
```

By default, the API buffers each key and value in `input` until it is complete, so there might be delays between streaming events while the model generates a value. Once the API has a complete `input` key and value, it emits them as multiple `content_block_delta` events with chunked partial JSON.
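
The accumulate-then-parse approach can be sketched as follows. The `tool_inputs` function and the sample chunks are hypothetical.

```python
import json


def tool_inputs(events: list[dict]) -> dict[int, dict]:
    """Hypothetical helper: map each finished tool_use block index to its parsed input."""
    buffers: dict[int, list[str]] = {}
    inputs: dict[int, dict] = {}
    for event in events:
        kind, index = event["type"], event.get("index")
        if kind == "content_block_start" and event["content_block"]["type"] == "tool_use":
            buffers[index] = []
        elif kind == "content_block_delta" and index in buffers:
            # A single chunk is usually not valid JSON, so store it unparsed.
            buffers[index].append(event["delta"]["partial_json"])
        elif kind == "content_block_stop" and index in buffers:
            raw = "".join(buffers.pop(index))
            # With no JSON text, fall back to an empty input object.
            inputs[index] = json.loads(raw) if raw else {}
    return inputs


# Hypothetical sample events.
events = [
    {"type": "content_block_start", "index": 1, "content_block": {"type": "tool_use"}},
    {"type": "content_block_delta", "index": 1, "delta": {"type": "input_json_delta", "partial_json": '{"location": "San Fra'}},
    {"type": "content_block_delta", "index": 1, "delta": {"type": "input_json_delta", "partial_json": 'ncisco, CA"}'}},
    {"type": "content_block_stop", "index": 1},
]

print(tool_inputs(events))  # {1: {'location': 'San Francisco, CA'}}
```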

The input of a [strict tool call](https://platform.claude.com/docs/en/agents-and-tools/tool-use/strict-tool-use#streaming-strict-tool-calls) might arrive all at once at the end of the call. The `tool_use` block can also stay open, with no `content_block_stop` event. No block follows an open block. Run tool calls only when the stop reason is `tool_use`.
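
A minimal sketch of that check, assuming the stream was already accumulated into a dictionary shaped like a `Message`. The `tool_calls_to_run` function and sample messages are hypothetical.

```python
def tool_calls_to_run(message: dict) -> list[dict]:
    """Hypothetical helper: return tool_use blocks only when it is safe to run them."""
    # Any other stop reason means a tool_use block might be unfinished.
    if message.get("stop_reason") != "tool_use":
        return []
    return [block for block in message["content"] if block["type"] == "tool_use"]


# Hypothetical sample: the same content with two different stop reasons.
content = [{"type": "tool_use", "name": "get_weather", "input": {"location": "San Francisco, CA"}}]

print(len(tool_calls_to_run({"stop_reason": "tool_use", "content": content})))  # 1
print(len(tool_calls_to_run({"stop_reason": "max_tokens", "content": content})))  # 0
```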

### Thinking delta

When you [stream a response with thinking](https://platform.claude.com/docs/en/build-with-claude/thinking/reference/blocks#streaming), `thinking_delta` events carry the text of each thinking block’s `thinking` field:

```sse Thinking delta
event: content_block_delta
data: {"type": "content_block_delta", "index": 0, "delta": {"type": "thinking_delta", "thinking": "I need to find the GCD of 1071 and 462 using the Euclidean algorithm.\n\n1071 = 2 × 462 + 147"}}
```

Just before `content_block_stop`, a `signature_delta` event carries the signature that the API uses to verify the block’s integrity:

```sse Signature delta
event: content_block_delta
data: {"type": "content_block_delta", "index": 0, "delta": {"type": "signature_delta", "signature": "EqQBCgIYAhIM1gbcDa9GJwZA2b3hGgxBdjrkzLoky3dl1pkiMOYds..."}}
```

The [thinking display setting](https://platform.claude.com/docs/en/build-with-claude/thinking/reference/configuration#display-values) determines what text the thinking deltas carry:

* `"omitted"`: No text. This is the default on Claude 4.7 and later models and Claude Mythos Preview.
* `"summarized"`: A summary of Claude’s reasoning. Depending on the model, it streams while Claude thinks or [arrives after the reasoning ends](https://platform.claude.com/docs/en/build-with-claude/thinking/reference/blocks#summaries-that-dont-stream).
* `"updates"` (beta): Only the [progress updates](https://platform.claude.com/docs/en/build-with-claude/thinking/progress-updates) that some models write between tool calls.
* `"titles"` (beta): Short [thinking titles](https://platform.claude.com/docs/en/build-with-claude/thinking/titles) that say what Claude is working on, at most one in each delta.

With `"omitted"` or `"updates"`, a thinking block that holds reasoning still streams at least one `thinking_delta` with an empty `thinking` string, then its signature. A block that has text can also start with empty deltas.
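
The following sketch shows one way to rebuild a thinking block from its deltas while showing only the deltas that have text. The `build_thinking_block` function, its `show` callback, and the sample values are hypothetical.

```python
from collections.abc import Callable


def build_thinking_block(deltas: list[dict], show: Callable[[str], None] = print) -> dict:
    """Hypothetical helper: assemble one thinking block from its deltas."""
    block = {"type": "thinking", "thinking": "", "signature": ""}
    for delta in deltas:
        if delta["type"] == "thinking_delta":
            block["thinking"] += delta["thinking"]
            # Empty deltas are expected, so skip them when displaying text.
            if delta["thinking"]:
                show(delta["thinking"])
        elif delta["type"] == "signature_delta":
            block["signature"] = delta["signature"]
    return block


# Hypothetical sample for `"omitted"`: an empty delta, then a placeholder signature.
omitted = [
    {"type": "thinking_delta", "thinking": ""},
    {"type": "signature_delta", "signature": "example-signature"},
]

print(build_thinking_block(omitted))
# {'type': 'thinking', 'thinking': '', 'signature': 'example-signature'}
```

The signature is stored even when the block has no text, because the API uses it to verify the block.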

## Full HTTP stream response

Use the [client SDKs](https://platform.claude.com/docs/en/cli-sdks-libraries/overview) for streaming when you can. If you are building a direct API integration, you need to handle these events yourself.

A stream response consists of:

1. A `message_start` event

2. A series of content blocks, each of which contains:

   * A `content_block_start` event
   * Any number of `content_block_delta` events
   * A `content_block_stop` event

3. One or more `message_delta` events

4. A `message_stop` event

There might also be `ping` events interspersed throughout the response. See [Event types](https://platform.claude.com/docs/en/build-with-claude/streaming#event-types) for more details on the format.
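
A direct integration first has to split the response body into events. The following is a minimal SSE parsing sketch, assuming your HTTP client yields the body as decoded lines of text. The `parse_sse` function is hypothetical and handles only the `event` and `data` fields.

```python
import json
from collections.abc import Iterable, Iterator
from typing import Optional


def parse_sse(lines: Iterable[str]) -> Iterator[tuple[Optional[str], dict]]:
    """Hypothetical helper: yield (event name, decoded JSON data) pairs."""
    name: Optional[str] = None
    data: list[str] = []
    for line in lines:
        line = line.rstrip("\r\n")
        if not line:
            # A blank line ends the current event.
            if data:
                yield name, json.loads("\n".join(data))
            name, data = None, []
        elif not line.startswith(":"):  # Lines starting with ":" are SSE comments.
            field, _, value = line.partition(":")
            value = value.removeprefix(" ")
            if field == "event":
                name = value
            elif field == "data":
                data.append(value)


raw = """event: ping
data: {"type": "ping"}

event: message_stop
data: {"type": "message_stop"}

"""

for name, event in parse_sse(raw.split("\n")):
    print(name, event)
# ping {'type': 'ping'}
# message_stop {'type': 'message_stop'}
```

This approach doesn’t apply to Amazon Bedrock’s `bedrock-runtime` endpoint, which does not stream plain server-sent events.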

### Basic streaming request

<CodeGroup>
  ```bash cURL
  curl https://api.anthropic.com/v1/messages \
    -H "anthropic-version: 2026-10-21" \
    -H "content-type: application/json" \
    -H "x-api-key: $ANTHROPIC_API_KEY" \
    -d '{
      "model": "claude-opus-5-6",
      "messages": [{"role": "user", "content": "Hello"}],
      "max_tokens": 256,
      "stream": true
    }'
  ```

  ```bash CLI
  ant messages create --stream --format jsonl \
    --model claude-opus-5-6 \
    --max-tokens 256 \
    --message '{role: user, content: Hello}'
  ```

  ```python Python
  import anthropic

  client = anthropic.Anthropic()

  with client.messages.stream(
      model="claude-opus-5-6",
      messages=[{"role": "user", "content": "Hello"}],
      max_tokens=256,
  ) as stream:
      for text in stream.text_stream:
          print(text, end="", flush=True)
  ```

  ```typescript TypeScript
  import Anthropic from "@anthropic-ai/sdk";

  const client = new Anthropic();

  const stream = client.messages.stream({
    model: "claude-opus-5-6",
    messages: [{ role: "user", content: "Hello" }],
    max_tokens: 256
  });

  for await (const event of stream) {
    if (event.type === "content_block_delta" && event.delta.type === "text_delta") {
      process.stdout.write(event.delta.text);
    }
  }
  ```

  ```csharp C#
  AnthropicClient client = new();

  var parameters = new MessageCreateParams
  {
      Model = Model.ClaudeOpus5_6,
      MaxTokens = 256,
      Messages = [new UserMessageParam { Content = "Hello" }]
  };

  await foreach (var msg in client.Messages.CreateStreaming(parameters))
  {
      Console.Write(msg);
  }
  ```

  ```go Go
  client := anthropic.NewClient()

  stream := client.Messages.NewStreaming(context.TODO(), anthropic.MessageNewParams{
  	Model:     anthropic.ModelClaudeOpus5_6,
  	MaxTokens: 256,
  	Messages: []anthropic.MessageParam{
  		anthropic.NewUserMessage(anthropic.NewTextBlock("Hello")),
  	},
  })

  for stream.Next() {
  	event := stream.Current()
  	switch eventVariant := event.AsAny().(type) {
  	case anthropic.ContentBlockDeltaEvent:
  		switch deltaVariant := eventVariant.Delta.AsAny().(type) {
  		case anthropic.TextDelta:
  			fmt.Print(deltaVariant.Text)
  		}
  	}
  }
  if err := stream.Err(); err != nil {
  	log.Fatal(err)
  }
  ```

  ```java Java
  AnthropicClient client = AnthropicOkHttpClient.fromEnv();

  MessageCreateParams params = MessageCreateParams.builder()
      .model(Model.CLAUDE_OPUS_5_6)
      .maxTokens(256L)
      .addUserMessage("Hello")
      .build();

  try (var streamResponse = client.messages().createStreaming(params)) {
      streamResponse.stream().forEach(event -> {
          event.contentBlockDelta().ifPresent(deltaEvent ->
              deltaEvent.delta().text().ifPresent(textDelta ->
                  System.out.print(textDelta.text())
              )
          );
      });
  }
  ```

  ```php PHP
  $client = new Client();

  $stream = $client->messages->createStream(
      maxTokens: 256,
      messages: [
          ['role' => 'user', 'content' => 'Hello']
      ],
      model: Model::CLAUDE_OPUS_5_6,
  );

  foreach ($stream as $message) {
      echo $message;
  }
  ```

  ```ruby Ruby
  require "anthropic"

  client = Anthropic::Client.new

  stream = client.messages.stream(
    model: Anthropic::Model::CLAUDE_OPUS_5_6,
    messages: [{ role: "user", content: "Hello" }],
    max_tokens: 256
  )

  stream.text.each { |text| print(text) }
  ```

  ```rust Rust
  let client = anthropic::Client::from_env()?;

  let question = MessageParam::user("Hello");
  let params = MessageCreateParams::new(Model::ClaudeOpus5_6, [question], 256);

  let mut stream = client.messages().create_stream(params).await?;
  while let Some(event) = stream.try_next().await? {
      if let Some(text) = event.text_delta() {
          print!("{text}");
          stdout().flush()?;
      }
  }
  ```
</CodeGroup>

```sse Response
event: message_start
data: {"type": "message_start", "message": {"id": "msg_1nZdL29xx5MUA1yADyHTEsnR8uuvGzszyY", "type": "message", "role": "assistant", "content": [], "model": "claude-opus-5-6", "stop_reason": null, "stop_sequence": null, "usage": {"input_tokens": 25, "output_tokens": 1}}}

event: content_block_start
data: {"type": "content_block_start", "index": 0, "content_block": {"type": "text", "text": ""}}

event: ping
data: {"type": "ping"}

event: content_block_delta
data: {"type": "content_block_delta", "index": 0, "delta": {"type": "text_delta", "text": "Hello"}}

event: content_block_delta
data: {"type": "content_block_delta", "index": 0, "delta": {"type": "text_delta", "text": "!"}}

event: content_block_stop
data: {"type": "content_block_stop", "index": 0}

event: message_delta
data: {"type": "message_delta", "delta": {"stop_reason": "end_turn", "stop_sequence": null}, "usage": {"output_tokens": 15}}

event: message_stop
data: {"type": "message_stop"}

```

### Streaming request with tool use

<Tip>
  Tool use supports [fine-grained streaming](https://platform.claude.com/docs/en/agents-and-tools/tool-use/fine-grained-tool-streaming) for parameter values. Enable it on individual tools with `eager_input_streaming`.
</Tip>
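
As a rough sketch, a tool that opts in might look like the following. Treating `eager_input_streaming` as a top-level boolean on the tool definition is an assumption, so check the fine-grained streaming page for the exact shape.

```python
weather_tool = {
    "name": "get_weather",
    "description": "Get the current weather in a given location",
    # Assumption: a top-level boolean that opts this tool in to fine-grained streaming.
    "eager_input_streaming": True,
    "input_schema": {
        "type": "object",
        "properties": {"location": {"type": "string"}},
        "required": ["location"],
    },
}
```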

This request asks Claude to use a tool to report the weather. Setting `tool_choice` to `any` requires Claude to call one of the provided tools.

<CodeGroup>
  ```bash cURL
  curl https://api.anthropic.com/v1/messages \
    -H "content-type: application/json" \
    -H "x-api-key: $ANTHROPIC_API_KEY" \
    -H "anthropic-version: 2026-10-21" \
    -d '{
      "model": "claude-opus-5",
      "max_tokens": 1024,
      "tools": [
        {
          "name": "get_weather",
          "description": "Get the current weather in a given location",
          "input_schema": {
            "type": "object",
            "properties": {
              "location": {
                "type": "string",
                "description": "The city and state, e.g. San Francisco, CA"
              }
            },
            "required": ["location"]
          }
        }
      ],
      "tool_choice": {"type": "any"},
      "messages": [
        {
          "role": "user",
          "content": "What is the weather like in San Francisco?"
        }
      ],
      "stream": true
    }'
  ```

  ```bash CLI
  ant messages create --stream --format jsonl <<'YAML'
  model: claude-opus-5
  max_tokens: 1024
  tools:
    - name: get_weather
      description: Get the current weather in a given location
      input_schema:
        type: object
        properties:
          location:
            type: string
            description: The city and state, e.g. San Francisco, CA
        required:
          - location
  tool_choice:
    type: any
  messages:
    - role: user
      content: What is the weather like in San Francisco?
  YAML
  ```

  ```python Python
  import anthropic

  client = anthropic.Anthropic()

  tools = [
      {
          "name": "get_weather",
          "description": "Get the current weather in a given location",
          "input_schema": {
              "type": "object",
              "properties": {
                  "location": {
                      "type": "string",
                      "description": "The city and state, e.g. San Francisco, CA",
                  }
              },
              "required": ["location"],
          },
      }
  ]

  with client.messages.stream(
      model="claude-opus-5",
      max_tokens=1024,
      tools=tools,
      tool_choice={"type": "any"},
      messages=[
          {"role": "user", "content": "What is the weather like in San Francisco?"}
      ],
  ) as stream:
      for text in stream.text_stream:
          print(text, end="", flush=True)
  ```

  ```typescript TypeScript
  import Anthropic from "@anthropic-ai/sdk";

  const client = new Anthropic();

  const tools: Anthropic.Tool[] = [
    {
      name: "get_weather",
      description: "Get the current weather in a given location",
      input_schema: {
        type: "object",
        properties: {
          location: {
            type: "string",
            description: "The city and state, e.g. San Francisco, CA"
          }
        },
        required: ["location"]
      }
    }
  ];

  const stream = client.messages.stream({
    model: "claude-opus-5",
    max_tokens: 1024,
    tools: tools,
    tool_choice: { type: "any" },
    messages: [
      {
        role: "user",
        content: "What is the weather like in San Francisco?"
      }
    ]
  });

  for await (const event of stream) {
    if (event.type === "content_block_delta" && event.delta.type === "text_delta") {
      process.stdout.write(event.delta.text);
    }
  }
  ```

  ```csharp C#
  AnthropicClient client = new();

  var parameters = new MessageCreateParams
  {
      Model = Model.ClaudeOpus5,
      MaxTokens = 1024,
      Tools = [
          new ToolUnion(new Tool()
          {
              Name = "get_weather",
              Description = "Get the current weather in a given location",
              InputSchema = new InputSchema()
              {
                  Properties = new Dictionary<string, JsonElement>
                  {
                      ["location"] = JsonSerializer.SerializeToElement(new { type = "string", description = "The city and state, e.g. San Francisco, CA" }),
                  },
                  Required = ["location"],
              },
          }),
      ],
      ToolChoice = new ToolChoiceAny(),
      Messages = [new UserMessageParam { Content = "What is the weather like in San Francisco?" }]
  };

  await foreach (var msg in client.Messages.CreateStreaming(parameters))
  {
      Console.Write(msg);
  }
  ```

  ```go Go
  client := anthropic.NewClient()

  stream := client.Messages.NewStreaming(context.TODO(), anthropic.MessageNewParams{
  	Model:     anthropic.ModelClaudeOpus5,
  	MaxTokens: 1024,
  	Tools: []anthropic.ToolUnionParam{
  		{OfTool: &anthropic.ToolParam{
  			Name:        "get_weather",
  			Description: anthropic.String("Get the current weather in a given location"),
  			InputSchema: anthropic.ToolInputSchemaParam{
  				Properties: map[string]any{
  					"location": map[string]any{
  						"type":        "string",
  						"description": "The city and state, e.g. San Francisco, CA",
  					},
  				},
  				Required: []string{"location"},
  			},
  		}},
  	},
  	ToolChoice: anthropic.ToolChoiceUnionParam{OfAny: &anthropic.ToolChoiceAnyParam{}},
  	Messages: []anthropic.MessageParam{
  		anthropic.NewUserMessage(anthropic.NewTextBlock("What is the weather like in San Francisco?")),
  	},
  })

  for stream.Next() {
  	event := stream.Current()
  	switch eventVariant := event.AsAny().(type) {
  	case anthropic.ContentBlockDeltaEvent:
  		switch deltaVariant := eventVariant.Delta.AsAny().(type) {
  		case anthropic.TextDelta:
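  			fmt.Print(deltaVariant.Text)
  		case anthropic.InputJSONDelta:
  			// The tool input arrives as partial JSON, not as text.
  			fmt.Print(deltaVariant.PartialJSON)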
  		}
  	}
  }
  if err := stream.Err(); err != nil {
  	log.Fatal(err)
  }
  ```

  ```java Java
  AnthropicClient client = AnthropicOkHttpClient.fromEnv();

  MessageCreateParams params = MessageCreateParams.builder()
      .model(Model.CLAUDE_OPUS_5)
      .maxTokens(1024L)
      .addTool(Tool.builder()
          .name("get_weather")
          .description("Get the current weather in a given location")
          .inputSchema(Tool.InputSchema.builder()
              .properties(JsonValue.from(Map.of(
                  "location", Map.of(
                      "type", "string",
                      "description", "The city and state, e.g. San Francisco, CA"
                  )
              )))
              .putAdditionalProperty("required", JsonValue.from(List.of("location")))
              .build())
          .build())
      .toolChoice(ToolChoice.ofAny(ToolChoiceAny.builder().build()))
      .addUserMessage("What is the weather like in San Francisco?")
      .build();

  try (var streamResponse = client.messages().createStreaming(params)) {
      streamResponse.stream().forEach(event -> {
          event.contentBlockDelta().ifPresent(deltaEvent ->
              deltaEvent.delta().text().ifPresent(textDelta ->
                  System.out.print(textDelta.text())
              )
          );
      });
  }
  ```

  ```php PHP
  $client = new Client();

  $stream = $client->messages->createStream(
      maxTokens: 1024,
      messages: [
          ['role' => 'user', 'content' => 'What is the weather like in San Francisco?']
      ],
      model: Model::CLAUDE_OPUS_5,
      toolChoice: ['type' => 'any'],
      tools: [
          [
              'name' => 'get_weather',
              'description' => 'Get the current weather in a given location',
              'input_schema' => [
                  'type' => 'object',
                  'properties' => [
                      'location' => [
                          'type' => 'string',
                          'description' => 'The city and state, e.g. San Francisco, CA'
                      ]
                  ],
                  'required' => ['location']
              ]
          ]
      ],
  );

  foreach ($stream as $message) {
      echo $message;
  }
  ```

  ```ruby Ruby
  require "anthropic"

  client = Anthropic::Client.new

  tools = [
    {
      name: "get_weather",
      description: "Get the current weather in a given location",
      input_schema: {
        type: "object",
        properties: {
          location: {
            type: "string",
            description: "The city and state, e.g. San Francisco, CA"
          }
        },
        required: ["location"]
      }
    }
  ]

  stream = client.messages.stream(
    model: Anthropic::Model::CLAUDE_OPUS_5,
    max_tokens: 1024,
    tools: tools,
    tool_choice: { type: "any" },
    messages: [
      { role: "user", content: "What is the weather like in San Francisco?" }
    ]
  )

  stream.text.each { |text| print(text) }
  ```

  ```rust Rust
  // cargo add anthropic schemars --features anthropic/schemars
  #[derive(JsonSchema)]
  struct GetWeather {
      /// The city and state, e.g. San Francisco, CA
      location: String,
  }

  let client = anthropic::Client::from_env()?;

  let tool = Tool::for_type::<GetWeather>("get_weather")
      .description("Get the current weather in a given location");

  let question = MessageParam::user("What is the weather like in San Francisco?");
  let params = MessageCreateParams::new(Model::ClaudeOpus5, [question], 1024)
      .add_tool(tool)
      .tool_choice(ToolChoice::any());

  let mut stream = client.messages().create_stream(params).await?;
  while let Some(event) = stream.try_next().await? {
      if let Some(text) = event.text_delta() {
          print!("{text}");
          stdout().flush()?;
      }
  }
  ```
</CodeGroup>

```sse Response
event: message_start
data: {"type":"message_start","message":{"id":"msg_014p7gG3wDgGV9EUtLvnow3U","type":"message","role":"assistant","model":"claude-opus-5","stop_sequence":null,"usage":{"input_tokens":472,"output_tokens":2},"content":[],"stop_reason":null}}

event: content_block_start
data: {"type":"content_block_start","index":0,"content_block":{"type":"text","text":""}}

event: ping
data: {"type": "ping"}

event: content_block_delta
data: {"type":"content_block_delta","index":0,"delta":{"type":"text_delta","text":"Okay"}}

event: content_block_delta
data: {"type":"content_block_delta","index":0,"delta":{"type":"text_delta","text":","}}

event: content_block_delta
data: {"type":"content_block_delta","index":0,"delta":{"type":"text_delta","text":" let"}}

event: content_block_delta
data: {"type":"content_block_delta","index":0,"delta":{"type":"text_delta","text":"'s"}}

event: content_block_delta
data: {"type":"content_block_delta","index":0,"delta":{"type":"text_delta","text":" check"}}

event: content_block_delta
data: {"type":"content_block_delta","index":0,"delta":{"type":"text_delta","text":" the"}}

event: content_block_delta
data: {"type":"content_block_delta","index":0,"delta":{"type":"text_delta","text":" weather"}}

event: content_block_delta
data: {"type":"content_block_delta","index":0,"delta":{"type":"text_delta","text":" for"}}

event: content_block_delta
data: {"type":"content_block_delta","index":0,"delta":{"type":"text_delta","text":" San"}}

event: content_block_delta
data: {"type":"content_block_delta","index":0,"delta":{"type":"text_delta","text":" Francisco"}}

event: content_block_delta
data: {"type":"content_block_delta","index":0,"delta":{"type":"text_delta","text":","}}

event: content_block_delta
data: {"type":"content_block_delta","index":0,"delta":{"type":"text_delta","text":" CA"}}

event: content_block_delta
data: {"type":"content_block_delta","index":0,"delta":{"type":"text_delta","text":":"}}

event: content_block_stop
data: {"type":"content_block_stop","index":0}

event: content_block_start
data: {"type":"content_block_start","index":1,"content_block":{"type":"tool_use","id":"toolu_01T1x1fJ34qAmk2tNTrN7Up6","name":"get_weather","input":{}}}

event: content_block_delta
data: {"type":"content_block_delta","index":1,"delta":{"type":"input_json_delta","partial_json":""}}

event: content_block_delta
data: {"type":"content_block_delta","index":1,"delta":{"type":"input_json_delta","partial_json":"{\"location\":"}}

event: content_block_delta
data: {"type":"content_block_delta","index":1,"delta":{"type":"input_json_delta","partial_json":" \"San"}}

event: content_block_delta
data: {"type":"content_block_delta","index":1,"delta":{"type":"input_json_delta","partial_json":" Francisc"}}

event: content_block_delta
data: {"type":"content_block_delta","index":1,"delta":{"type":"input_json_delta","partial_json":"o,"}}

event: content_block_delta
data: {"type":"content_block_delta","index":1,"delta":{"type":"input_json_delta","partial_json":" CA\"}"}}

event: content_block_stop
data: {"type":"content_block_stop","index":1}

event: message_delta
data: {"type":"message_delta","delta":{"stop_reason":"tool_use","stop_sequence":null},"usage":{"output_tokens":89}}

event: message_stop
data: {"type":"message_stop"}
```
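
Each `partial_json` value in this response is a fragment that isn't valid JSON on its own, so you can accumulate the fragments and parse the tool input once its block ends. The following is a minimal sketch of that accumulation. It assumes each SSE `data` line has already been parsed into a dictionary, and `collect_tool_calls` is a hypothetical helper, not an SDK function.

```python
import json


def collect_tool_calls(events):
    """Hypothetical helper: rebuild complete tool_use blocks from parsed events."""
    pending = {}  # block index -> (tool_use block, list of JSON fragments)
    calls = []
    for event in events:
        if event["type"] == "content_block_start":
            block = event["content_block"]
            if block["type"] == "tool_use":
                pending[event["index"]] = (block, [])
        elif event["type"] == "content_block_delta":
            delta = event["delta"]
            if delta["type"] == "input_json_delta" and event["index"] in pending:
                pending[event["index"]][1].append(delta["partial_json"])
        elif event["type"] == "content_block_stop" and event["index"] in pending:
            block, fragments = pending.pop(event["index"])
            raw = "".join(fragments)
            # Parse only now; treat an empty buffer as an empty input object.
            calls.append({**block, "input": json.loads(raw) if raw else {}})
    return calls


# The tool_use events from the sample response.
fragments = ["", '{"location":', ' "San', " Francisc", "o,", ' CA"}']
events = [
    {
        "type": "content_block_start",
        "index": 1,
        "content_block": {
            "type": "tool_use",
            "id": "toolu_01T1x1fJ34qAmk2tNTrN7Up6",
            "name": "get_weather",
            "input": {},
        },
    },
    *[
        {
            "type": "content_block_delta",
            "index": 1,
            "delta": {"type": "input_json_delta", "partial_json": part},
        }
        for part in fragments
    ],
    {"type": "content_block_stop", "index": 1},
]

print(collect_tool_calls(events)[0]["input"])  # {'location': 'San Francisco, CA'}
```

Keying the buffers by `index` keeps the fragments separate when a response contains more than one tool call.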

### Streaming request with thinking

This request streams a response with [adaptive thinking](https://platform.claude.com/docs/en/build-with-claude/thinking/adaptive). It sets `display: "summarized"` to get a summary of Claude’s reasoning, which [many models omit by default](https://platform.claude.com/docs/en/build-with-claude/thinking/reference/configuration#display-defaults-by-model).

<CodeGroup>
  ```bash cURL
  curl https://api.anthropic.com/v1/messages \
    -H "x-api-key: $ANTHROPIC_API_KEY" \
    -H "anthropic-version: 2026-10-21" \
    -H "content-type: application/json" \
    -d '{
      "model": "claude-opus-5-6",
      "max_tokens": 20000,
      "stream": true,
      "thinking": {
        "type": "adaptive",
        "display": "summarized"
      },
      "messages": [
        {
          "role": "user",
          "content": "Plan a no-downtime move of a 2 TB orders table."
        }
      ]
    }'
  ```

  ```bash CLI
  ant messages create --stream --format jsonl \
    --model claude-opus-5-6 \
    --max-tokens 20000 \
    --thinking '{type: adaptive, display: summarized}' \
    --message '{role: user, content: Plan a no-downtime move of a 2 TB orders table.}'
  ```

  ```python Python
  client = anthropic.Anthropic()

  with client.messages.stream(
      model="claude-opus-5-6",
      max_tokens=20000,
      thinking={"type": "adaptive", "display": "summarized"},
      messages=[
          {
              "role": "user",
              "content": "Plan a no-downtime move of a 2 TB orders table.",
          }
      ],
  ) as stream:
      for event in stream:
          if event.type == "content_block_delta":
              delta = event.delta
              match delta.type:
                  case "thinking_delta":
                      print(delta.thinking, end="", flush=True)
                  case "text_delta":
                      print(delta.text, end="", flush=True)
  ```

  ```typescript TypeScript
  const client = new Anthropic();

  const stream = client.messages.stream({
    model: "claude-opus-5-6",
    max_tokens: 20000,
    thinking: { type: "adaptive", display: "summarized" },
    messages: [
      {
        role: "user",
        content: "Plan a no-downtime move of a 2 TB orders table."
      }
    ]
  });

  for await (const event of stream) {
    if (event.type === "content_block_delta") {
      switch (event.delta.type) {
        case "thinking_delta":
          process.stdout.write(event.delta.thinking);
          break;
        case "text_delta":
          process.stdout.write(event.delta.text);
          break;
      }
    }
  }
  ```

  ```csharp C#
  using Anthropic;
  using Anthropic.Models.Messages;

  AnthropicClient client = new();

  var parameters = new MessageCreateParams
  {
      Model = Model.ClaudeOpus5_6,
      MaxTokens = 20000,
      Thinking = new ThinkingConfigAdaptive { Display = Display.Summarized },
      Messages = [new UserMessageParam { Content = "Plan a no-downtime move of a 2 TB orders table." }]
  };

  await foreach (var msg in client.Messages.CreateStreaming(parameters))
  {
      Console.Write(msg);
  }
  ```

  ```go Go
  client := anthropic.NewClient()

  stream := client.Messages.NewStreaming(context.TODO(), anthropic.MessageNewParams{
  	Model:     anthropic.ModelClaudeOpus5_6,
  	MaxTokens: 20000,
  	Thinking: anthropic.ThinkingConfigParamUnion{
  		OfAdaptive: &anthropic.ThinkingConfigAdaptiveParam{
  			Display: anthropic.ThinkingConfigAdaptiveDisplaySummarized,
  		},
  	},
  	Messages: []anthropic.MessageParam{
  		anthropic.NewUserMessage(anthropic.NewTextBlock("Plan a no-downtime move of a 2 TB orders table.")),
  	},
  })

  for stream.Next() {
  	event := stream.Current()
  	switch eventVariant := event.AsAny().(type) {
  	case anthropic.ContentBlockDeltaEvent:
  		switch deltaVariant := eventVariant.Delta.AsAny().(type) {
  		case anthropic.ThinkingDelta:
  			fmt.Print(deltaVariant.Thinking)
  		case anthropic.TextDelta:
  			fmt.Print(deltaVariant.Text)
  		}
  	}
  }
  if err := stream.Err(); err != nil {
  	log.Fatal(err)
  }
  ```

  ```java Java
  AnthropicClient client = AnthropicOkHttpClient.fromEnv();

  MessageCreateParams params = MessageCreateParams.builder()
      .model(Model.CLAUDE_OPUS_5_6)
      .maxTokens(20000L)
      .thinking(ThinkingConfigAdaptive.builder()
          .display(ThinkingConfigAdaptive.Display.SUMMARIZED)
          .build())
      .addUserMessage("Plan a no-downtime move of a 2 TB orders table.")
      .build();

  try (var streamResponse = client.messages().createStreaming(params)) {
      streamResponse.stream().forEach(event -> {
          event.contentBlockDelta().ifPresent(deltaEvent -> {
              deltaEvent.delta().thinking().ifPresent(thinkingDelta ->
                  IO.print(thinkingDelta.thinking())
              );
              deltaEvent.delta().text().ifPresent(textDelta ->
                  IO.print(textDelta.text())
              );
          });
      });
  }
  ```

  ```php PHP
  $client = new Client();

  $stream = $client->messages->createStream(
      maxTokens: 20000,
      messages: [
          ['role' => 'user', 'content' => 'Plan a no-downtime move of a 2 TB orders table.']
      ],
      model: Model::CLAUDE_OPUS_5_6,
      thinking: ['type' => 'adaptive', 'display' => 'summarized'],
  );

  foreach ($stream as $message) {
      echo $message;
  }
  ```

  ```ruby Ruby
  client = Anthropic::Client.new

  stream = client.messages.stream(
    model: "claude-opus-5-6",
    max_tokens: 20000,
    thinking: { type: "adaptive", display: "summarized" },
    messages: [
      { role: "user", content: "Plan a no-downtime move of a 2 TB orders table." }
    ]
  )

  stream.each do |event|
    if event.is_a?(Anthropic::Models::RawContentBlockDeltaEvent)
      delta = event.delta
      case delta
      when Anthropic::Models::ThinkingDelta
        print(delta.thinking)
      when Anthropic::Models::TextDelta
        print(delta.text)
      end
    end
  end
  ```

  ```rust Rust
  use std::io::{Write, stdout};

  use anthropic::types::messages::{
      ContentBlockDelta, MessageCreateParams, MessageParam, MessageStreamEvent, Model,
      ThinkingConfigAdaptive, ThinkingDisplayMode,
  };

  let client = anthropic::Client::from_env()?;

  let question = MessageParam::user("Plan a no-downtime move of a 2 TB orders table.");
  let params = MessageCreateParams::new(Model::ClaudeOpus5_6, [question], 20_000)
      .thinking(ThinkingConfigAdaptive::new().display(ThinkingDisplayMode::Summarized));

  let mut stream = client.messages().create_stream(params).await?;
  while let Some(event) = stream.try_next().await? {
      if let MessageStreamEvent::ContentBlockDelta(event) = event {
          match event.delta {
              ContentBlockDelta::Thinking(delta) => print!("{}", delta.thinking),
              ContentBlockDelta::Text(delta) => print!("{}", delta.text),
              _ => {}
          }
          stdout().flush()?;
      }
  }
  ```
</CodeGroup>

Claude determines whether to think. When it thinks, the thinking block streams before the text, as in this shortened response:

```sse Response
event: message_start
data: {"type": "message_start", "message": {"id": "msg_01...", "type": "message", "role": "assistant", "content": [], "model": "claude-opus-5-6", "stop_reason": null, "stop_sequence": null}}

event: content_block_start
data: {"type": "content_block_start", "index": 0, "content_block": {"type": "thinking", "thinking": "", "signature": ""}}

event: content_block_delta
data: {"type": "content_block_delta", "index": 0, "delta": {"type": "thinking_delta", "thinking": "I need to plan a zero-downtime move of the 2TB orders table, but the database and target aren't specified. I'll state my assumptions and lay out a plan with branches for the likely cases."}}

event: content_block_delta
data: {"type": "content_block_delta", "index": 0, "delta": {"type": "signature_delta", "signature": "EqQBCgIYAhIM1gbcDa9GJwZA2b3hGgxBdjrkzLoky3dl1pkiMOYds..."}}

event: content_block_stop
data: {"type": "content_block_stop", "index": 0}

event: content_block_start
data: {"type": "content_block_start", "index": 1, "content_block": {"type": "text", "text": ""}}

event: content_block_delta
data: {"type": "content_block_delta", "index": 1, "delta": {"type": "text_delta", "text": "# No-downtime move of a 2 TB orders table\n\nI'm assuming Postgres or MySQL..."}}

event: content_block_stop
data: {"type": "content_block_stop", "index": 1}

event: message_delta
data: {"type": "message_delta", "delta": {"stop_reason": "end_turn", "stop_sequence": null}}

event: message_stop
data: {"type": "message_stop"}
```

On Claude Opus 5.6 and Claude Sonnet 5.6, the summary [arrives after the reasoning ends](https://platform.claude.com/docs/en/build-with-claude/thinking/reference/blocks#summaries-that-dont-stream), so expect a pause before it. Any `thinking_delta` events during the pause are empty.
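
One way to handle the pause is to show a status as soon as the thinking block opens and ignore empty deltas until the summary arrives. This is a minimal sketch, assuming events are already parsed into dictionaries. The `display_updates` helper, its labels, and the sample strings are hypothetical.

```python
def display_updates(events):
    """Hypothetical helper: yield (label, text) pairs worth showing to a user."""
    for event in events:
        if event["type"] == "content_block_start":
            if event["content_block"]["type"] == "thinking":
                # Give immediate feedback, because the summary may arrive later.
                yield ("status", "Thinking...")
        elif event["type"] == "content_block_delta":
            delta = event["delta"]
            if delta["type"] == "thinking_delta" and delta["thinking"]:
                yield ("thinking", delta["thinking"])  # empty deltas are skipped
            elif delta["type"] == "text_delta":
                yield ("text", delta["text"])


def delta_event(index, delta):
    """Build a content_block_delta event for the sample data."""
    return {"type": "content_block_delta", "index": index, "delta": delta}


events = [
    {
        "type": "content_block_start",
        "index": 0,
        "content_block": {"type": "thinking", "thinking": "", "signature": ""},
    },
    delta_event(0, {"type": "thinking_delta", "thinking": ""}),
    delta_event(0, {"type": "thinking_delta", "thinking": "Plan the move."}),
    delta_event(0, {"type": "signature_delta", "signature": "sample"}),
    delta_event(1, {"type": "text_delta", "text": "Step 1"}),
]

for label, text in display_updates(events):
    print(f"{label}: {text}")
```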

### Streaming request with web search tool use

This request asks Claude to search the web for current weather information.

<CodeGroup>
  ```bash cURL
  curl https://api.anthropic.com/v1/messages \
    -H "x-api-key: $ANTHROPIC_API_KEY" \
    -H "anthropic-version: 2026-10-21" \
    -H "content-type: application/json" \
    -d '{
      "model": "claude-opus-5-6",
      "max_tokens": 1024,
      "stream": true,
      "tools": [
        {
          "type": "web_search_20250305",
          "name": "web_search",
          "max_uses": 5
        }
      ],
      "messages": [
        {
          "role": "user",
          "content": "What is the weather like in New York City today?"
        }
      ]
    }'
  ```

  ```bash CLI
  ant messages create --stream --format jsonl \
    --model claude-opus-5-6 \
    --max-tokens 1024 \
    --tool '{type: web_search_20250305, name: web_search, max_uses: 5}' \
    --message '{role: user, content: What is the weather like in New York City today?}'
  ```

  ```python Python
  client = anthropic.Anthropic()

  with client.messages.stream(
      model="claude-opus-5-6",
      max_tokens=1024,
      tools=[{"type": "web_search_20250305", "name": "web_search", "max_uses": 5}],
      messages=[
          {"role": "user", "content": "What is the weather like in New York City today?"}
      ],
  ) as stream:
      for text in stream.text_stream:
          print(text, end="", flush=True)
  ```

  ```typescript TypeScript
  const client = new Anthropic();

  const stream = client.messages.stream({
    model: "claude-opus-5-6",
    max_tokens: 1024,
    tools: [{ type: "web_search_20250305", name: "web_search", max_uses: 5 }],
    messages: [{ role: "user", content: "What is the weather like in New York City today?" }]
  });

  for await (const event of stream) {
    if (event.type === "content_block_delta" && event.delta.type === "text_delta") {
      process.stdout.write(event.delta.text);
    }
  }
  ```

  ```csharp C#
  using Anthropic;
  using Anthropic.Models.Messages;

  AnthropicClient client = new();

  var parameters = new MessageCreateParams
  {
      Model = Model.ClaudeOpus5_6,
      MaxTokens = 1024,
      Tools = [new ToolUnion(new WebSearchTool20250305() { MaxUses = 5 })],
      Messages = [new UserMessageParam { Content = "What is the weather like in New York City today?" }]
  };

  await foreach (var msg in client.Messages.CreateStreaming(parameters))
  {
      Console.Write(msg);
  }
  ```

  ```go Go
  client := anthropic.NewClient()

  stream := client.Messages.NewStreaming(context.TODO(), anthropic.MessageNewParams{
  	Model:     anthropic.ModelClaudeOpus5_6,
  	MaxTokens: 1024,
  	Tools: []anthropic.ToolUnionParam{
  		{
  			OfWebSearchTool20250305: &anthropic.WebSearchTool20250305Param{
  				MaxUses: anthropic.Int(5),
  			},
  		},
  	},
  	Messages: []anthropic.MessageParam{
  		anthropic.NewUserMessage(anthropic.NewTextBlock("What is the weather like in New York City today?")),
  	},
  })

  for stream.Next() {
  	event := stream.Current()
  	switch eventVariant := event.AsAny().(type) {
  	case anthropic.ContentBlockDeltaEvent:
  		switch deltaVariant := eventVariant.Delta.AsAny().(type) {
  		case anthropic.TextDelta:
  			fmt.Print(deltaVariant.Text)
  		}
  	}
  }
  if err := stream.Err(); err != nil {
  	log.Fatal(err)
  }
  ```

  ```java Java
  AnthropicClient client = AnthropicOkHttpClient.fromEnv();

  MessageCreateParams params = MessageCreateParams.builder()
      .model(Model.CLAUDE_OPUS_5_6)
      .maxTokens(1024L)
      .addTool(WebSearchTool20250305.builder()
          .maxUses(5L)
          .build())
      .addUserMessage("What is the weather like in New York City today?")
      .build();

  try (var streamResponse = client.messages().createStreaming(params)) {
      streamResponse.stream().forEach(event -> {
          event.contentBlockDelta().ifPresent(deltaEvent ->
              deltaEvent.delta().text().ifPresent(textDelta ->
                  System.out.print(textDelta.text())
              )
          );
      });
  }
  ```

  ```php PHP
  $client = new Client();

  $stream = $client->messages->createStream(
      maxTokens: 1024,
      messages: [
          ['role' => 'user', 'content' => 'What is the weather like in New York City today?']
      ],
      model: 'claude-opus-5-6',
      tools: [
          ['type' => 'web_search_20250305', 'name' => 'web_search', 'max_uses' => 5]
      ],
  );

  foreach ($stream as $message) {
      echo $message;
  }
  ```

  ```ruby Ruby
  client = Anthropic::Client.new

  stream = client.messages.stream(
    model: Anthropic::Model::CLAUDE_OPUS_5_6,
    max_tokens: 1024,
    tools: [
      {
        type: "web_search_20250305",
        name: "web_search",
        max_uses: 5
      }
    ],
    messages: [
      {
        role: "user",
        content: "What is the weather like in New York City today?"
      }
    ]
  )

  stream.text.each { |text| print(text) }
  ```

  ```rust Rust
  use std::io::{Write, stdout};

  use anthropic::types::messages::{
      MessageCreateParams, MessageParam, Model, WebSearchTool20250305,
  };

  let client = anthropic::Client::from_env()?;

  let question = MessageParam::user("What is the weather like in New York City today?");
  let params = MessageCreateParams::new(Model::ClaudeOpus5_6, [question], 1024)
      .add_tool(WebSearchTool20250305::new().max_uses(5));

  let mut stream = client.messages().create_stream(params).await?;
  while let Some(event) = stream.try_next().await? {
      if let Some(text) = event.text_delta() {
          print!("{text}");
          stdout().flush()?;
      }
  }
  ```
</CodeGroup>

```sse Response
event: message_start
data: {"type":"message_start","message":{"id":"msg_01G...","type":"message","role":"assistant","model":"claude-opus-5-6","content":[],"stop_reason":null,"stop_sequence":null,"usage":{"input_tokens":2679,"cache_creation_input_tokens":0,"cache_read_input_tokens":0,"output_tokens":3}}}

event: content_block_start
data: {"type":"content_block_start","index":0,"content_block":{"type":"text","text":""}}

event: content_block_delta
data: {"type":"content_block_delta","index":0,"delta":{"type":"text_delta","text":"I'll check"}}

event: content_block_delta
data: {"type":"content_block_delta","index":0,"delta":{"type":"text_delta","text":" the current weather in New York City for you"}}

event: ping
data: {"type": "ping"}

event: content_block_delta
data: {"type":"content_block_delta","index":0,"delta":{"type":"text_delta","text":"."}}

event: content_block_stop
data: {"type":"content_block_stop","index":0}

event: content_block_start
data: {"type":"content_block_start","index":1,"content_block":{"type":"server_tool_use","id":"srvtoolu_014hJH82Qum7Td6UV8gDXThB","name":"web_search","input":{}}}

event: content_block_delta
data: {"type":"content_block_delta","index":1,"delta":{"type":"input_json_delta","partial_json":""}}

event: content_block_delta
data: {"type":"content_block_delta","index":1,"delta":{"type":"input_json_delta","partial_json":"{\"query"}}

event: content_block_delta
data: {"type":"content_block_delta","index":1,"delta":{"type":"input_json_delta","partial_json":"\":"}}

event: content_block_delta
data: {"type":"content_block_delta","index":1,"delta":{"type":"input_json_delta","partial_json":" \"weather"}}

event: content_block_delta
data: {"type":"content_block_delta","index":1,"delta":{"type":"input_json_delta","partial_json":" NY"}}

event: content_block_delta
data: {"type":"content_block_delta","index":1,"delta":{"type":"input_json_delta","partial_json":"C to"}}

event: content_block_delta
data: {"type":"content_block_delta","index":1,"delta":{"type":"input_json_delta","partial_json":"day\"}"}}

event: content_block_stop
data: {"type":"content_block_stop","index":1 }

event: content_block_start
data: {"type":"content_block_start","index":2,"content_block":{"type":"web_search_tool_result","tool_use_id":"srvtoolu_014hJH82Qum7Td6UV8gDXThB","content":[{"type":"web_search_result","title":"Weather in New York City in May 2025 (New York) - detailed Weather Forecast for a month","url":"https://world-weather.info/forecast/usa/new_york/may-2025/","encrypted_content":"Ev0DCioIAxgCIiQ3NmU4ZmI4OC1k...","page_age":null},...]}}

event: content_block_stop
data: {"type":"content_block_stop","index":2}

event: content_block_start
data: {"type":"content_block_start","index":3,"content_block":{"type":"text","text":""}}

event: content_block_delta
data: {"type":"content_block_delta","index":3,"delta":{"type":"text_delta","text":"Here's the current weather information for New York"}}

event: content_block_delta
data: {"type":"content_block_delta","index":3,"delta":{"type":"text_delta","text":" City:\n\n# Weather"}}

event: content_block_delta
data: {"type":"content_block_delta","index":3,"delta":{"type":"text_delta","text":" in New York City"}}

event: content_block_delta
data: {"type":"content_block_delta","index":3,"delta":{"type":"text_delta","text":"\n\n"}}

...

event: content_block_stop
data: {"type":"content_block_stop","index":17}

event: message_delta
data: {"type":"message_delta","delta":{"stop_reason":"end_turn","stop_sequence":null},"usage":{"input_tokens":10682,"cache_creation_input_tokens":0,"cache_read_input_tokens":0,"output_tokens":510,"server_tool_use":{"web_search_requests":1}}}

event: message_stop
data: {"type":"message_stop"}
```
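
In this response, the search results arrive whole in the `content_block_start` event of the `web_search_tool_result` block, with no deltas, and the search count appears in the `usage` of `message_delta`. A minimal sketch of reading both, assuming events are already parsed into dictionaries (`summarize_search_stream` is a hypothetical helper):

```python
def summarize_search_stream(events):
    """Hypothetical helper: collect source URLs, answer text, and search count."""
    urls, text, searches = [], [], 0
    for event in events:
        if event["type"] == "content_block_start":
            block = event["content_block"]
            # Assumption: anything other than a list carries no results to read.
            if block["type"] == "web_search_tool_result" and isinstance(
                block["content"], list
            ):
                urls.extend(result["url"] for result in block["content"])
        elif event["type"] == "content_block_delta":
            if event["delta"]["type"] == "text_delta":
                text.append(event["delta"]["text"])
        elif event["type"] == "message_delta":
            tool_usage = event.get("usage", {}).get("server_tool_use", {})
            searches = tool_usage.get("web_search_requests", searches)
    return {"urls": urls, "text": "".join(text), "searches": searches}


# A trimmed subset of the sample response.
events = [
    {
        "type": "content_block_start",
        "index": 2,
        "content_block": {
            "type": "web_search_tool_result",
            "content": [
                {
                    "type": "web_search_result",
                    "url": "https://world-weather.info/forecast/usa/new_york/may-2025/",
                }
            ],
        },
    },
    {
        "type": "content_block_delta",
        "index": 3,
        "delta": {"type": "text_delta", "text": " in New York City"},
    },
    {
        "type": "message_delta",
        "delta": {"stop_reason": "end_turn", "stop_sequence": None},
        "usage": {"server_tool_use": {"web_search_requests": 1}},
    },
]

print(summarize_search_stream(events))
```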

## Error recovery

### Claude 4.5 and earlier

For Claude 4.5 and earlier models, if a network issue, timeout, or other error interrupts a streaming request, you can resume from where the stream stopped instead of regenerating the entire response.

The basic recovery strategy has three steps:

1. **Capture the partial response:** Save all content that was successfully received before the error occurred.
2. **Construct a continuation request:** Create a new API request that includes the partial assistant response as the beginning of a new assistant message.
3. **Resume streaming:** Continue receiving the rest of the response from where it was interrupted.
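
Step 2 can be sketched as a function that appends the captured text as a final assistant message. It assumes the original request ends with a user message and that the captured content is plain text. `build_prefill_continuation` and the sample strings are hypothetical.

```python
def build_prefill_continuation(request, partial_text):
    """Hypothetical helper: start a new assistant message with the partial text."""
    # Assumption: trailing whitespace should be removed from the final assistant turn.
    partial = partial_text.rstrip()
    if not partial:
        return request  # nothing was received, so resend the original request
    continuation = {"role": "assistant", "content": partial}
    # Build a new request so the original stays unchanged.
    return {**request, "messages": [*request["messages"], continuation]}


request = {
    "model": "claude-haiku-4-5-20251001",
    "max_tokens": 1024,
    "stream": True,
    "messages": [{"role": "user", "content": "Explain server-sent events."}],
}

retry = build_prefill_continuation(request, "Server-sent events let a server ")
print(retry["messages"][-1])
```

To assemble the full response, join the trimmed partial text with the text streamed by the continuation request.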

### Claude 4.6 and later

For Claude 4.6 and later models, the same capture-and-resume strategy applies, but step 2 changes: instead of placing the partial response in an assistant message, add a user message that instructs the model to continue from where it left off.

1. **Capture the partial response:** Save all content that was successfully received before the error occurred.
2. **Construct a continuation request:** Create a new API request with a user message containing the partial response and an instruction to continue, for example:
   ```text Sample prompt wrap
   Your previous response was interrupted and ended with [previous_response]. Continue from where you left off.
   ```
3. **Resume streaming:** Continue receiving the rest of the response from where it was interrupted.
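
These steps can be sketched as a retry loop that uses the sample prompt. To stay self-contained, the sketch takes a hypothetical `stream_text` callable that yields text chunks and raises `ConnectionError` when interrupted. With the Python SDK, you would wrap its streaming call and catch `anthropic.APIError` and `httpx2.TransportError` (for a dropped connection) instead.

```python
def stream_with_recovery(stream_text, messages, max_attempts=3):
    """Hypothetical helper: capture partial text and ask the model to continue."""
    received = ""
    request_messages = messages
    for _ in range(max_attempts):
        try:
            for chunk in stream_text(request_messages):
                received += chunk  # step 1: keep everything received so far
            return received
        except ConnectionError:  # how the stand-in stream reports an interruption
            if received:
                # Step 2: put the partial response in a user message.
                prompt = (
                    "Your previous response was interrupted and ended with "
                    f"{received}. Continue from where you left off."
                )
                request_messages = [*messages, {"role": "user", "content": prompt}]
    raise RuntimeError("Stream did not complete")


def flaky_stream(messages):
    """Stand-in stream that drops on the first request and finishes on the second."""
    if len(messages) == 1:
        yield "Hello, "
        raise ConnectionError("stream dropped")
    yield "world"


original = [{"role": "user", "content": "Say hello to the world."}]
print(stream_with_recovery(flaky_stream, original))  # Hello, world
```

Because the continuation is generated from an instruction, check the point where the two parts join for repeated or missing words.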

### Error recovery best practices

1. **Use SDK features:** Rely on the SDK’s built-in message accumulation and error handling.
2. **Handle content types:** Messages can contain multiple content blocks (`text`, `tool_use`, `thinking`). Tool use and thinking blocks can’t be partially recovered, so resume streaming from the most recent text block.

A stream with [structured outputs](https://platform.claude.com/docs/en/build-with-claude/structured-outputs) or strict tools is the exception. If it’s interrupted, don’t continue from the partial output. Discard it and send the request again.
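
These rules can be sketched as one check that picks the resume point. It assumes you accumulated the received content blocks in order, and `resume_point` and its `strict_output` flag (true for structured outputs or strict tools) are hypothetical names.

```python
def resume_point(blocks, strict_output=False):
    """Hypothetical helper: return text to continue from, or None to resend."""
    if strict_output:
        return None  # discard partial output and send the request again
    # Skip tool_use and thinking blocks, which can't be partially recovered.
    for block in reversed(blocks):
        if block["type"] == "text" and block["text"]:
            return block["text"]
    return None  # no text was received


received = [
    {"type": "thinking", "thinking": "Check the weather first."},
    {"type": "text", "text": "Okay, let's check the weather"},
    {"type": "tool_use", "name": "get_weather", "input": {}},  # interrupted here
]

print(resume_point(received))  # Okay, let's check the weather
print(resume_point(received, strict_output=True))  # None
```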

### If the request enables Resumable Messages

Resumable Messages are in beta. If the request enables them, two cases have their own steps:

* **The stream reaches `max_tokens` or the server timeout:** The stream ends with a stop reason. If the `message_delta` event has a resumption token, [resume the stream](https://platform.claude.com/docs/en/build-with-claude/resumption-responses#stream-events). To learn when the server timeout ends in a `timeout_error` instead, see [Server timeout](https://platform.claude.com/docs/en/build-with-claude/resumption-requests#server-timeout).
* **The stream fails on a request that sent a resumption token:** Send that request again with the same token. See [A resuming request fails or never returns](https://platform.claude.com/docs/en/build-with-claude/resumption-troubleshooting#a-resuming-request-fails-or-never-returns).
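
The two cases can be sketched as a small decision function. All names here are hypothetical: the sketch assumes you have already read the token sent with the request and any token in the `message_delta` event, and it doesn't show the request or event fields that carry them.

```python
def next_step(stream_failed, sent_token=None, new_token=None):
    """Hypothetical helper: return (action, token) for a resumable request."""
    if stream_failed:
        if sent_token is not None:
            return ("resend", sent_token)  # send the request again, same token
        return ("recover", None)  # assumption: use the standard recovery steps
    if new_token is not None:
        return ("resume", new_token)  # message_delta included a resumption token
    return ("done", None)


print(next_step(stream_failed=False, new_token="token-b"))  # ('resume', 'token-b')
print(next_step(stream_failed=True, sent_token="token-a"))  # ('resend', 'token-a')
```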

## Next steps

<CardGroup cols={2}>
  <Card title="Stop reasons and fallback" icon="list" href="https://platform.claude.com/docs/en/build-with-claude/handling-stop-reasons">
    Handle each `stop_reason` value once a stream completes.
  </Card>

  <Card title="Fine-grained tool streaming" icon="wrench" href="https://platform.claude.com/docs/en/agents-and-tools/tool-use/fine-grained-tool-streaming">
    Stream tool input JSON without server-side buffering for lower latency.
  </Card>

  <Card title="Thinking" icon="brain" href="https://platform.claude.com/docs/en/build-with-claude/thinking">
    Stream thinking output with `thinking_delta` and `signature_delta` events.
  </Card>

  <Card title="Batch processing" icon="stack" href="https://platform.claude.com/docs/en/build-with-claude/batch-processing">
    Process large volumes of requests asynchronously when you don’t need real-time responses.
  </Card>
</CardGroup>

## Availability

Message streaming is available on every model.

### API support

#### Claude API, [Amazon Bedrock](https://platform.claude.com/docs/en/build-with-claude/claude-in-amazon-bedrock), [Claude Platform on AWS](https://platform.claude.com/docs/en/build-with-claude/claude-platform-on-aws), [Claude Models on Google Cloud (Anthropic managed)](https://platform.claude.com/docs/en/build-with-claude/claude-models-on-google-cloud/anthropic-managed), [Claude Models on Google Cloud (Google managed)](https://platform.claude.com/docs/en/build-with-claude/claude-models-on-google-cloud/google-managed), [Microsoft Foundry](https://platform.claude.com/docs/en/build-with-claude/claude-in-microsoft-foundry)

| API | Status | Models |
| ----- | ----- | ----- |
| [Messages API](https://platform.claude.com/docs/en/build-with-claude/working-with-messages) | Available | [All models](https://platform.claude.com/docs/en/models/overview) |

#### [Amazon Bedrock (bedrock-runtime)](https://platform.claude.com/docs/en/build-with-claude/claude-on-amazon-bedrock-legacy)

| API | Status | Models |
| ----- | ----- | ----- |
| [Messages API](https://platform.claude.com/docs/en/build-with-claude/working-with-messages) | Available<sup>1</sup> | All models |

1. Amazon Bedrock’s `bedrock-runtime` endpoint does not stream plain server-sent events.