---
title: Task budgets
url: https://platform.claude.com/docs/en/build-with-claude/task-budgets
description: Give Claude an advisory token budget for the full agentic loop to help the model self-regulate on long agentic tasks.
featureMetadata:
  status: beta
  betaHeader: task-budgets-2026-03-13
  supportedModels:
    - claude-fable-5-2
    - claude-mythos-5-2
    - claude-fable-5-1
    - claude-mythos-5-1
    - claude-fable-5
    - claude-mythos-5
    - claude-mythos-preview
    - claude-opus-5-6
    - claude-opus-5-5
    - claude-opus-5
    - claude-sonnet-5-6
    - claude-sonnet-5-5
    - claude-haiku-5-5
    - claude-opus-4-8
    - claude-opus-4-7
  supportedPlatforms:
    Claude API: beta
    Claude Platform on AWS: beta
    Claude Models on Google Cloud (Anthropic managed): beta
    Claude Models on Google Cloud (Google managed): beta
    Microsoft Foundry: beta
---

Task budgets let you tell Claude how many tokens it has for a full agentic loop, including thinking, tool calls, tool results, and output. The model receives a running countdown and uses it to prioritize work and finish gracefully as the budget is consumed.

## When to use task budgets

Task budgets work best for agentic workflows where Claude makes multiple tool calls and decisions before it finishes its response and waits for the next user message. Use them when:

* You want Claude to self-regulate token spend on long-horizon tasks.
* You have a predictable per-task cost or latency target for Claude to pace against.
* You want the model to finish gracefully (summarize findings, report progress) as it approaches the budget rather than cutting off mid-action.

Task budgets complement the [effort parameter](https://platform.claude.com/docs/en/build-with-claude/effort): effort controls how thoroughly Claude reasons about each step, whereas a task budget sets an advisory limit on the total work Claude does across an agentic loop.

## Setting a task budget

Add `task_budget` to `output_config` and include the beta header:

<CodeGroup>
  ```bash cURL
  curl https://api.anthropic.com/v1/messages \
    -N \
    -H "x-api-key: $ANTHROPIC_API_KEY" \
    -H "anthropic-version: 2026-10-21" \
    -H "anthropic-beta: task-budgets-2026-03-13" \
    -H "content-type: application/json" \
    -d '{
      "model": "claude-opus-5-6",
      "max_tokens": 128000,
      "stream": true,
      "messages": [{
        "role": "user",
        "content": "Review the codebase and propose a refactor plan."
      }],
      "output_config": {
        "effort": "high",
        "task_budget": {"type": "tokens", "total": 64000}
      }
    }'
  ```

  ```bash CLI
  ant beta:messages create --beta task-budgets-2026-03-13 --stream <<'YAML'
  model: claude-opus-5-6
  max_tokens: 128000
  messages:
    - role: user
      content: Review the codebase and propose a refactor plan.
  output_config:
    effort: high
    task_budget:
      type: tokens
      total: 64000
  YAML
  ```

  ```python Python
  import anthropic

  client = anthropic.Anthropic()

  with client.beta.messages.stream(
      model="claude-opus-5-6",
      max_tokens=128000,
      output_config={
          "effort": "high",
          "task_budget": {"type": "tokens", "total": 64000},
      },
      messages=[
          {"role": "user", "content": "Review the codebase and propose a refactor plan."}
      ],
      betas=["task-budgets-2026-03-13"],
  ) as stream:
      response = stream.get_final_message()

  print(response.usage)
  ```

  ```typescript TypeScript
  import Anthropic from "@anthropic-ai/sdk";

  const client = new Anthropic();

  const stream = client.beta.messages.stream({
    model: "claude-opus-5-6",
    max_tokens: 128000,
    output_config: {
      effort: "high",
      task_budget: { type: "tokens", total: 64000 }
    },
    messages: [{ role: "user", content: "Review the codebase and propose a refactor plan." }],
    betas: ["task-budgets-2026-03-13"]
  });

  const response = await stream.finalMessage();
  console.log(response.usage);
  ```

  ```csharp C#
  using Anthropic;
  using Anthropic.Models.Beta.Messages;
  using Messages = Anthropic.Models.Messages;

  var client = new AnthropicClient();

  var responseUpdates = client.Beta.Messages.CreateStreaming(new MessageCreateParams
  {
      Model = Messages::Model.ClaudeOpus5_6,
      MaxTokens = 128000,
      Messages = [new BetaUserMessageParam { Content = "Review the codebase and propose a refactor plan." }],
      OutputConfig = new BetaOutputConfig
      {
          Effort = Effort.High,
          TaskBudget = new BetaTokenTaskBudget { Total = 64000 },
      },
      Betas = ["task-budgets-2026-03-13"],
  });

  var response = await responseUpdates.Aggregate();
  Console.WriteLine(response.Usage);
  ```

  ```go Go
  package main

  import (
  	"context"
  	"fmt"

  	"github.com/anthropics/anthropic-sdk-go/v2"
  )

  func main() {
  	client := anthropic.NewClient()

  	stream := client.Beta.Messages.NewStreaming(context.TODO(), anthropic.BetaMessageNewParams{
  		Model:     anthropic.ModelClaudeOpus5_6,
  		MaxTokens: 128000,
  		Betas:     []anthropic.AnthropicBeta{"task-budgets-2026-03-13"},
  		Messages: []anthropic.BetaMessageParam{
  			anthropic.NewBetaUserMessage(anthropic.NewBetaTextBlock("Review the codebase and propose a refactor plan.")),
  		},
  		OutputConfig: anthropic.BetaOutputConfigParam{
  			Effort: anthropic.BetaOutputConfigEffortHigh,
  			TaskBudget: anthropic.BetaTokenTaskBudgetParam{
  				Total: 64000,
  			},
  		},
  	})

  	// Accumulate the streamed events into one final message.
  	message := anthropic.BetaMessage{}
  	for stream.Next() {
  		event := stream.Current()
  		if err := message.Accumulate(event); err != nil {
  			panic(err)
  		}
  	}
  	if stream.Err() != nil {
  		panic(stream.Err())
  	}

  	fmt.Printf("Usage: input_tokens=%d, output_tokens=%d\n", message.Usage.InputTokens, message.Usage.OutputTokens)
  }
  ```

  ```java Java
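  import com.anthropic.client.AnthropicClient;
  import com.anthropic.client.okhttp.AnthropicOkHttpClient;
  import com.anthropic.core.http.StreamResponse;
  import com.anthropic.helpers.BetaMessageAccumulator;
  import com.anthropic.models.beta.messages.BetaMessage;
  import com.anthropic.models.beta.messages.BetaOutputConfig;
  import com.anthropic.models.beta.messages.BetaRawMessageStreamEvent;
  import com.anthropic.models.beta.messages.BetaTokenTaskBudget;
  import com.anthropic.models.beta.messages.MessageCreateParams;
  import com.anthropic.models.messages.Model;

  void main() {
      AnthropicClient client = AnthropicOkHttpClient.fromEnv();

      MessageCreateParams params = MessageCreateParams.builder()
          .model(Model.CLAUDE_OPUS_5_6)
          .maxTokens(128000L)
          .addUserMessage("Review the codebase and propose a refactor plan.")
          .outputConfig(BetaOutputConfig.builder()
              .effort(BetaOutputConfig.Effort.HIGH)
              .taskBudget(BetaTokenTaskBudget.builder()
                  .total(64000L)
                  .build())
              .build())
          .addBeta("task-budgets-2026-03-13")
          .build();

      // Accumulate the streamed events into one final message.
      BetaMessageAccumulator accumulator = BetaMessageAccumulator.create();
      try (StreamResponse<BetaRawMessageStreamEvent> stream =
              client.beta().messages().createStreaming(params)) {
          stream.stream().forEach(accumulator::accumulate);
      }

      BetaMessage response = accumulator.message();
      IO.println(response.usage());
  }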
  ```

  ```php PHP
  use Anthropic\Beta\Messages\BetaRawMessageDeltaEvent;
  use Anthropic\Client;
  use Anthropic\Messages\Model;

  $client = new Client();

  $stream = $client->beta->messages->createStream(
      model: Model::CLAUDE_OPUS_5_6,
      maxTokens: 128000,
      messages: [
          ['role' => 'user', 'content' => 'Review the codebase and propose a refactor plan.'],
      ],
      outputConfig: [
          'effort' => 'high',
          'taskBudget' => ['type' => 'tokens', 'total' => 64000],
      ],
      betas: ['task-budgets-2026-03-13'],
  );

  // The final message_delta event carries the cumulative token usage for the request.
  $usage = null;
  foreach ($stream as $event) {
      if ($event instanceof BetaRawMessageDeltaEvent) {
          $usage = $event->usage;
      }
  }

  echo $usage;
  ```

  ```ruby Ruby
  require "anthropic"

  client = Anthropic::Client.new

  stream = client.beta.messages.stream(
    model: Anthropic::Model::CLAUDE_OPUS_5_6,
    max_tokens: 128_000,
    messages: [
      { role: "user", content: "Review the codebase and propose a refactor plan." }
    ],
    output_config: {
      effort: :high,
      task_budget: { type: :tokens, total: 64_000 }
    },
    betas: ["task-budgets-2026-03-13"]
  )

  response = stream.accumulated_message

  puts response.usage
  ```

  ```rust Rust
  let client = Client::from_env()?;

  let output_config = BetaOutputConfig::new()
      .effort(BetaEffortLevel::High)
      .task_budget(BetaTokenTaskBudget::new(64_000));
  let question = BetaMessageParam::user("Review the codebase and propose a refactor plan.");
  let params = MessageCreateParams::builder()
      .model(Model::ClaudeOpus5_6)
      .max_tokens(128_000)
      .messages([question])
      .output_config(output_config)
      .add_beta(AnthropicBeta::TaskBudgets2026_03_13)
      .build();

  let call = client.beta().messages().create_stream(params);
  let response = call.accumulate().await?.final_message().await?;
  println!("{:#?}", response.usage);
  ```
</CodeGroup>

The `task_budget` object has three fields:

* `type`: always `"tokens"`.
* `total`: the number of tokens Claude can spend across the agentic loop, including thinking, tool calls, tool results, and output.
* `remaining` (optional): the budget remainder carried over from a prior request. Defaults to `total` when omitted.
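
The three fields can be assembled in one place. The following is a minimal sketch: `make_task_budget` is a hypothetical helper, not an SDK function. The 20,000-token minimum comes from [Choosing a budget](https://platform.claude.com/docs/en/build-with-claude/task-budgets#choosing-a-budget).

```python
from typing import Optional

MIN_TOTAL = 20_000  # Smallest total the API accepts


def make_task_budget(total: int, remaining: Optional[int] = None) -> dict:
    """Hypothetical helper that builds a task_budget object."""
    if total < MIN_TOTAL:
        raise ValueError(f"total must be at least {MIN_TOTAL}")
    budget = {"type": "tokens", "total": total}
    if remaining is not None:
        budget["remaining"] = remaining
    return budget


print(make_task_budget(64_000))  # {'type': 'tokens', 'total': 64000}
```

Leaving `remaining` out of the object, rather than copying `total` into it, relies on the documented default.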

## How the budget countdown works

Claude receives a budget-countdown marker injected server-side throughout the conversation. The marker shows how many tokens remain in the current agentic loop and updates as the model generates thinking, tool calls, and output, and as it processes tool results. Claude uses this signal to pace itself and finish gracefully as the budget is consumed.

<Note>
  **The countdown is visible only to the model.** API responses do not include a remaining-budget field: the response `usage` object has no `task_budget` information, and the SDKs have no accessor for it. To track spend client-side, sum token usage across the requests in your loop as described in [Measure your current usage](https://platform.claude.com/docs/en/build-with-claude/task-budgets#measure-your-current-usage). To pass your own figure forward, use `remaining` when [carrying a budget across compaction](https://platform.claude.com/docs/en/build-with-claude/task-budgets#carrying-a-budget-across-compaction-with-remaining).
</Note>

<Warning>
  **The countdown reflects tokens Claude has processed in the current agentic loop, not tokens you resend between requests.** If your client sends the full conversation history on every follow-up request, your client-side token count might differ from the budget Claude is tracking. If you also decrement `remaining` while resending the full history, the same tokens are subtracted twice: the model receives an under-reported budget, the countdown drops faster than it should, and Claude finishes earlier than it needs to. Set a generous budget and let the model self-regulate against the countdown rather than trying to mirror it client-side.
</Warning>
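
A small calculation shows the size of that double count. This is a simplified model, not the server’s actual accounting: it assumes the countdown starts from `remaining` (or `total` when `remaining` is omitted) and subtracts the tokens still present in the history. The function `modeled_countdown` and the token counts are hypothetical.

```python
from typing import Optional

TOTAL = 100_000  # Hypothetical task_budget.total


def modeled_countdown(history_tokens: int, remaining: Optional[int] = None) -> int:
    """Simplified model (an assumption) of the countdown at the start of a request."""
    start = TOTAL if remaining is None else remaining
    return start - history_tokens


spent = 30_000  # Hypothetical spend, still present in the resent history

# Omit remaining: the spend is subtracted once.
omitted = modeled_countdown(spent)

# Decrement remaining and resend the history: the spend is subtracted twice.
decremented = modeled_countdown(spent, remaining=TOTAL - spent)

print(omitted, decremented)  # 70000 40000
```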

### What counts as a turn

The budget covers one agentic turn, also called an agentic loop: everything Claude does in response to one user message that carries no tool results. A turn can span several requests.

A user message that carries no tool results starts a new turn with a fresh budget. Today, however, the countdown still counts earlier turns’ history while that history remains in the context. A common case is a follow-up message after Claude has ended its turn, for example because the budget ran out:

```json
{ "role": "user", "content": "Continue." }
```

A user message that contains `tool_result` blocks continues the current turn, because your client is resolving tool calls that are part of that turn:

```json
{
  "role": "user",
  "content": [
    { "type": "tool_result", "tool_use_id": "toolu_01", "content": "<npm audit output>" }
  ]
}
```

That holds even when the message adds new content alongside the tool results:

```json
{
  "role": "user",
  "content": [
    { "type": "tool_result", "tool_use_id": "toolu_01", "content": "<npm audit output>" },
    { "type": "text", "text": "Also check the Dockerfile." }
  ]
}
```
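
If your client tracks spend per turn, these three cases reduce to one check. The following is a minimal sketch that assumes messages are plain dictionaries shaped like the JSON in this section; `starts_new_turn` is a hypothetical helper name.

```python
def starts_new_turn(message: dict) -> bool:
    """Hypothetical helper: True for a user message with no tool_result blocks."""
    if message["role"] != "user":
        return False
    content = message["content"]
    if isinstance(content, str):
        return True  # Plain string content cannot contain tool results
    return not any(block.get("type") == "tool_result" for block in content)


tool_result = {"type": "tool_result", "tool_use_id": "toolu_01", "content": "<npm audit output>"}
extra_text = {"type": "text", "text": "Also check the Dockerfile."}

print(starts_new_turn({"role": "user", "content": "Continue."}))  # True
print(starts_new_turn({"role": "user", "content": [tool_result]}))  # False
print(starts_new_turn({"role": "user", "content": [tool_result, extra_text]}))  # False
```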

Server-side [compaction](https://platform.claude.com/docs/en/build-with-claude/compaction-threshold) during a turn does not reset the budget: tokens the turn consumed before the compaction still count against it. Tokens from before the turn do not count, even when a compaction at the start of a turn summarizes them. Today, that exclusion applies only to the budget carried across a server-side compaction; earlier turns’ history still counts while it remains in the context.
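
One way to read these rules: today, a span of tokens counts if it belongs to the current turn or is still in the context. The following sketch encodes that reading as an assumption, not as the server’s implementation. The `Span` type and the token counts are hypothetical, and the compaction summary itself is ignored for simplicity.

```python
from dataclasses import dataclass


@dataclass
class Span:
    """Hypothetical slice of the conversation."""

    tokens: int
    current_turn: bool  # Consumed during the current turn
    in_context: bool  # Not yet summarized away by a server-side compaction


def counted_tokens(spans: list) -> int:
    # Assumption: a span is excluded only when it predates the turn
    # and has left the context.
    return sum(s.tokens for s in spans if s.current_turn or s.in_context)


before_compaction = [Span(40_000, False, True), Span(25_000, True, True)]
after_compaction = [Span(40_000, False, False), Span(25_000, True, False)]

print(counted_tokens(before_compaction))  # 65000
print(counted_tokens(after_compaction))  # 25000
```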

### Worked example: budget counting across requests

The task budget counts what Claude **sees** (thinking, tool calls and results, and text), not the size of your request payload. In an agentic loop, your client resends the full conversation on every request, so the payload keeps growing, but the budget decrements only by what is new: the tokens Claude generates and the content it has not seen before. The following example is one [agentic turn](https://platform.claude.com/docs/en/build-with-claude/task-budgets#what-counts-as-a-turn) made of three requests: the first carries the user message, and the next two each resend the history with a tool result appended.

Consider a loop with `task_budget: {type: "tokens", total: 100000}` and a single `bash` tool.

**Request 1.** You send the initial request:

```json
{
  "messages": [
    { "role": "user", "content": "Audit this repo for security issues and report findings." }
  ]
}
```

Claude thinks, then emits a tool call and stops with `stop_reason: "tool_use"`:

```json
{
  "role": "assistant",
  "content": [
    {
      "type": "thinking",
      "thinking": "I'll start by listing dependencies to look for known-vulnerable packages..."
    },
    {
      "type": "tool_use",
      "id": "toolu_01",
      "name": "bash",
      "input": { "command": "cat package.json && npm audit --json" }
    }
  ]
}
```

Suppose this assistant message (thinking plus the tool call) totals 5,000 generated tokens. The countdown ends at `remaining` ≈ 95,000.

**Request 2.** Your client runs the tool, then resends the full history with the tool result appended:

```json
{
  "messages": [
    { "role": "user", "content": "Audit this repo for security issues and report findings." },
    {
      "role": "assistant",
      "content": [
        { "type": "thinking", "thinking": "I'll start by listing dependencies..." },
        {
          "type": "tool_use",
          "id": "toolu_01",
          "name": "bash",
          "input": { "command": "cat package.json && npm audit --json" }
        }
      ]
    },
    {
      "role": "user",
      "content": [
        {
          "type": "tool_result",
          "tool_use_id": "toolu_01",
          "content": "<2,800 tokens of npm audit output>"
        }
      ]
    }
  ]
}
```

The resent messages from request 1 are not counted again, but the 2,800-token tool result is new content and counts against the budget. Claude spends another 4,000 tokens on thinking and a second tool call (`grep -rn "eval(" src/`). The countdown ends at `remaining` ≈ 88,200.

**Request 3.** Your client resends the full history with the second tool result (1,200 tokens of grep output) appended. Claude writes a 6,000-token final findings report and stops with `stop_reason: "end_turn"`. The countdown ends at `remaining` ≈ 81,000.

Putting the three requests side by side makes the distinction between payload size and budget spend explicit:

| Request | Request payload (approx. input tokens you sent) | Tokens counted against budget this request | Budget `remaining` after |
| ----- | ----- | ----- | ----- |
| 1 | \~20 | 5,000 (thinking + `tool_use`) | \~95,000 |
| 2 | \~7,800 (messages from request 1 + tool result) | 6,800 (2,800 tool result + 4,000 thinking and `tool_use`) | \~88,200 |
| 3 | \~13,000 (full history + second tool result) | 7,200 (1,200 tool result + 6,000 `text`) | \~81,000 |
| **Total** | **\~20,820 sent across requests** | **19,000 counted against budget** | N/A |

Your client sent the original user message three times and the first assistant message twice, but each was counted once. The budget spent 19,000 of 100,000 tokens, even though the cumulative payload your client transmitted was larger and the prompt-cached input on requests 2 and 3 was larger still.
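
The table’s arithmetic can be reproduced in a few lines. This sketch uses the token counts from the example and, like the table, treats the roughly 20-token user message as negligible for the budget. The variable names are illustrative.

```python
TOTAL = 100_000
# (new tool-result tokens, tokens Claude generates) for each request
steps = [(0, 5_000), (2_800, 4_000), (1_200, 6_000)]

history = 20  # Approximate size of the original user message
remaining = TOTAL
rows = []

for tool_result, generated in steps:
    history += tool_result  # The client appends the tool result
    payload = history  # The whole history is resent as input
    counted = tool_result + generated  # Only new content counts against the budget
    remaining -= counted
    rows.append((payload, counted, remaining))
    history += generated  # Claude's output joins the next request's history

for row in rows:
    print(row)
# (20, 5000, 95000)
# (7820, 6800, 88200)
# (13020, 7200, 81000)
```

The payloads differ from the table by 20 tokens on requests 2 and 3 only because the table rounds them.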

### Carrying a budget across compaction with `remaining`

If your own code compacts or rewrites the message history between requests (for example, by summarizing earlier messages), the server has no memory of how much budget was spent before compaction. Pass `remaining` on the next request so the countdown continues from where you left off rather than resetting to `total`:

<CodeGroup exclude="shell">
  ```python Python
  # Tokens spent before compaction, tracked client-side
  tokens_spent_so_far = 45000

  output_config = {
      "effort": "high",
      "task_budget": {
          "type": "tokens",
          "total": 128000,
          "remaining": 128000 - tokens_spent_so_far,
      },
  }
  ```

  ```typescript TypeScript
  // Tokens spent before compaction, tracked client-side
  const tokensSpentSoFar = 45000;

  const outputConfig = {
    effort: "high",
    task_budget: {
      type: "tokens",
      total: 128000,
      remaining: 128000 - tokensSpentSoFar
    }
  };
  ```

  ```csharp C#
  // Tokens spent before compaction, tracked client-side
  var tokensSpentSoFar = 45000;

  var outputConfig = new BetaOutputConfig
  {
      Effort = Effort.High,
      TaskBudget = new BetaTokenTaskBudget
      {
          Total = 128000,
          Remaining = 128000 - tokensSpentSoFar,
      },
  };
  ```

  ```go Go
  // Tokens spent before compaction, tracked client-side
  tokensSpentSoFar := int64(45000)

  outputConfig := anthropic.BetaOutputConfigParam{
  	Effort: anthropic.BetaOutputConfigEffortHigh,
  	TaskBudget: anthropic.BetaTokenTaskBudgetParam{
  		Total:     128000,
  		Remaining: anthropic.Int(128000 - tokensSpentSoFar),
  	},
  }
  ```

  ```java Java
  // Tokens spent before compaction, tracked client-side
  long tokensSpentSoFar = 45000;

  BetaOutputConfig outputConfig = BetaOutputConfig.builder()
      .effort(BetaOutputConfig.Effort.HIGH)
      .taskBudget(BetaTokenTaskBudget.builder()
          .total(128000L)
          .remaining(128000L - tokensSpentSoFar)
          .build())
      .build();
  ```

  ```php PHP
  // Tokens spent before compaction, tracked client-side
  $tokensSpentSoFar = 45000;

  $outputConfig = [
      'effort' => 'high',
      'taskBudget' => [
          'type' => 'tokens',
          'total' => 128000,
          'remaining' => 128000 - $tokensSpentSoFar,
      ],
  ];
  ```

  ```ruby Ruby
  # Tokens spent before compaction, tracked client-side
  tokens_spent_so_far = 45_000

  output_config = {
    effort: :high,
    task_budget: {
      type: :tokens,
      total: 128_000,
      remaining: 128_000 - tokens_spent_so_far
    }
  }
  ```

  ```rust Rust
  // Tokens spent before compaction, tracked client-side
  let tokens_spent_so_far = 45_000;

  let task_budget = BetaTokenTaskBudget::new(128_000).remaining(128_000 - tokens_spent_so_far);
  let output_config = BetaOutputConfig::new()
      .effort(BetaEffortLevel::High)
      .task_budget(task_budget);
  ```
</CodeGroup>

In this example, the tokens spent before compaction are the usage of all the messages you have removed from the history so far, measured as in [Measure your current usage](https://platform.claude.com/docs/en/build-with-claude/task-budgets#measure-your-current-usage). Leave out anything still present in the messages you send, including any summary you added, because the server counts those tokens itself. Update this figure only when you replace the history this way; don’t decrement it on each request. Pass the resulting `remaining` on every request, not only the one that compacts.

For loops that resend the full uncompacted history on every request, omit `remaining` and let the server track the countdown.
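
Both rules can live in one small tracker that omits `remaining` until your code first removes messages, then returns the same value until the next compaction. This is a minimal sketch: `BudgetCarryover` is a hypothetical class, and clamping `remaining` at zero is an assumption.

```python
class BudgetCarryover:
    """Hypothetical tracker for client-side compaction."""

    def __init__(self, total: int):
        self.total = total
        self.removed_tokens = 0  # Usage of messages no longer in the history

    def record_compaction(self, removed_tokens: int) -> None:
        # Call only when you replace history, never once per request.
        self.removed_tokens += removed_tokens

    def task_budget(self) -> dict:
        budget = {"type": "tokens", "total": self.total}
        if self.removed_tokens > 0:
            # Assumption: clamp at zero instead of sending a negative value.
            budget["remaining"] = max(self.total - self.removed_tokens, 0)
        return budget


carryover = BudgetCarryover(128_000)
before = carryover.task_budget()  # No remaining field yet
carryover.record_compaction(45_000)
after = carryover.task_budget()  # Send this on every later request
print(after["remaining"])  # 83000
```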

## Changing the budget mid-conversation

You can change the budget partway through a task, such as when the user asks for more work. On the next request, set a new `task_budget` (Java and PHP: `taskBudget`; C# and Go: `TaskBudget`) in the top-level `output_config` (Java and PHP: `outputConfig`; C# and Go: `OutputConfig`). The budget is part of the rendered prompt, so a request with a changed value doesn’t match cache entries created under the old one (see [Prompt caching](https://platform.claude.com/docs/en/build-with-claude/prompt-caching)).
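
As a minimal sketch, the change touches only `output_config.task_budget` in the request body. The helper `with_new_budget` and the 128,000-token figure are hypothetical, and the request is assumed to be a plain dictionary.

```python
def with_new_budget(request: dict, total: int) -> dict:
    """Hypothetical helper: copy a request body and replace its task budget."""
    output_config = {
        **request.get("output_config", {}),  # Keep other settings, such as effort
        "task_budget": {"type": "tokens", "total": total},
    }
    return {**request, "output_config": output_config}


request = {
    "model": "claude-opus-5-6",
    "max_tokens": 128000,
    "messages": [{"role": "user", "content": "Review the codebase and propose a refactor plan."}],
    "output_config": {"effort": "high", "task_budget": {"type": "tokens", "total": 64000}},
}

next_request = with_new_budget(request, 128_000)
print(next_request["output_config"]["task_budget"]["total"])  # 128000
```

The helper drops any earlier `remaining` value. If you compact history client-side, recompute `remaining` against the new `total` and add it back.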

## Task budgets are advisory, not enforced

Task budgets are a **soft hint, not a hard cap**. Claude might occasionally exceed the budget if it is in the middle of an action that would be more disruptive to interrupt than to complete. The enforced limit on total output tokens is still `max_tokens`, which truncates the response with `stop_reason: "max_tokens"` when reached.

For a hard per-request cap on cost or latency, combine task budgets with a reasonable `max_tokens` value:

* Use `task_budget` to give Claude a target to pace against.
* Use `max_tokens` as the absolute ceiling that prevents runaway generation on each request.

Because `task_budget` spans the full agentic loop (potentially many requests) whereas `max_tokens` caps each individual request, the two values are independent; neither has to be smaller than the other.
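
Neither parameter enforces a hard limit on the loop as a whole, so one option is to enforce it in your client by shrinking `max_tokens` as output accumulates. The following is a sketch of that idea, not an API feature. `run_with_hard_cap`, the `send_request` callback, and the `fake_send` stub are hypothetical, and the cap covers output tokens only.

```python
from typing import Callable, Tuple


def run_with_hard_cap(
    send_request: Callable[[int], Tuple[str, int]],
    cap: int,
    max_tokens: int,
) -> Tuple[str, int]:
    """Hypothetical loop that never allows more than cap output tokens in total.

    send_request takes a max_tokens value, sends one request, runs any tool
    calls, and returns (stop_reason, usage.output_tokens).
    """
    spent = 0
    while True:
        allowance = min(max_tokens, cap - spent)
        if allowance <= 0:
            return "cap_reached", spent  # Local label, not an API stop reason
        stop_reason, output_tokens = send_request(allowance)
        spent += output_tokens
        # Simplification: any stop reason other than tool_use ends the loop.
        if stop_reason != "tool_use":
            return stop_reason, spent


def fake_send(max_tokens: int) -> Tuple[str, int]:
    """Stub for a model that tries to generate 30,000 tokens on every request."""
    if max_tokens < 30_000:
        return "max_tokens", max_tokens
    return "tool_use", 30_000


print(run_with_hard_cap(fake_send, cap=100_000, max_tokens=64_000))  # ('max_tokens', 100000)
```

Setting the client-side cap above `task_budget.total` gives Claude room to finish gracefully before the hard stop applies.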

<Warning>
  **A budget that is too small for the task can cause refusal-like behavior.** When Claude receives a budget that is clearly insufficient for the requested work (for example, a 20,000-token budget for a multihour agentic coding task), it might decline the task, scope it down aggressively, or stop early with a partial result rather than start work it cannot complete. If you observe unexpected refusals or premature stops after setting a budget, raise the budget before debugging other parameters. Size budgets against your actual task-length distribution rather than a fixed default; see [Choosing a budget](https://platform.claude.com/docs/en/build-with-claude/task-budgets#choosing-a-budget).
</Warning>

## Choosing a budget

The right budget depends on how much work your agentic loop currently does. Rather than guessing, measure your existing token usage first and then tune from there.

### Measure your current usage

Run a representative sample of tasks **without** `task_budget` set and record the total tokens Claude spends on each task. For an agentic loop, sum `usage.output_tokens` across every request in the loop, then add the tokens of the tool results you append between requests. The following examples send a single request, whose response carries the `usage.output_tokens` value to sum:

<CodeGroup>
  ```bash cURL
  curl https://api.anthropic.com/v1/messages \
    -H "x-api-key: $ANTHROPIC_API_KEY" \
    -H "anthropic-version: 2026-10-21" \
    -H "content-type: application/json" \
    -d '{
      "model": "claude-opus-5-6",
      "max_tokens": 4096,
      "messages": [{
        "role": "user",
        "content": "Review the codebase and propose a refactor plan."
      }]
    }'
  ```

  ```bash CLI
  ant messages create <<'YAML'
  model: claude-opus-5-6
  max_tokens: 4096
  messages:
    - role: user
      content: Review the codebase and propose a refactor plan.
  YAML
  ```

  ```python Python
  import anthropic

  client = anthropic.Anthropic()

  response = client.messages.create(
      model="claude-opus-5-6",
      max_tokens=4096,
      messages=[
          {"role": "user", "content": "Review the codebase and propose a refactor plan."}
      ],
  )

  # Sum output_tokens (text + thinking + tool calls) across every request in your loop.
  print(response.usage.output_tokens)
  ```

  ```typescript TypeScript
  import Anthropic from "@anthropic-ai/sdk";

  const client = new Anthropic();

  const response = await client.messages.create({
    model: "claude-opus-5-6",
    max_tokens: 4096,
    messages: [{ role: "user", content: "Review the codebase and propose a refactor plan." }]
  });

  // Sum output_tokens (text + thinking + tool calls) across every request in your loop.
  console.log(response.usage.output_tokens);
  ```

  ```csharp C#
  using Anthropic;
  using Anthropic.Models.Messages;

  var client = new AnthropicClient();

  var response = await client.Messages.Create(new MessageCreateParams
  {
      Model = Model.ClaudeOpus5_6,
      MaxTokens = 4096,
      Messages = [new UserMessageParam { Content = "Review the codebase and propose a refactor plan." }],
  });

  // Sum OutputTokens (text + thinking + tool calls) across every request in your loop.
  Console.WriteLine(response.Usage.OutputTokens);
  ```

  ```go Go
  package main

  import (
  	"context"
  	"fmt"
  	"log"

  	"github.com/anthropics/anthropic-sdk-go/v2"
  )

  func main() {
  	client := anthropic.NewClient()

  	response, err := client.Messages.New(context.TODO(), anthropic.MessageNewParams{
  		Model:     anthropic.ModelClaudeOpus5_6,
  		MaxTokens: 4096,
  		Messages: []anthropic.MessageParam{
  			anthropic.NewUserMessage(anthropic.NewTextBlock("Review the codebase and propose a refactor plan.")),
  		},
  	})
  	if err != nil {
  		log.Fatal(err)
  	}

  	// Sum OutputTokens (text + thinking + tool calls) across every request in your loop.
  	fmt.Println(response.Usage.OutputTokens)
  }
  ```

  ```java Java
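  import com.anthropic.client.AnthropicClient;
  import com.anthropic.client.okhttp.AnthropicOkHttpClient;
  import com.anthropic.models.messages.Message;
  import com.anthropic.models.messages.MessageCreateParams;
  import com.anthropic.models.messages.Model;

  void main() {
      AnthropicClient client = AnthropicOkHttpClient.fromEnv();

      MessageCreateParams params = MessageCreateParams.builder()
          .model(Model.CLAUDE_OPUS_5_6)
          .maxTokens(4096L)
          .addUserMessage("Review the codebase and propose a refactor plan.")
          .build();

      Message response = client.messages().create(params);
      // Sum outputTokens (text + thinking + tool calls) across every request in your loop.
      IO.println(response.usage().outputTokens());
  }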
  ```

  ```php PHP
  use Anthropic\Client;
  use Anthropic\Messages\Model;

  $client = new Client();

  $response = $client->messages->create(
      model: Model::CLAUDE_OPUS_5_6,
      maxTokens: 4096,
      messages: [
          ['role' => 'user', 'content' => 'Review the codebase and propose a refactor plan.'],
      ],
  );

  // Sum outputTokens (text + thinking + tool calls) across every request in your loop.
  echo $response->usage->outputTokens . "\n";
  ```

  ```ruby Ruby
  require "anthropic"

  client = Anthropic::Client.new

  response = client.messages.create(
    model: Anthropic::Model::CLAUDE_OPUS_5_6,
    max_tokens: 4096,
    messages: [
      { role: "user", content: "Review the codebase and propose a refactor plan." }
    ]
  )

  # Sum output_tokens (text + thinking + tool calls) across every request in your loop.
  puts response.usage.output_tokens
  ```

  ```rust Rust
  let client = Client::from_env()?;

  let question = MessageParam::user("Review the codebase and propose a refactor plan.");
  let params = MessageCreateParams::builder()
      .model(Model::ClaudeOpus5_6)
      .max_tokens(4096)
      .messages([question])
      .build();
  let response = client.messages().create(params).await?;

  // Sum output_tokens (text + thinking + tool calls) across every request in your loop.
  println!("{}", response.usage.output_tokens);
  ```
</CodeGroup>
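
To get a per-task total, combine those per-request values with your tool-result token counts. The following is a minimal sketch that assumes responses are plain dictionaries and that you have already measured each tool result; `task_spend` is a hypothetical helper. The sample numbers come from the [worked example](https://platform.claude.com/docs/en/build-with-claude/task-budgets#worked-example-budget-counting-across-requests).

```python
def task_spend(responses: list, tool_result_tokens: list) -> int:
    """Hypothetical helper: total tokens one task would count against a budget."""
    generated = sum(r["usage"]["output_tokens"] for r in responses)
    # Input token counts are ignored because they include resent history.
    return generated + sum(tool_result_tokens)


responses = [
    {"usage": {"output_tokens": 5_000}},
    {"usage": {"output_tokens": 4_000}},
    {"usage": {"output_tokens": 6_000}},
]
tool_result_tokens = [2_800, 1_200]  # Assumption: measured by your own code

print(task_spend(responses, tool_result_tokens))  # 19000
```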

Start with a budget at the 99th percentile of your per-task token spend. Check how Claude’s behavior changes, and then adjust the budget up or down.

The minimum accepted `task_budget.total` (java, php: `taskBudget.total`; csharp, go: `TaskBudget.Total`) is **20,000 tokens** on every [supported model](https://platform.claude.com/docs/en/build-with-claude/task-budgets#feature-availability). Smaller values return a 400 error.
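
The percentile starting point and the minimum combine into a short calculation. This sketch uses the nearest-rank percentile method, which is one reasonable choice rather than a requirement; `starting_budget` and the sample data are hypothetical.

```python
import math

MIN_TOTAL = 20_000  # Smallest total the API accepts


def starting_budget(per_task_spend: list, percentile: int = 99) -> int:
    """Hypothetical helper: nearest-rank percentile, floored at the API minimum."""
    if not per_task_spend:
        raise ValueError("measure at least one task first")
    ordered = sorted(per_task_spend)
    rank = math.ceil(percentile * len(ordered) / 100)  # 1-based rank
    return max(ordered[rank - 1], MIN_TOTAL)


# Hypothetical sample: 100 tasks spending 1,000 to 100,000 tokens
samples = [1_000 * n for n in range(1, 101)]
print(starting_budget(samples))  # 99000
print(starting_budget([5_000, 8_000]))  # 20000
```

With fewer than 100 samples, the nearest-rank 99th percentile is simply the largest observed value, so a larger sample gives a more stable estimate.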

## Interaction with other parameters

* **`max_tokens`:** Independent of task budgets. `max_tokens` is a hard per-request cap on generated tokens, whereas `task_budget` is an advisory limit across the full agentic loop (potentially spanning many requests). At `xhigh` or `max` effort, set `max_tokens` to at least 64k tokens to give Claude room to think and act on each request.
* **[Effort](https://platform.claude.com/docs/en/build-with-claude/effort):** Effort controls how deeply Claude reasons about each step. Task budgets control how much total work Claude does across an agentic loop. The two are complementary: effort tunes depth, and task budgets tune breadth.
* **[Adaptive thinking](https://platform.claude.com/docs/en/build-with-claude/thinking/adaptive):** Task budgets include thinking tokens in the count, so adaptive thinking scales down as the budget depletes.
* **[Prompt caching](https://platform.claude.com/docs/en/build-with-claude/prompt-caching):** The budget-countdown marker is injected server-side on each request, so it does not match across requests. If your client decrements `task_budget.remaining` on each follow-up request, the changed value invalidates any cache prefix that contains it. To preserve caching, choose the budget once at the start of the task, keep its values unchanged on follow-up requests, and let the model self-regulate against the server-side countdown.
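
If cache hit rates drop after you add a task budget, one quick check is to scan your logged requests for budget changes. The following sketch assumes each request body is a plain dictionary; `budget_changes`, `logged`, and the token counts are hypothetical.

```python
def budget_changes(requests: list) -> list:
    """Hypothetical check: indexes of requests whose task_budget differs from the previous request's."""
    budgets = [r.get("output_config", {}).get("task_budget") for r in requests]
    return [i for i in range(1, len(budgets)) if budgets[i] != budgets[i - 1]]


def logged(**budget) -> dict:
    """Hypothetical stand-in for a logged request body."""
    return {"output_config": {"task_budget": {"type": "tokens", **budget}}}


fixed = [logged(total=100_000) for _ in range(3)]
decremented = [logged(total=100_000, remaining=n) for n in (100_000, 95_000, 88_200)]

print(budget_changes(fixed))  # []
print(budget_changes(decremented))  # [1, 2]
```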

## Feature support

Use task budgets through the Messages API with a [supported model](https://platform.claude.com/docs/en/build-with-claude/task-budgets#feature-availability) and the `task-budgets-2026-03-13` [beta header](https://platform.claude.com/docs/en/api/beta-headers).

Task budgets aren’t available in [Claude Code](https://code.claude.com/docs/en/overview), [Cowork](https://claude.com/docs/cowork/overview), or [Claude Managed Agents](https://platform.claude.com/docs/en/managed-agents/overview). To cap spend in Managed Agents, use [session budgets](https://platform.claude.com/docs/en/managed-agents/budgets).

## Next steps

<CardGroup>
  <Card title="Effort" icon="gauge" href="https://platform.claude.com/docs/en/build-with-claude/effort">
    Control how thoroughly Claude reasons about each step of an agentic loop.
  </Card>

  <Card title="Adaptive thinking" icon="brain" href="https://platform.claude.com/docs/en/build-with-claude/thinking/adaptive">
    Let Claude determine when and how much to use extended thinking.
  </Card>

  <Card title="Compaction overview" icon="arrows-clockwise" href="https://platform.claude.com/docs/en/build-with-claude/compaction">
    Manage context in long-running conversations with server-side compaction.
  </Card>

  <Card title="Prompt caching" icon="database" href="https://platform.claude.com/docs/en/build-with-claude/prompt-caching">
    Reduce cost and latency on repeated prompts by caching prompt prefixes.
  </Card>
</CardGroup>

## Availability

Task budgets are in beta on select models.

### API support

* **[Messages API](https://platform.claude.com/docs/en/build-with-claude/working-with-messages)**: Advisory. Set the budget in `output_config.task_budget`; the API does not stop Claude when the budget is reached.
* **[Managed Agents](https://platform.claude.com/docs/en/managed-agents/overview)**: Not available. Use [session budgets](https://platform.claude.com/docs/en/managed-agents/budgets) instead.

#### Claude API

| API | Status | Models |
| ----- | ----- | ----- |
| [Messages API](https://platform.claude.com/docs/en/build-with-claude/working-with-messages) | Beta | [Claude Fable 5.2](https://platform.claude.com/docs/en/models/fable-5-2/overview), [Claude Mythos 5.2](https://platform.claude.com/docs/en/models/mythos-5-2/overview), [Claude Fable 5.1](https://platform.claude.com/docs/en/models/fable-5-1/overview), [Claude Mythos 5.1](https://platform.claude.com/docs/en/models/mythos-5-1/overview), [Claude Fable 5](https://platform.claude.com/docs/en/models/fable-5/overview), [Claude Mythos 5](https://platform.claude.com/docs/en/models/mythos-5/overview), Claude Mythos Preview, [Claude Opus 5.6](https://platform.claude.com/docs/en/models/opus-5-6/overview), [Claude Opus 5.5](https://platform.claude.com/docs/en/models/opus-5-5/overview), [Claude Opus 5](https://platform.claude.com/docs/en/models/opus-5/overview), [Claude Opus 4.8](https://platform.claude.com/docs/en/models/opus-4-8/overview), [Claude Opus 4.7](https://platform.claude.com/docs/en/models/opus-4-7/overview), [Claude Sonnet 5.6](https://platform.claude.com/docs/en/models/sonnet-5-6/overview), [Claude Sonnet 5.5](https://platform.claude.com/docs/en/models/sonnet-5-5/overview), [Claude Haiku 5.5](https://platform.claude.com/docs/en/models/haiku-5-5/overview) |

#### [Claude Platform on AWS](https://platform.claude.com/docs/en/build-with-claude/claude-platform-on-aws)

| API | Status | Models |
| ----- | ----- | ----- |
| [Messages API](https://platform.claude.com/docs/en/build-with-claude/working-with-messages) | Beta | Claude Fable 5.2, Claude Fable 5.1, Claude Fable 5, Claude Opus 5.6, Claude Opus 5.5, Claude Opus 5, Claude Opus 4.8, Claude Opus 4.7, Claude Sonnet 5.6, Claude Sonnet 5.5, Claude Haiku 5.5 |

#### [Claude Models on Google Cloud (Anthropic managed)](https://platform.claude.com/docs/en/build-with-claude/claude-models-on-google-cloud/anthropic-managed), [Claude Models on Google Cloud (Google managed)](https://platform.claude.com/docs/en/build-with-claude/claude-models-on-google-cloud/google-managed), [Microsoft Foundry (hosted on Anthropic)](https://platform.claude.com/docs/en/build-with-claude/claude-in-microsoft-foundry)

| API | Status | Models |
| ----- | ----- | ----- |
| [Messages API](https://platform.claude.com/docs/en/build-with-claude/working-with-messages) | Beta | Claude Fable 5.2, Claude Mythos 5.2, Claude Fable 5.1, Claude Mythos 5.1, Claude Fable 5, Claude Mythos 5, Claude Opus 5.6, Claude Opus 5.5, Claude Opus 5, Claude Opus 4.8, Claude Opus 4.7, Claude Sonnet 5.6, Claude Sonnet 5.5, Claude Haiku 5.5 |

#### [Microsoft Foundry (hosted on Azure)](https://platform.claude.com/docs/en/build-with-claude/claude-in-microsoft-foundry)

| API | Status | Models |
| ----- | ----- | ----- |
| [Messages API](https://platform.claude.com/docs/en/build-with-claude/working-with-messages) | Beta | Claude Opus 5.5, Claude Opus 5, Claude Opus 4.8, Claude Sonnet 5.6, Claude Sonnet 5.5, Claude Haiku 5.5 |

### Required beta headers

[Beta headers overview](https://platform.claude.com/docs/en/api/beta-headers)

Beta headers allow you to access experimental features and new model capabilities before they become part of the standard API.

* `task-budgets-2026-03-13`
