---
title: Structured outputs
url: https://platform.claude.com/docs/en/build-with-claude/structured-outputs
description: Get responses from Claude as JSON that follows your schema.
featureMetadata:
  status: stable
  zdr:
    eligibility: qualified
    note: "Restrictions apply to [Covered Models](https://platform.claude.com/docs/en/manage-claude/api-and-data-retention#model-specific-data-retention-requirements). Your prompts and Claude's outputs are not stored. Only the JSON schema is cached, for up to 24 hours since last use. This also covers strict tool use (`strict: true` on tools), which uses the same grammar pipeline."
  supportedModels:
    - claude-fable-5-2
    - claude-mythos-5-2
    - claude-fable-5-1
    - claude-mythos-5-1
    - claude-fable-5
    - claude-mythos-5
    - claude-mythos-preview
    - claude-opus-5-6
    - claude-opus-5-5
    - claude-opus-5
    - claude-sonnet-5-6
    - claude-sonnet-5-5
    - claude-sonnet-5
    - claude-haiku-5-5
    - claude-haiku-4-5-20251001
    - claude-opus-4-8
    - claude-opus-4-7
    - claude-opus-4-6
    - claude-sonnet-4-6
    - claude-opus-4-5-20251101
  supportedPlatforms:
    Claude API: stable
    Amazon Bedrock: stable
    Amazon Bedrock (bedrock-runtime): stable
    Claude Platform on AWS: stable
    Claude Models on Google Cloud (Anthropic managed): stable
    Claude Models on Google Cloud (Google managed): stable
    Microsoft Foundry: stable
---

If your code parses Claude’s answer, one missing field can break the step that comes next. Structured outputs make Claude’s responses follow a schema that you define, so your code can parse them. They include two features: JSON outputs (`output_config.format`), which set the format of Claude’s response, and strict tool use (`strict: true`), which validates tool names and inputs. This page covers JSON outputs.

## When to use structured outputs

Use structured outputs when you:

* Need to [extract data](https://platform.claude.com/docs/en/build-with-claude/structured-outputs/extract-data) from text or images
* Want content [sorted into categories](https://platform.claude.com/docs/en/build-with-claude/structured-outputs/classify-content)
* Generate structured reports or [format API responses](https://platform.claude.com/docs/en/build-with-claude/structured-outputs/format-api-responses)
* Get invalid JSON, missing fields, inconsistent types, or other schema violations, even with careful prompting

If invalid tool inputs break your application, use [strict tool use](https://platform.claude.com/docs/en/agents-and-tools/tool-use/strict-tool-use) (`strict: true`) to guarantee schema validation on tool names and inputs. You can use JSON outputs and strict tool use independently or together in the same request. With both, Claude might call the tool first (a `tool_use` block) or respond with the JSON (a `text` block), so check each block’s type.
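
A minimal sketch of that check, assuming the response content is available as plain dictionaries. The `next_step` helper, the `lookup_account` tool, and the sample blocks are hypothetical.

```python
import json


def next_step(content):
    """Hypothetical helper: decide whether to run tools or parse the JSON."""
    tool_calls = [block for block in content if block["type"] == "tool_use"]
    if tool_calls:
        # Claude called a tool first, so there is no final JSON to parse yet.
        return "run_tools", tool_calls
    # No tool call: the text block holds the JSON output.
    text = next(block["text"] for block in content if block["type"] == "text")
    return "done", json.loads(text)


# Hypothetical content lists for the two cases.
tool_turn = [
    {
        "type": "tool_use",
        "id": "toolu_example",
        "name": "lookup_account",
        "input": {"email": "john@example.com"},
    }
]
json_turn = [{"type": "text", "text": '{"name": "John Smith"}'}]

print(next_step(tool_turn)[0])  # run_tools
print(next_step(json_turn))  # ('done', {'name': 'John Smith'})
```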

If you use Claude 5.5 or an earlier model, see [Structured outputs on Claude 5.5 and earlier](https://platform.claude.com/docs/en/build-with-claude/structured-outputs/earlier-models).

## How structured outputs work

You describe the structure you want as a JSON schema or as a type in your language, and send it with the request. Claude returns JSON that follows your schema in the response’s text content block. For example, to pull a name and an email address out of a sales email, you describe those two fields, and Claude answers with JSON that contains them.

In rare cases, a response might not match your schema. On models later than Claude 5.5, a stop reason can tell you when this happens. To learn more, see [Troubleshooting structured outputs](https://platform.claude.com/docs/en/build-with-claude/structured-outputs/troubleshooting#schema-enforcement-failed).

The response schema applies only to Claude’s direct output, not to tool calls, tool results, or [thinking](https://platform.claude.com/docs/en/build-with-claude/thinking). Claude can think freely and still produce structured output in the final response.
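
As a rough illustration, this sketch pairs a two-field name and email schema with a response that includes thinking. It assumes the content blocks are plain dictionaries. The sample blocks are hypothetical and abbreviated.

```python
import json

# Schema for the two fields: name and email.
schema = {
    "type": "object",
    "properties": {"name": {"type": "string"}, "email": {"type": "string"}},
    "required": ["name", "email"],
    "additionalProperties": False,
}

# Hypothetical, abbreviated response content: free-form thinking, then JSON.
content = [
    {"type": "thinking", "thinking": "The sender gives a name and an address."},
    {"type": "text", "text": '{"name": "John Smith", "email": "john@example.com"}'},
]

# The schema covers only the text block, so skip the thinking block.
text = next(block["text"] for block in content if block["type"] == "text")
contact = json.loads(text)

print(contact["email"])  # john@example.com
```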

## Basic usage

Send your schema in `output_config.format` with `type: "json_schema"`, and read the JSON from the response. SDK helpers set this field for you and parse the response into your type.

<Tabs>
  <Tab title="cURL">
    This request sends the access token from your [CLI sign-in](https://platform.claude.com/docs/en/manage-claude/authentication#sign-in-with-the-cli). A workload, such as a CI job, uses a token from [Workload Identity Federation](https://platform.claude.com/docs/en/manage-claude/workload-identity-federation#authenticate-from-your-workload) instead. If you have a Developer API key, [send the key in place of the token](https://platform.claude.com/docs/en/manage-claude/api-keys#run-the-docs-samples-with-a-key).

    ```bash
    curl https://api.anthropic.com/v1/messages \
      -H "content-type: application/json" \
      -H "Authorization: Bearer $(ant auth print-credentials --access-token)" \
      -H "anthropic-version: 2026-10-21" \
      -d '{
        "model": "claude-opus-5-6",
        "max_tokens": 1024,
        "messages": [
          {
            "role": "user",
            "content": "Extract the key information from this email: John Smith (john@example.com) is interested in our Enterprise plan and wants to schedule a demo for next Tuesday at 2pm."
          }
        ],
        "output_config": {
          "format": {
            "type": "json_schema",
            "schema": {
              "type": "object",
              "properties": {
                "name": {"type": "string"},
                "email": {"type": "string"},
                "plan_interest": {"type": "string"},
                "demo_requested": {"type": "boolean"}
              },
              "required": ["name", "email", "plan_interest", "demo_requested"],
              "additionalProperties": false
            }
          }
        }
      }'
    ```

    Claude returns JSON like this in the response’s text content block:

    ```json Output
    {
      "name": "John Smith",
      "email": "john@example.com",
      "plan_interest": "Enterprise",
      "demo_requested": true
    }
    ```
  </Tab>

  <Tab title="CLI">
    ```bash
    ant messages create <<'YAML'
    model: claude-opus-5-6
    max_tokens: 1024
    messages:
      - role: user
        content: >-
          Extract the key information from this email: John Smith
          (john@example.com) is interested in our Enterprise plan and wants
          to schedule a demo for next Tuesday at 2pm.
    output_config:
      format:
        type: json_schema
        schema:
          type: object
          properties:
            name: {type: string}
            email: {type: string}
            plan_interest: {type: string}
            demo_requested: {type: boolean}
          required: [name, email, plan_interest, demo_requested]
          additionalProperties: false
    YAML
    ```

    Claude returns JSON like this in the response’s text content block:

    ```json Output
    {
      "name": "John Smith",
      "email": "john@example.com",
      "plan_interest": "Enterprise",
      "demo_requested": true
    }
    ```
  </Tab>

  <Tab title="Python">
    ```python
    from anthropic import Anthropic
    from pydantic import BaseModel


    class ContactInfo(BaseModel):
        name: str
        email: str
        plan_interest: str
        demo_requested: bool


    client = Anthropic()

    response = client.messages.parse(
        model="claude-opus-5-6",
        max_tokens=1024,
        messages=[
            {
                "role": "user",
                "content": (
                    "Extract the key information from this email: "
                    "John Smith (john@example.com) is interested in our Enterprise plan "
                    "and wants to schedule a demo for next Tuesday at 2pm."
                ),
            }
        ],
        output_format=ContactInfo,
    )

    print(response.parsed_output)
    ```

    The recommended method is `client.messages.parse()`. Pass it a [Pydantic](https://docs.pydantic.dev/) model as `output_format`. The SDK transforms the model’s schema, sends it as `output_config.format`, validates the response, and returns the parsed model in `parsed_output`.

    The previous example outputs:

    ```text Output wrap
    name='John Smith' email='john@example.com' plan_interest='Enterprise' demo_requested=True
    ```
  </Tab>

  <Tab title="TypeScript">
    ```typescript
    import Anthropic from "@anthropic-ai/sdk";
    import { z } from "zod";
    import { zodOutputFormat } from "@anthropic-ai/sdk/helpers/zod";

    const ContactInfoSchema = z.object({
      name: z.string(),
      email: z.string(),
      plan_interest: z.string(),
      demo_requested: z.boolean()
    });

    const client = new Anthropic();

    const response = await client.messages.parse({
      model: "claude-opus-5-6",
      max_tokens: 1024,
      messages: [
        {
          role: "user",
          content:
            "Extract the key information from this email: " +
            "John Smith (john@example.com) is interested in our Enterprise plan " +
            "and wants to schedule a demo for next Tuesday at 2pm."
        }
      ],
      output_config: { format: zodOutputFormat(ContactInfoSchema) }
    });

    // Automatically parsed and validated
    console.log(response.parsed_output);
    ```

    Wrap a [Zod](https://zod.dev/) schema in `zodOutputFormat()` and pass it to `client.messages.parse()` as `output_config.format`. `zodOutputFormat()` transforms the schema, and `parse()` validates the response and returns the parsed result in `parsed_output`, typed to match the schema.

    The previous example outputs:

    ```text Output wrap
    {
      name: 'John Smith',
      email: 'john@example.com',
      plan_interest: 'Enterprise',
      demo_requested: true
    }
    ```
  </Tab>

  <Tab title="C#">
    ```csharp
    using System;
    using System.Linq;
    using Anthropic;
    using Anthropic.Models.Messages;
    using Anthropic.Services;

    var client = new AnthropicClient();

    var response = await client.Messages.Create<ContactInfo>(new MessageCreateParams
    {
        Model = Model.ClaudeOpus5_6,
        MaxTokens = 1024,
        Messages = [
            new UserMessageParam
            {
                Content = "Extract the key information from this email: "
                    + "John Smith (john@example.com) is interested in our Enterprise plan "
                    + "and wants to schedule a demo for next Tuesday at 2pm."
            }
        ],
    });

    if (response.Content.Select(block => block.Parsed()).OfType<ContactInfo>().FirstOrDefault() is { } contact)
    {
        Console.WriteLine(contact);
    }

    public record ContactInfo
    {
        public string Name { get; set; } = "";
        public string Email { get; set; } = "";
        public string PlanInterest { get; set; } = "";
        public bool DemoRequested { get; set; }
    }
    ```

    Pass a plain C# class or record to the generic `Create<T>()` overload. The SDK derives a JSON schema from the type, transforms it, and parses each text block back into it.

    The previous example outputs:

    ```text Output wrap
    ContactInfo { Name = John Smith, Email = john@example.com, PlanInterest = Enterprise, DemoRequested = True }
    ```
  </Tab>

  <Tab title="Go">
    ```go
    package main

    import (
    	"context"
    	"fmt"

    	"github.com/anthropics/anthropic-sdk-go/v2"
    )

    type ContactInfo struct {
    	Name          string `json:"name"`
    	Email         string `json:"email"`
    	PlanInterest  string `json:"plan_interest"`
    	DemoRequested bool   `json:"demo_requested"`
    }

    func main() {
    	client := anthropic.NewClient()

    	var contact ContactInfo
    	_, err := client.Beta.Messages.New(context.Background(), anthropic.BetaMessageNewParams{
    		Model:     anthropic.ModelClaudeOpus5_6,
    		MaxTokens: 1024,
    		Messages: []anthropic.BetaMessageParam{
    			anthropic.NewBetaUserMessage(anthropic.NewBetaTextBlock(
    				"Extract the key information from this email: " +
    					"John Smith (john@example.com) is interested in our Enterprise plan " +
    					"and wants to schedule a demo for next Tuesday at 2pm.",
    			)),
    		},
    		OutputConfig: anthropic.BetaOutputConfigParam{
    			Format: anthropic.BetaJSONOutputFormatParam{Schema: &contact},
    		},
    	})
    	if err != nil {
    		panic(err)
    	}

    	fmt.Printf("%#v\n", contact)
    }
    ```

    The SDK generates and transforms the JSON schema from the struct and unmarshals the response into it. Passing a struct as the schema is in beta in Go, so this example uses `client.Beta.Messages.New`. To use the stable `client.Messages.New`, pass a [raw JSON schema](https://platform.claude.com/docs/en/build-with-claude/structured-outputs/raw-json-schema).

    The previous example outputs:

    ```text Output wrap
    main.ContactInfo{Name:"John Smith", Email:"john@example.com", PlanInterest:"Enterprise", DemoRequested:true}
    ```
  </Tab>

  <Tab title="Java">
    ```java
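    import com.anthropic.client.AnthropicClient;
    import com.anthropic.client.okhttp.AnthropicOkHttpClient;
    import com.anthropic.models.messages.MessageCreateParams;
    import com.anthropic.models.messages.Model;
    import com.anthropic.models.messages.StructuredMessage;
    import com.anthropic.models.messages.StructuredMessageCreateParams;
    import com.fasterxml.jackson.databind.ObjectMapper;

    static class ContactInfo {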
        public String name;
        public String email;
        public String plan_interest;
        public boolean demo_requested;
    }

    void main() throws Exception {
        AnthropicClient client = AnthropicOkHttpClient.fromEnv();

        StructuredMessageCreateParams<ContactInfo> params = MessageCreateParams.builder()
            .model(Model.CLAUDE_OPUS_5_6)
            .maxTokens(1024)
            .addUserMessage("Extract the key information from this email: "
                + "John Smith (john@example.com) is interested in our Enterprise plan "
                + "and wants to schedule a demo for next Tuesday at 2pm.")
            .outputConfig(ContactInfo.class)
            .build();

        StructuredMessage<ContactInfo> response = client.messages().create(params);
        ContactInfo contact = response.content().stream()
            .flatMap(block -> block.text().stream())
            .findFirst().orElseThrow().text();
        IO.println(new ObjectMapper().writeValueAsString(contact));
    }
    ```

    When you pass a Java class to `outputConfig()`, the SDK derives a JSON schema from it and validates the schema. The builder then produces a `StructuredMessageCreateParams<T>`. Rather than transforming the schema, the SDK’s local validation rejects [constraints not supported by the API](https://platform.claude.com/docs/en/build-with-claude/structured-outputs/schema-rules#json-schema-limitations). Read the parsed result with `response.content().stream().flatMap(block -> block.text().stream()).findFirst().orElseThrow().text()`.

    The previous example outputs:

    ```json Output
    {"name":"John Smith","email":"john@example.com","plan_interest":"Enterprise","demo_requested":true}
    ```

    Declare your schema classes as top-level classes or `static` nested classes. For the reason and for more options, see [Java SDK helpers](https://platform.claude.com/docs/en/build-with-claude/structured-outputs/sdk-helpers#java).
  </Tab>

  <Tab title="PHP">
    ```php
    <?php

    require_once __DIR__ . '/vendor/autoload.php';

    use Anthropic\Client;
    use Anthropic\Lib\Concerns\StructuredOutputModelTrait;
    use Anthropic\Lib\Contracts\StructuredOutputModel;

    $client = new Client();

    class ContactInfo implements StructuredOutputModel
    {
        use StructuredOutputModelTrait;

        public string $name;
        public string $email;
        public string $plan_interest;
        public bool $demo_requested;
    }

    $message = $client->messages->create(
        maxTokens: 1024,
        messages: [
            [
                'role' => 'user',
                'content' => 'Extract the key information from this email: '
                    . 'John Smith (john@example.com) is interested in our Enterprise plan '
                    . 'and wants to schedule a demo for next Tuesday at 2pm.',
            ],
        ],
        model: 'claude-opus-5-6',
        outputConfig: ['format' => ContactInfo::class],
    );

    $contact = $message->parsedOutput();
    if ($contact instanceof ContactInfo) {
        var_dump($contact);
    }
    ```

    Define a class that implements `StructuredOutputModel` and uses `StructuredOutputModelTrait`, and pass its name in `outputConfig: ['format' => MyClass::class]`. The SDK derives a JSON schema from the class’s PHP 8 property types, transforms it, and returns a typed instance from `$message->parsedOutput()`.

    `parsedOutput()` returns your model instance on success, or `null` (or an error array) if parsing fails. Use `instanceof` to narrow the type before accessing fields.

    The previous example outputs:

    ```text Output wrap
    object(ContactInfo)#42 (4) {
      ["name"]=>
      string(10) "John Smith"
      ["email"]=>
      string(16) "john@example.com"
      ["plan_interest"]=>
      string(10) "Enterprise"
      ["demo_requested"]=>
      bool(true)
    }
    ```

    For type mapping and constraints, see [PHP SDK helpers](https://platform.claude.com/docs/en/build-with-claude/structured-outputs/sdk-helpers#php).
  </Tab>

  <Tab title="Ruby">
    ```ruby
    require "anthropic"

    client = Anthropic::Client.new

    class ContactInfo < Anthropic::BaseModel
      required :name, String
      required :email, String
      required :plan_interest, String
      required :demo_requested, Anthropic::Boolean
    end

    message = client.messages.create(
      model: Anthropic::Model::CLAUDE_OPUS_5_6,
      max_tokens: 1024,
      messages: [{
        role: "user",
        content: "Extract the key information from this email: " \
          "John Smith (john@example.com) is interested in our Enterprise plan " \
          "and wants to schedule a demo for next Tuesday at 2pm."
      }],
      output_config: { format: ContactInfo }
    )

    contact = message.parsed_output
    puts contact
    ```

    Define a class that extends `Anthropic::BaseModel` and pass it to `messages.create()` as `output_config: { format: Model }`. The SDK derives a JSON schema from the class, transforms it, and assigns the parsed result to the response’s `parsed_output` attribute as a typed Ruby object.

    The previous example outputs:

    ```text Output wrap
    {name: "John Smith", email: "john@example.com", plan_interest: "Enterprise", demo_requested: true}
    ```

    For typed arrays, enums, and unions, see [Ruby SDK helpers](https://platform.claude.com/docs/en/build-with-claude/structured-outputs/sdk-helpers#ruby).
  </Tab>

  <Tab title="Rust">
    ```rust
    // cargo add anthropic schemars serde tokio --features anthropic/schemars,serde/derive,tokio/macros,tokio/rt-multi-thread
    use anthropic::{
        Client,
        types::messages::{MessageCreateParams, MessageParam, Model},
    };
    use schemars::JsonSchema;
    use serde::Deserialize;

    #[derive(Debug, Deserialize, JsonSchema)]
    struct ContactInfo {
        name: String,
        email: String,
        plan_interest: String,
        demo_requested: bool,
    }

    #[tokio::main]
    async fn main() -> anthropic::Result<()> {
        let client = Client::from_env()?;

        let prompt = "Extract the key information from this email: \
            John Smith (john@example.com) is interested in our Enterprise plan \
            and wants to schedule a demo for next Tuesday at 2pm.";
        let question = MessageParam::user(prompt);
        let params = MessageCreateParams::builder()
            .model(Model::ClaudeOpus5_6)
            .max_tokens(1024)
            .messages([question])
            .build();
        let response = client.messages().parse::<ContactInfo>(params).await?;
        println!("{:?}", response.parsed_output?);
        Ok(())
    }
    ```

    Derive `Deserialize` and `JsonSchema` (from the [`schemars` crate](https://docs.rs/schemars)) for your type, and name it in `parse()`. The SDK transforms the type’s schema, sends it as `output_config.format`, and returns the deserialized value in `parsed_output`.

    The previous example outputs:

    ```text Output wrap
    ContactInfo { name: "John Smith", email: "john@example.com", plan_interest: "Enterprise", demo_requested: true }
    ```
  </Tab>
</Tabs>

List every key of an object in your schema. A map, dictionary, or key-value record type declares no keys, so it gives Claude nothing to fill. If you don’t know the keys in advance, see [Objects with arbitrary keys](https://platform.claude.com/docs/en/build-with-claude/structured-outputs/schema-rules#objects-with-arbitrary-keys) in Structured outputs schema rules.
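
The linked page’s recommendation is to ask for an array of key and value pairs. You can then build the dictionary in your code. The `attributes` field and the sample output are hypothetical.

```python
import json

# Each object lists its keys, and the unknown names
# travel as data in the "key" field.
schema = {
    "type": "object",
    "properties": {
        "attributes": {
            "type": "array",
            "items": {
                "type": "object",
                "properties": {
                    "key": {"type": "string"},
                    "value": {"type": "string"},
                },
                "required": ["key", "value"],
                "additionalProperties": False,
            },
        }
    },
    "required": ["attributes"],
    "additionalProperties": False,
}

# Hypothetical text block content that follows the schema.
text = '{"attributes": [{"key": "plan", "value": "Enterprise"}, {"key": "day", "value": "Tuesday"}]}'

# Rebuild the dictionary. If a key repeats, the last value wins.
attributes = {pair["key"]: pair["value"] for pair in json.loads(text)["attributes"]}

print(attributes)  # {'plan': 'Enterprise', 'day': 'Tuesday'}
```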

## Considerations

* **Stop reasons:** Check the [stop reason](https://platform.claude.com/docs/en/build-with-claude/handling-stop-reasons) before you parse. A refusal or the token limit can end a response early.
* **Unenforced values:** The API doesn’t enforce [string lengths](https://platform.claude.com/docs/en/build-with-claude/structured-outputs/schema-rules#unsupported-features) or [some nonstandard keywords](https://platform.claude.com/docs/en/build-with-claude/structured-outputs/schema-rules#schema-keywords). Check these values in your code. The same applies to strict tool inputs.
* **Server tools:** With [server tools](https://platform.claude.com/docs/en/agents-and-tools/tool-use/server-tools), read the JSON from the last `text` block. An earlier block can hold JSON or text that Claude wrote around a tool call, such as a web search. The Python and TypeScript parse helpers read the first `text` block, so call `client.messages.create()` for these requests.
* **Schema support:** Structured outputs support standard JSON Schema, subject to the [JSON Schema limitations](https://platform.claude.com/docs/en/build-with-claude/structured-outputs/schema-rules#json-schema-limitations) and [complexity limits](https://platform.claude.com/docs/en/build-with-claude/structured-outputs/schema-rules#schema-complexity-limits).
* **Latency:** The API [compiles a JSON output schema](https://platform.claude.com/docs/en/build-with-claude/structured-outputs/schema-rules#schema-compilation) before Claude runs, which can add latency for a large schema.
* **Token costs:** Claude automatically receives an additional system prompt that explains the output format. Like any other system prompt, it counts toward your input tokens, so the count rises slightly. For token rates, see [Pricing](https://platform.claude.com/docs/en/about-claude/pricing).
* **Billing:** You might be billed in the [rare case when Claude isn’t able to match your schema](https://platform.claude.com/docs/en/build-with-claude/structured-outputs/troubleshooting#schema-enforcement-failed).
* **Prompt caching:** Changing `output_config.format` invalidates any [prompt cache](https://platform.claude.com/docs/en/build-with-claude/prompt-caching) for that conversation thread.
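
The stop reason, unenforced value, and server tool checks can be combined in one function. This is a minimal sketch that assumes the response is a plain dictionary and treats only `end_turn` as a complete response. The `read_output` helper, the `summary` field, its length limit, and the sample message are hypothetical.

```python
import json

MAX_SUMMARY_LENGTH = 80  # Hypothetical limit that the API doesn't enforce.


def read_output(message):
    """Hypothetical helper: validate a response, then return its JSON."""
    # Assumption: any stop reason other than end_turn means the JSON is unusable.
    if message["stop_reason"] != "end_turn":
        raise ValueError(f"Unusable response: {message['stop_reason']}")

    # With server tools, the JSON is in the last text block.
    texts = [block["text"] for block in message["content"] if block["type"] == "text"]
    data = json.loads(texts[-1])

    # String lengths aren't enforced by the API, so check them here.
    if len(data["summary"]) > MAX_SUMMARY_LENGTH:
        raise ValueError("summary is too long")
    return data


# Hypothetical, abbreviated response that used a server tool.
message = {
    "stop_reason": "end_turn",
    "content": [
        {"type": "text", "text": "I'll search for that."},
        {"type": "server_tool_use", "name": "web_search"},
        {"type": "text", "text": '{"summary": "Demo requested for Tuesday."}'},
    ],
}

print(read_output(message))  # {'summary': 'Demo requested for Tuesday.'}
```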

## Streaming structured outputs

Structured outputs stream in pieces whose size might change. During a long pause, the API sends [`ping` events](https://platform.claude.com/docs/en/build-with-claude/streaming#ping-events). These events can be 30 seconds apart, so set idle timeouts longer than 30 seconds.

* **JSON outputs** arrive one key and value at a time. After its first 200 bytes, a long string value usually arrives word by word.
* **Strict tool inputs** can arrive all at once at the end of the call or one parameter at a time. See [Streaming strict tool calls](https://platform.claude.com/docs/en/agents-and-tools/tool-use/strict-tool-use#streaming-strict-tool-calls).

In JSON outputs, the following values can arrive all at once:

* A list of strings or numbers
* A string with `enum`, `const`, `format`, or `pattern`
* Any long string on Claude Models on Google Cloud (Google managed) or Amazon Bedrock

Check the stop reason in the `message_delta` event before you use the output.
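
A minimal sketch of that order of operations, assuming the stream events are already decoded into dictionaries, the response has a single text block, and only `end_turn` counts as complete. The `collect_json` helper and the sample events are hypothetical.

```python
import json


def collect_json(events):
    """Hypothetical helper: buffer text deltas, check the stop reason, then parse."""
    chunks = []
    stop_reason = None
    for event in events:
        if event["type"] == "content_block_delta" and event["delta"]["type"] == "text_delta":
            chunks.append(event["delta"]["text"])
        elif event["type"] == "message_delta":
            stop_reason = event["delta"]["stop_reason"]
        # Other events, such as ping, carry no output and are skipped.

    # Assumption: only end_turn marks a complete response.
    if stop_reason != "end_turn":
        raise ValueError(f"Unusable response: {stop_reason}")
    return json.loads("".join(chunks))


# Hypothetical, abbreviated event sequence.
events = [
    {"type": "content_block_delta", "delta": {"type": "text_delta", "text": '{"name": "John Smith",'}},
    {"type": "ping"},
    {"type": "content_block_delta", "delta": {"type": "text_delta", "text": ' "demo_requested": true}'}},
    {"type": "message_delta", "delta": {"stop_reason": "end_turn"}},
]

print(collect_json(events))  # {'name': 'John Smith', 'demo_requested': True}
```

Because the function parses only after the stream ends, it doesn’t depend on the size of each piece.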

## Feature compatibility

Structured outputs work with these features:

* **[Batch processing](https://platform.claude.com/docs/en/build-with-claude/batch-processing):** Process structured outputs at scale at a 50 percent discount.
* **[Token counting](https://platform.claude.com/docs/en/build-with-claude/token-counting):** Count tokens without compiling the schema.
* **[Streaming](https://platform.claude.com/docs/en/build-with-claude/streaming):** Receive structured outputs in pieces (see [Streaming structured outputs](https://platform.claude.com/docs/en/build-with-claude/structured-outputs#streaming-structured-outputs)).

JSON outputs are incompatible with these features:

* **[Citations](https://platform.claude.com/docs/en/build-with-claude/citations):** Citations require interleaving citation blocks with text, which conflicts with strict JSON schema constraints. The API returns a 400 error if you enable citations with `output_config.format`. With web search, the request succeeds, but the JSON carries no citations. To extract structured data with a citation for each value, see [Get structured data with citations](https://platform.claude.com/docs/en/build-with-claude/citations#get-structured-data-with-citations).
* **Message prefilling:** You can’t prefill Claude’s response in a request that uses JSON outputs.
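
If you build requests dynamically, a local check can catch both conflicts before you send the request. This sketch assumes that a prefill is a final `assistant` message and that citations are turned on with `"citations": {"enabled": true}` on a content block. The `find_conflicts` helper and the sample request are hypothetical.

```python
def find_conflicts(request):
    """Hypothetical helper: list features that conflict with JSON outputs."""
    if "format" not in request.get("output_config", {}):
        return []  # The request doesn't use JSON outputs.

    conflicts = []
    messages = request["messages"]

    # Assumption: citations are enabled per content block.
    blocks = [
        block
        for message in messages
        if isinstance(message["content"], list)
        for block in message["content"]
    ]
    if any(
        isinstance(block.get("citations"), dict) and block["citations"].get("enabled")
        for block in blocks
    ):
        conflicts.append("citations")

    # Assumption: a final assistant message is a prefill.
    if messages[-1]["role"] == "assistant":
        conflicts.append("prefill")
    return conflicts


# Hypothetical, abbreviated request that has both conflicts.
request = {
    "output_config": {"format": {"type": "json_schema", "schema": {}}},
    "messages": [
        {"role": "user", "content": [{"type": "document", "citations": {"enabled": True}}]},
        {"role": "assistant", "content": "{"},
    ],
}

print(find_conflicts(request))  # ['citations', 'prefill']
```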

## Migrate from the beta

Move your schema from the API’s `output_format` field to `output_config.format`, which doesn’t require a beta header. The `output_format` field is deprecated. To use it anyway, add the `structured-outputs-2025-11-13` beta header. Without that header, the API returns a 400 error.

In the Python SDK (v1.0 and later), a schema dictionary passed as `output_format={...}` raises a `TypeError`. Use `output_config` instead. A Pydantic model passed as `output_format=Model` to `parse()` or `stream()` works with no change and no beta header, because the SDK sends it as `output_config`. For a full `output_config.format` request, see [Using a raw JSON schema for structured outputs](https://platform.claude.com/docs/en/build-with-claude/structured-outputs/raw-json-schema).
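
For request bodies that you build as dictionaries, the move can be sketched as follows. It assumes the old `output_format` value already has the `type` and `schema` keys that `output_config.format` expects. The `migrate_request` helper is hypothetical.

```python
def migrate_request(body):
    """Hypothetical helper: move output_format to output_config.format."""
    migrated = dict(body)  # Shallow copy, so the original body is unchanged.
    if "output_format" in migrated:
        # Assumption: the value keeps the same shape in its new location.
        output_format = migrated.pop("output_format")
        # Keep any other settings that output_config already holds.
        migrated["output_config"] = {
            **migrated.get("output_config", {}),
            "format": output_format,
        }
    return migrated


# Abbreviated request body that uses the deprecated field.
old_body = {
    "model": "claude-opus-5-6",
    "max_tokens": 1024,
    "output_format": {"type": "json_schema", "schema": {"type": "object"}},
}
new_body = migrate_request(old_body)

print(new_body["output_config"]["format"]["type"])  # json_schema
```

The helper changes only the body. The migrated request doesn’t need the `structured-outputs-2025-11-13` beta header.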

## Availability

Structured outputs are available on every model and are eligible for HIPAA readiness.

### API support

* **[Managed Agents](https://platform.claude.com/docs/en/managed-agents/overview):** Not available.

#### Claude API, [Amazon Bedrock](https://platform.claude.com/docs/en/build-with-claude/claude-in-amazon-bedrock), [Amazon Bedrock (bedrock-runtime)](https://platform.claude.com/docs/en/build-with-claude/claude-on-amazon-bedrock-legacy), [Claude Platform on AWS](https://platform.claude.com/docs/en/build-with-claude/claude-platform-on-aws), [Claude Models on Google Cloud (Anthropic managed)](https://platform.claude.com/docs/en/build-with-claude/claude-models-on-google-cloud/anthropic-managed), [Claude Models on Google Cloud (Google managed)](https://platform.claude.com/docs/en/build-with-claude/claude-models-on-google-cloud/google-managed), [Microsoft Foundry](https://platform.claude.com/docs/en/build-with-claude/claude-in-microsoft-foundry)

| API | Status | Models |
| ----- | ----- | ----- |
| [Messages API](https://platform.claude.com/docs/en/build-with-claude/working-with-messages) | Available | [All models](https://platform.claude.com/docs/en/models/overview) |

### Data handling

[Data handling overview](https://platform.claude.com/docs/en/manage-claude/api-and-data-retention#feature-eligibility)

| Item | Zero data retention | HIPAA |
| ----- | ----- | ----- |
| Status | Eligible (qualified; restrictions apply to [Covered Models](https://platform.claude.com/docs/en/manage-claude/api-and-data-retention#model-specific-data-retention-requirements)) | Eligible |
| Details | Your prompts and Claude’s outputs are not stored. Only the JSON schema is cached, for up to 24 hours since last use. This also covers strict tool use (`strict: true` on tools), which uses the same grammar pipeline. [Learn more](https://platform.claude.com/docs/en/build-with-claude/structured-outputs#data-retention) | PHI must not be included in JSON schema definitions; see PHI handling guidelines. [Learn more](https://platform.claude.com/docs/en/manage-claude/api-and-data-retention#phi-handling-guidelines) |

Applicable endpoints:

* `/v1/messages`

When you use structured outputs, prompts and responses are processed with zero data retention (ZDR). They are not retained beyond the API response unless a model’s own [data retention requirements](https://platform.claude.com/docs/en/manage-claude/api-and-data-retention#model-specific-data-retention-requirements) apply, or unless retention is needed to comply with law or combat misuse. As an optimization, the JSON schema itself is cached for up to 24 hours after its last use.

Structured outputs are HIPAA eligible, but **protected health information (PHI) must not be included in JSON schema definitions**. The API compiles JSON schemas into grammars that are cached separately from message content, and these cached schemas do not receive the same PHI protections as prompts and responses. Do not include PHI in schema property names, `enum` values, `const` values, or `pattern` regular expressions. PHI should appear only in message content (prompts and responses), where it is protected under HIPAA safeguards.
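
To make a schema easier to review, you could list the text in those four locations. This sketch only collects the text for a person to inspect. It doesn’t detect PHI. The `strings_to_review` helper and the sample schema are hypothetical.

```python
def strings_to_review(schema):
    """Hypothetical helper: collect property names and enum, const, and pattern values."""
    found = []
    if isinstance(schema, list):
        for item in schema:
            found.extend(strings_to_review(item))
    elif isinstance(schema, dict):
        for keyword, value in schema.items():
            if keyword == "properties" and isinstance(value, dict):
                found.extend(value)  # The property names.
                for subschema in value.values():
                    found.extend(strings_to_review(subschema))
            elif keyword == "enum":
                found.extend(str(item) for item in value)
            elif keyword in ("const", "pattern"):
                found.append(str(value))
            else:
                # Descend into nested schemas, such as items or anyOf.
                found.extend(strings_to_review(value))
    return found


# Hypothetical schema with generic names and no patient-specific values.
schema = {
    "type": "object",
    "properties": {
        "patient_name": {"type": "string"},
        "visit_type": {"type": "string", "enum": ["intake", "follow_up"]},
        "record_id": {"type": "string", "pattern": "^MRN-[0-9]{6}$"},
    },
    "required": ["patient_name", "visit_type", "record_id"],
    "additionalProperties": False,
}

for text in strings_to_review(schema):
    print(text)
```

The rule covers the whole schema definition, so other text, such as `description` values, needs the same review.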

## Next steps

<CardGroup cols={2}>
  <Card title="Using a raw JSON schema for structured outputs" icon="code-brackets" href="https://platform.claude.com/docs/en/build-with-claude/structured-outputs/raw-json-schema">
    Send a schema from a file, an OpenAPI spec, or code.
  </Card>

  <Card title="Extracting data with structured outputs" icon="file" href="https://platform.claude.com/docs/en/build-with-claude/structured-outputs/extract-data">
    Turn unstructured text into typed fields.
  </Card>

  <Card title="Classifying content with structured outputs" icon="list" href="https://platform.claude.com/docs/en/build-with-claude/structured-outputs/classify-content">
    Sort content into categories.
  </Card>

  <Card title="Formatting API responses with structured outputs" icon="code" href="https://platform.claude.com/docs/en/build-with-claude/structured-outputs/format-api-responses">
    Generate API-ready responses.
  </Card>

  <Card title="Structured outputs schema rules" icon="check" href="https://platform.claude.com/docs/en/build-with-claude/structured-outputs/schema-rules">
    Supported JSON Schema features, property order, complexity limits, and schema compilation.
  </Card>

  <Card title="Structured outputs SDK helpers" icon="terminal" href="https://platform.claude.com/docs/en/build-with-claude/structured-outputs/sdk-helpers">
    How the SDKs transform schemas, and the Java, PHP, and Ruby options.
  </Card>

  <Card title="Troubleshooting structured outputs" icon="wrench" href="https://platform.claude.com/docs/en/build-with-claude/structured-outputs/troubleshooting">
    Fix cut-off JSON, schema errors, and unexpected values.
  </Card>

  <Card title="Tool use with Claude" icon="wrench" href="https://platform.claude.com/docs/en/agents-and-tools/tool-use/overview">
    Connect Claude to external tools and APIs. Learn where tools run and how the agentic loop works.
  </Card>
</CardGroup>
