---
title: Effort
url: https://platform.claude.com/docs/en/build-with-claude/effort
description: Control how many tokens Claude uses when responding with the effort parameter, trading off between response thoroughness and token efficiency.
featureMetadata:
  status: stable
  zdr:
    eligibility: eligible
    note: Restrictions apply to [Covered Models](https://platform.claude.com/docs/en/manage-claude/api-and-data-retention#model-specific-data-retention-requirements).
  supportedModels:
    - claude-fable-5-2
    - claude-mythos-5-2
    - claude-fable-5-1
    - claude-mythos-5-1
    - claude-fable-5
    - claude-mythos-5
    - claude-mythos-preview
    - claude-opus-5-6
    - claude-opus-5-5
    - claude-opus-5
    - claude-sonnet-5-6
    - claude-sonnet-5-5
    - claude-sonnet-5
    - claude-haiku-5-5
    - claude-opus-4-8
    - claude-opus-4-7
    - claude-opus-4-6
    - claude-sonnet-4-6
    - claude-opus-4-5-20251101
  supportedPlatforms:
    Claude API: stable
    Amazon Bedrock: stable
    Amazon Bedrock (bedrock-runtime): stable
    Claude Platform on AWS: stable
    Claude Models on Google Cloud (Anthropic managed): stable
    Claude Models on Google Cloud (Google managed): stable
    Microsoft Foundry: stable
---

**API support**: Usage differs by product.

* **Messages API**: Set `output_config.effort` on the request. With no value, the model’s default level applies.
* **Managed Agents**: Set `effort` on the agent’s model object, or in a session’s model override. With no value, a default level applies, which for some models differs from the Messages API default.

The effort parameter lets you control how many tokens Claude spends when responding to requests. You can trade off between response thoroughness and token efficiency with a single model.

<Tip>
  To learn how effort interacts with thinking and which control to reach for, see [Thinking and effort](https://platform.claude.com/docs/en/build-with-claude/thinking/reference/configuration#thinking-and-effort). Where adaptive thinking is available, effort is the recommended way to control thinking depth.
</Tip>

## Set the effort level

Set `output_config.effort` on the request. The following example runs one request at `medium` effort.

<CodeGroup>
  ```bash cURL
  curl https://api.anthropic.com/v1/messages \
    -H "x-api-key: $ANTHROPIC_API_KEY" \
    -H "anthropic-version: 2026-10-21" \
    -H "content-type: application/json" \
    -d '{
      "model": "claude-opus-5-6",
      "max_tokens": 4096,
      "messages": [{
        "role": "user",
        "content": "Analyze the trade-offs between microservices and monolithic architectures"
      }],
      "output_config": {
        "effort": "medium"
      }
    }'
  ```

  ```bash CLI
  ant messages create \
    --model claude-opus-5-6 \
    --max-tokens 4096 \
    --output-config '{effort: medium}' \
    --message '{role: user, content: "Analyze the trade-offs between microservices and monolithic architectures"}'
  ```

  ```python Python
  import anthropic

  # Reads the API key from the ANTHROPIC_API_KEY environment variable.
  client = anthropic.Anthropic()

  response = client.messages.create(
      model="claude-opus-5-6",
      max_tokens=4096,
      messages=[
          {
              "role": "user",
              "content": "Analyze the trade-offs between microservices and monolithic architectures",
          }
      ],
      output_config={"effort": "medium"},
  )

  for block in response.content:
      if block.type == "text":
          print(block.text)
  ```

  ```typescript TypeScript
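  import Anthropic from "@anthropic-ai/sdk";

  // Reads the API key from the ANTHROPIC_API_KEY environment variable.
  const client = new Anthropic();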

  const response = await client.messages.create({
    model: "claude-opus-5-6",
    max_tokens: 4096,
    messages: [
      {
        role: "user",
        content: "Analyze the trade-offs between microservices and monolithic architectures"
      }
    ],
    output_config: {
      effort: "medium"
    }
  });

  const textBlock = response.content.find((block) => block.type === "text");
  console.log(textBlock?.text);
  ```

  ```csharp C#
  using Anthropic;
  using Anthropic.Models.Messages;

  AnthropicClient client = new();

  var parameters = new MessageCreateParams
  {
      Model = Model.ClaudeOpus5_6,
      MaxTokens = 4096,
      Messages = [
          new UserMessageParam
          {
              Content = "Analyze the trade-offs between microservices and monolithic architectures"
          }
      ],
      OutputConfig = new OutputConfig
      {
          Effort = Effort.Medium
      }
  };

  var message = await client.Messages.Create(parameters);
  foreach (var block in message.Content)
  {
      if (block.TryPickText(out var textBlock))
      {
          Console.WriteLine(textBlock.Text);
      }
  }
  ```

  ```go Go
  package main

  import (
  	"context"
  	"fmt"
  	"log"

  	"github.com/anthropics/anthropic-sdk-go/v2"
  )

  func main() {
  	client := anthropic.NewClient()

  	response, err := client.Messages.New(context.TODO(), anthropic.MessageNewParams{
  		Model:     anthropic.ModelClaudeOpus5_6,
  		MaxTokens: 4096,
  		Messages: []anthropic.MessageParam{
  			anthropic.NewUserMessage(anthropic.NewTextBlock("Analyze the trade-offs between microservices and monolithic architectures")),
  		},
  		OutputConfig: anthropic.OutputConfigParam{
  			Effort: anthropic.OutputConfigEffortMedium,
  		},
  	})
  	if err != nil {
  		log.Fatal(err)
  	}
  	// Print only the text blocks of the response.
  	for _, block := range response.Content {
  		if textBlock, ok := block.AsAny().(anthropic.TextBlock); ok {
  			fmt.Println(textBlock.Text)
  		}
  	}
  }
  ```

  ```java Java
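  import com.anthropic.client.AnthropicClient;
  import com.anthropic.client.okhttp.AnthropicOkHttpClient;
  import com.anthropic.models.messages.Message;
  import com.anthropic.models.messages.MessageCreateParams;
  import com.anthropic.models.messages.Model;
  import com.anthropic.models.messages.OutputConfig;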

  void main() {
      AnthropicClient client = AnthropicOkHttpClient.fromEnv();

      MessageCreateParams params = MessageCreateParams.builder()
          .model(Model.CLAUDE_OPUS_5_6)
          .maxTokens(4096L)
          .addUserMessage("Analyze the trade-offs between microservices and monolithic architectures")
          .outputConfig(OutputConfig.builder()
              .effort(OutputConfig.Effort.MEDIUM)
              .build())
          .build();

      Message response = client.messages().create(params);
      response.content().stream()
          .flatMap(block -> block.text().stream())
          .forEach(textBlock -> IO.println(textBlock.text()));
  }
  ```

  ```php PHP
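  <?php

  // Assumes the SDK was installed with Composer in this directory.
  require_once __DIR__ . '/vendor/autoload.php';

  use Anthropic\Client;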
  use Anthropic\Messages\Model;
  use Anthropic\Messages\TextBlock;

  $client = new Client();

  $message = $client->messages->create(
      maxTokens: 4096,
      messages: [
          ['role' => 'user', 'content' => 'Analyze the trade-offs between microservices and monolithic architectures']
      ],
      model: Model::CLAUDE_OPUS_5_6,
      outputConfig: ['effort' => 'medium'],
  );

  foreach ($message->content as $block) {
      if ($block instanceof TextBlock) {
          echo $block->text, PHP_EOL;
      }
  }
  ```

  ```ruby Ruby
  require "anthropic"

  client = Anthropic::Client.new

  message = client.messages.create(
    model: Anthropic::Model::CLAUDE_OPUS_5_6,
    max_tokens: 4096,
    messages: [
      { role: "user", content: "Analyze the trade-offs between microservices and monolithic architectures" }
    ],
    output_config: {
      effort: "medium"
    }
  )

  message.content.each do |block|
    case block
    when Anthropic::Models::TextBlock
      puts block.text
    end
  end
  ```

  ```rust Rust
  let client = Client::from_env()?;

  let question = MessageParam::user(
      "Analyze the trade-offs between microservices and monolithic architectures",
  );
  let params = MessageCreateParams::builder()
      .model(Model::ClaudeOpus5_6)
      .max_tokens(4096)
      .messages([question])
      .output_config(OutputConfig::new().effort(EffortLevel::Medium))
      .build();
  let response = client.messages().create(params).await?;
  println!("{}", response.text());
  ```
</CodeGroup>

## How effort works

Higher effort levels spend more tokens for more capability. Lower levels give up some capability for faster, cheaper responses.

The effort parameter affects **all tokens** in the response, including:

* Text responses and explanations
* Tool calls and function arguments
* Thinking (when active)

Because effort applies to every output token, it works with or without thinking. Lower effort also tends to produce fewer and terser tool calls.

### Effort levels

Use the following table as a general guide. Where the [recommended effort levels](https://platform.claude.com/docs/en/build-with-claude/effort#recommended-effort-levels) for your model differ, follow those.

| Level | Description | Typical use case |
| ----- | ----- | ----- |
| `max` | Absolute maximum capability with no constraints on token spending other than the output token limit. Available on [most models](https://platform.claude.com/docs/en/build-with-claude/effort#models-that-support-max-and-xhigh). | Tasks requiring the deepest possible reasoning and most thorough analysis |
| `xhigh` | Extended capability for long-horizon work. Available on [most models](https://platform.claude.com/docs/en/build-with-claude/effort#models-that-support-max-and-xhigh). | Long-running agentic and coding tasks (over 30 minutes) with token budgets in the millions |
| `high` | Spends as many tokens as the task needs for excellent results. | Complex reasoning, difficult coding problems, agentic tasks |
| `medium` | Balanced approach with moderate token savings. | Agentic tasks that require a balance of speed, cost, and performance |
| `low` | Most efficient. Significant token savings with some capability reduction. | Simpler tasks that need the best speed and lowest costs, such as subagents |

Effort is a behavioral signal, not a strict token budget. At lower levels, Claude still thinks on sufficiently difficult problems, but less than it would at higher levels.

#### Default effort level

The following models default to `medium`:

* Claude Opus 5.6
* Claude Opus 5.5
* Claude Sonnet 5.6
* Claude Haiku 5.5

Every other [model that supports effort](https://platform.claude.com/docs/en/build-with-claude/effort#feature-availability) defaults to `high`. Setting the effort parameter to the model’s default produces exactly the same behavior as omitting it.
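Because the default depends on the model, it can help to log the level a Messages API request will run at. The following is a minimal sketch based on the list of models in this section. The `effective_effort` helper is hypothetical, and it assumes the request targets a model that supports effort.

```python
# Models that default to `medium` on the Messages API.
MEDIUM_DEFAULT_MODELS = {
    "claude-opus-5-6",
    "claude-opus-5-5",
    "claude-sonnet-5-6",
    "claude-haiku-5-5",
}


def effective_effort(request: dict) -> str:
    """Hypothetical helper: return the effort level a request runs at.

    Assumes request["model"] is a model that supports effort.
    """
    explicit = request.get("output_config", {}).get("effort")
    if explicit is not None:
        return explicit  # An explicit value overrides the default.
    return "medium" if request["model"] in MEDIUM_DEFAULT_MODELS else "high"


print(effective_effort({"model": "claude-opus-5-6"}))  # medium
print(effective_effort({"model": "claude-opus-5"}))  # high
```

This sketch covers the Messages API only. Managed Agents defaults differ for some models.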

#### Models that support `max` and `xhigh`

Claude 4.7 and later models support both levels. Claude Mythos Preview, Claude Opus 4.6, and Claude Sonnet 4.6 support `max` but not `xhigh`. No other model supports `max`.
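If one code path serves several models, you might want to fall back to a level the model accepts. The following sketch shows one possible policy: pick the highest supported level that doesn’t exceed the requested one. Both helpers and the fallback policy are hypothetical, and the sketch assumes Claude Opus 4.5 supports only `low`, `medium`, and `high`.

```python
LEVELS = ["low", "medium", "high", "xhigh", "max"]  # lowest to highest

# Models that support `max` but not `xhigh`.
MAX_WITHOUT_XHIGH = {"claude-mythos-preview", "claude-opus-4-6", "claude-sonnet-4-6"}
# Assumption: Claude Opus 4.5 supports neither `xhigh` nor `max`.
NO_XHIGH_OR_MAX = {"claude-opus-4-5-20251101"}


def supported_levels(model: str) -> list[str]:
    """Hypothetical helper: levels a model accepts, lowest to highest."""
    if model in NO_XHIGH_OR_MAX:
        return ["low", "medium", "high"]
    if model in MAX_WITHOUT_XHIGH:
        return ["low", "medium", "high", "max"]
    return list(LEVELS)


def clamp_effort(model: str, requested: str) -> str:
    """Hypothetical policy: highest supported level not above `requested`."""
    ceiling = LEVELS.index(requested)
    allowed = [lvl for lvl in supported_levels(model) if LEVELS.index(lvl) <= ceiling]
    return allowed[-1]  # Never empty, because every model lists `low`.


print(clamp_effort("claude-opus-4-6", "xhigh"))  # high
```

Rounding down rather than up keeps the fallback from silently raising cost, for example by turning `xhigh` into `max`.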

## Recommended effort levels

**[Claude Fable 5.2](https://platform.claude.com/docs/en/models/fable-5-2/overview) & [Claude Mythos 5.2](https://platform.claude.com/docs/en/models/mythos-5-2/overview)** — *For demanding reasoning and long-horizon agentic work*

Claude Fable 5.2 supports all five effort levels. The API default is `high`. Adaptive thinking is always on, so effort is your main control for thinking depth, latency, and cost.

Start with `high`. Most of the gain in capability is already present at `high`, and above it, gains are uneven and depend on the task. Step up to `xhigh` for your hardest long-running coding and agentic work, where you’ve measured a gain. Step down to `medium` or `low` where your evals show quality holds. Reserve `max` for measuring the model’s ceiling and for the rare task where time and tokens don’t matter. At `max` the model optimizes for capability without regard to token cost. It runs slower and costs more than at `xhigh`, often for only a small gain.

Run an effort sweep on your own evals rather than carrying settings over from Claude Fable 5.1. At `high` and above, set a large `max_tokens`. It’s a hard limit on total output (thinking plus response text). Effort barely changes how long the model’s replies are, so use your prompt to change reply length and tone.
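An effort sweep can be as simple as scoring every level and keeping the lowest one whose quality holds. The following is a minimal sketch. It assumes you supply `run_eval`, a function that runs your eval set at a given level and returns a score where higher is better. The helper name and the `tolerance` threshold are hypothetical.

```python
from collections.abc import Callable

LEVELS = ["low", "medium", "high", "xhigh", "max"]  # lowest to highest


def lowest_passing_level(
    run_eval: Callable[[str], float],  # Assumed: your own eval harness.
    tolerance: float = 0.01,  # Assumed: acceptable drop from the best score.
) -> str:
    """Hypothetical helper: lowest level within `tolerance` of the best score."""
    scores = {level: run_eval(level) for level in LEVELS}
    best = max(scores.values())
    # Walk up from `low` and stop at the first level that is close enough.
    return next(level for level in LEVELS if scores[level] >= best - tolerance)
```

Comparing against the best observed score, rather than the score at `max`, allows for the uneven gains above `high`.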

The same recommendations apply to Claude Mythos 5.2.

On [supported platforms](https://platform.claude.com/docs/en/build-with-claude/effort-per-message#feature-availability), Claude Fable 5.2 and Claude Mythos 5.2 also support [changing effort mid-conversation](https://platform.claude.com/docs/en/build-with-claude/effort-per-message) with a per-message `output_config`, which preserves the prompt cache.

See also: [Prompting Claude Fable 5.2](https://platform.claude.com/docs/en/build-with-claude/prompt-engineering/prompting-claude-fable-5-2#calibrate-effort)

**[Claude Opus 5.6](https://platform.claude.com/docs/en/models/opus-5-6/overview)** — *For long-running agentic coding and knowledge work*

Claude Opus 5.6 supports all five effort levels. **Start with `medium`, the default.** Set it explicitly, and then test other levels on your own tasks. Use `low` where quality holds. Use a higher level where the gain in quality is worth the cost.

[Adaptive thinking](https://platform.claude.com/docs/en/build-with-claude/thinking) is always on, so effort is your main control for how much the model thinks and what a request costs. To change the level mid-conversation and keep the prompt cache, use [per-message effort](https://platform.claude.com/docs/en/build-with-claude/effort-per-message) on [supported platforms](https://platform.claude.com/docs/en/build-with-claude/effort-per-message#feature-availability).

Thinking counts toward `max_tokens` (java, php: `maxTokens`; csharp, go: `MaxTokens`) even when its content isn’t returned, so leave room for it. For agentic coding, set the limit to 128,000 tokens, the model’s maximum. For other work at `xhigh` or `max` effort, start at 64,000. With limits this large, [stream the response](https://platform.claude.com/docs/en/build-with-claude/thinking/reference/configuration#long-requests).
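These limits can be sketched as a small helper that returns part of a request body. The helper name, the 16,000-token fallback for lower levels, and the choice to stream from 64,000 tokens up are assumptions for illustration.

```python
def opus_5_6_output_settings(
    effort: str,
    agentic_coding: bool,
    fallback_limit: int = 16_000,  # Assumed placeholder; tune on your workload.
) -> dict:
    """Hypothetical helper: output-related fields for a request body."""
    if agentic_coding:
        max_tokens = 128_000  # The model's maximum.
    elif effort in ("xhigh", "max"):
        max_tokens = 64_000  # Starting point for other work at these levels.
    else:
        max_tokens = fallback_limit
    return {
        "max_tokens": max_tokens,
        "stream": max_tokens >= 64_000,  # Assumed cutoff for "large" limits.
        "output_config": {"effort": effort},
    }


print(opus_5_6_output_settings("medium", agentic_coding=True)["max_tokens"])  # 128000
```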

If you’re moving from an earlier model, check these settings:

* **Retest your effort level.** A level doesn’t produce the same amount of thinking as on Claude Opus 5.5. The default is also one level lower than on Claude Opus 5 and earlier Opus models.
* **If your existing requests turn thinking off, omit the `thinking` (csharp, go: `Thinking`) field.** Sending `thinking: {"type": "disabled"}` [returns a 400 error](https://platform.claude.com/docs/en/build-with-claude/thinking/turn-off/troubleshooting#model-always-thinks) at every effort level.

See also: [Prompting Claude Opus 5.6](https://platform.claude.com/docs/en/build-with-claude/prompt-engineering/prompting-claude-opus-5-6#calibrate-effort)

**[Claude Sonnet 5.6](https://platform.claude.com/docs/en/models/sonnet-5-6/overview)** — *The best combination of speed and intelligence*

Claude Sonnet 5.6 supports all five effort levels. **Start with `medium`, the default.** Set it explicitly, and then test other levels on your own tasks. At `low`, the model uses fewer tokens but checks its work less. If `medium` isn’t enough, try `high` and `xhigh` before `max`, which can use many more tokens for no gain.

[Adaptive thinking](https://platform.claude.com/docs/en/build-with-claude/thinking) is always on, so effort is your main control for how much the model thinks and what a request costs. To change the level mid-conversation and keep the prompt cache, use [per-message effort](https://platform.claude.com/docs/en/build-with-claude/effort-per-message) on [supported platforms](https://platform.claude.com/docs/en/build-with-claude/effort-per-message#feature-availability).

Thinking counts toward `max_tokens` (java, php: `maxTokens`; csharp, go: `MaxTokens`), so leave room for it. The model can [reach that limit before it answers](https://platform.claude.com/docs/en/build-with-claude/thinking-troubleshooting#stopped-at-max-tokens), especially at `max` effort. If it does, lower the effort level or raise the limit, up to 128,000 tokens. With a large limit, [stream the response](https://platform.claude.com/docs/en/build-with-claude/thinking/reference/configuration#long-requests).
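One way to handle a response that stops at the limit is to retry with more room, then with less effort. The following sketch assumes `send` is your own function that posts a request body and returns the parsed response, and that a truncated response has a `stop_reason` of `"max_tokens"`. The helper names and the doubling policy are hypothetical.

```python
import copy
from collections.abc import Callable

LEVELS = ["low", "medium", "high", "xhigh", "max"]  # lowest to highest
MAX_OUTPUT_TOKENS = 128_000


def next_attempt(effort: str, max_tokens: int):
    """Hypothetical policy: raise the limit first, then lower the effort level."""
    if max_tokens < MAX_OUTPUT_TOKENS:
        return effort, min(max_tokens * 2, MAX_OUTPUT_TOKENS)
    index = LEVELS.index(effort)
    if index > 0:
        return LEVELS[index - 1], max_tokens
    return None  # Already at the largest limit and the lowest level.


def create_with_retry(send: Callable[[dict], dict], request: dict) -> dict:
    """Hypothetical helper. Assumes the request sets output_config.effort."""
    request = copy.deepcopy(request)  # Leave the caller's request unchanged.
    while True:
        response = send(request)
        if response["stop_reason"] != "max_tokens":
            return response
        attempt = next_attempt(request["output_config"]["effort"], request["max_tokens"])
        if attempt is None:
            return response  # Nothing left to adjust; return the truncated response.
        request["output_config"]["effort"], request["max_tokens"] = attempt
```

Each retry is a new request that generates tokens again, so you might prefer to cap the number of attempts.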

If you’re moving from an earlier model, check these settings:

* **Retest your effort level.** The levels are calibrated differently than on Claude Sonnet 5.5. The default is also one level lower than on earlier Sonnet models that support effort.
* **If your existing requests turn thinking off, omit the `thinking` (csharp, go: `Thinking`) field and start with `low` effort.** A thinking type of `"disabled"` or `"between_tools"` returns a 400 error at every effort level. For the full steps, see the [Claude Sonnet 5.6 migration guide](https://platform.claude.com/docs/en/models/sonnet-5-6/migration-guide#turn-off-up-front-thinking).
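These two checks can be sketched as a rewrite of an existing request body. The helper is hypothetical and covers only `model`, `thinking`, and effort, not the full migration. Resetting effort to `low` or `medium` gives you a starting point to retest from.

```python
import copy


def migrate_to_sonnet_5_6(request: dict) -> dict:
    """Hypothetical helper: adjust only the model, thinking, and effort fields."""
    migrated = copy.deepcopy(request)
    migrated["model"] = "claude-sonnet-5-6"
    thinking_type = migrated.get("thinking", {}).get("type")
    thinking_was_off = thinking_type in ("disabled", "between_tools")
    if thinking_was_off:
        del migrated["thinking"]  # Both types return a 400 error on this model.
    # Replace any carried-over level with a starting level to retest from.
    starting_level = "low" if thinking_was_off else "medium"
    migrated.setdefault("output_config", {})["effort"] = starting_level
    return migrated


old_request = {"model": "claude-sonnet-5-5", "thinking": {"type": "between_tools"}}
print(migrate_to_sonnet_5_6(old_request)["output_config"])  # {'effort': 'low'}
```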

See also: [Prompting Claude Sonnet 5.6](https://platform.claude.com/docs/en/build-with-claude/prompt-engineering/prompting-claude-sonnet-5-6#calibrate-effort)

**[Claude Haiku 5.5](https://platform.claude.com/docs/en/models/haiku-5-5/overview)** — *For high-volume, latency-sensitive tasks such as classification, extraction, and routing*

Claude Haiku 5.5 supports all five effort levels, and `medium` is the default. Effort is the main control for how much the model thinks, which in turn drives quality, latency, and cost. **Start with `medium`** for most work, including agentic coding. For other work:

* Use `low`, the cheapest and fastest level, for chat, short tool tasks, and simple, high-volume requests. In long agent prompts, the model is more likely to skip a search, stop early, or skip a check at `low`.
* Use `high` for knowledge work, longer agent tasks, and strict instruction following.
* Use `xhigh` or `max` only where your evals show a quality gain. At those levels, also compare performance, cost, and speed with Claude Sonnet 5.6.

Thinking is on by default and counts toward `max_tokens` (java, php: `maxTokens`; csharp, go: `MaxTokens`), so leave room for it. To get less thinking, lower the effort level. You can also send `thinking: {"type": "disabled"}` at `high` effort or below. At `xhigh` or `max`, disabling thinking returns a 400 error, so use adaptive thinking there: omit the `thinking` (csharp, go: `Thinking`) field or send `thinking: {"type": "adaptive"}`.

On [supported platforms](https://platform.claude.com/docs/en/build-with-claude/effort-per-message#feature-availability), Claude Haiku 5.5 also lets you [change effort mid-conversation](https://platform.claude.com/docs/en/build-with-claude/effort-per-message) with a per-message `output_config`, which preserves the prompt cache. With `thinking: {"type": "disabled"}`, effort can’t change mid-conversation: a per-message `output_config.effort` at a different level returns a 400 error. To vary effort for each turn, use adaptive thinking.
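Both restrictions on disabled thinking can be checked before you send a request. The following is a minimal sketch of such a check. The helper and its parameter names are hypothetical, and it catches only these two cases.

```python
from collections.abc import Sequence


def haiku_5_5_conflicts(
    effort: str,
    thinking_type: str = "adaptive",
    per_message_levels: Sequence[str] = (),
) -> list[str]:
    """Hypothetical helper: list effort and thinking combinations that return a 400 error."""
    conflicts = []
    if thinking_type == "disabled":
        # Disabled thinking works only at `high` effort or below.
        if effort in ("xhigh", "max"):
            conflicts.append(f"thinking can't be disabled at {effort}")
        # A per-message level that differs from the request's level is rejected.
        if any(level != effort for level in per_message_levels):
            conflicts.append("effort can't change mid-conversation with thinking disabled")
    return conflicts


print(haiku_5_5_conflicts("high", "disabled"))  # []
```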

See also: [Prompting Claude Haiku 5.5](https://platform.claude.com/docs/en/build-with-claude/prompt-engineering/prompting-claude-haiku-5-5#use-effort-to-control-thinking)

**[Claude Fable 5.1](https://platform.claude.com/docs/en/models/fable-5-1/overview) & [Claude Mythos 5.1](https://platform.claude.com/docs/en/models/mythos-5-1/overview)**

Claude Fable 5.1 supports all five effort levels. **Start with `high`, the default.** Step up to `xhigh` or `max` for the most capability-sensitive agentic and coding work, and step down to `medium` or `low` for routine or latency-sensitive work once your evals show quality holds. At `high` and above, set a large `max_tokens`. It’s a hard limit on total output (thinking plus response text).

Claude Fable 5.1 also supports [changing effort mid-conversation](https://platform.claude.com/docs/en/build-with-claude/effort-per-message) with a per-message `output_config`, which preserves the prompt cache.

See also: [Prompting Claude Fable 5.1](https://platform.claude.com/docs/en/build-with-claude/prompt-engineering/prompting-claude-fable-5-1#consider-all-effort-levels)

**[Claude Fable 5](https://platform.claude.com/docs/en/models/fable-5/overview) & [Claude Mythos 5](https://platform.claude.com/docs/en/models/mythos-5/overview)**

Effort is the primary control for trading off intelligence, latency, and cost on Claude Fable 5. **Start with `high`, the default, for most tasks**, use `xhigh` for the most capability-sensitive workloads, and step down to `medium` or `low` for routine work. Lower effort settings on Claude Fable 5 still perform well and often exceed `xhigh` performance on prior models. At `high` and `xhigh`, set a large `max_tokens`. It’s a hard limit on total output (thinking plus response text). See [Controlling spend](https://platform.claude.com/docs/en/build-with-claude/thinking/pricing#controlling-spend).

Reduce effort if a task completes but takes longer than necessary, or if you want a faster, more interactive working style.

See also: [Prompting Claude Fable 5](https://platform.claude.com/docs/en/build-with-claude/prompt-engineering/prompting-claude-fable-5)

**[Claude Opus 5.5](https://platform.claude.com/docs/en/models/opus-5-5/overview)**

Claude Opus 5.5 supports all five effort levels. **Start with `medium`, the default.** Test several levels on your own tasks rather than carrying settings over from an earlier model. Claude Opus 5 and earlier Opus models default to `high`, so a request that omits `effort` (csharp, go: `Effort`) runs one level lower on Claude Opus 5.5.

Adaptive thinking is always on and can’t be turned off, so effort is the primary control for how much the model reasons and what a request costs. Requests that set `thinking: {"type": "disabled"}` return a 400 error at every effort level.

At `xhigh` or `max`, set a large `max_tokens` (java, php: `maxTokens`; csharp, go: `MaxTokens`). It’s a hard limit on total output (thinking plus response text).

Claude Opus 5.5 also supports [changing effort mid-conversation](https://platform.claude.com/docs/en/build-with-claude/effort-per-message) with a per-message `output_config`, which preserves the prompt cache.

See also: [Prompting Claude Opus 5.5](https://platform.claude.com/docs/en/build-with-claude/prompt-engineering/prompting-claude-opus-5-5)

**[Claude Opus 5](https://platform.claude.com/docs/en/models/opus-5/overview)**

Claude Opus 5 supports all five effort levels. **Start with `high`, the default**, and adjust based on your evals: step up to `xhigh` for demanding coding and agentic work, or to `max` when a task justifies unconstrained token spending. Use `low` and `medium` liberally as your primary control for token cost and response time wherever your evals show quality holds. If you carried effort settings over from an earlier model, run a fresh effort sweep on your evals rather than reusing them.

Effort controls thinking volume, not visible response length: on Claude Opus 5, changing effort does not reliably shorten responses, so [prompt for length](https://platform.claude.com/docs/en/build-with-claude/prompt-engineering/prompting-claude-opus-5#response-length-and-verbosity) instead.

When running Claude Opus 5 at `xhigh` or `max` effort, set a large `max_tokens` so the model has room to think and act across subagents and tool calls. Starting at 64k tokens and tuning from there is a reasonable default.

On [supported platforms](https://platform.claude.com/docs/en/build-with-claude/effort-per-message#feature-availability), Claude Opus 5 also supports [changing effort mid-conversation](https://platform.claude.com/docs/en/build-with-claude/effort-per-message) with a per-message `output_config`, which preserves the prompt cache.

On Claude Opus 5, `thinking: {"type": "disabled"}` returns a 400 error at `xhigh` or `max` effort, or with a per-message effort change. To avoid the error, omit the `thinking` (csharp, go: `Thinking`) field or send `thinking: {"type": "adaptive"}`.

See also: [Prompting Claude Opus 5](https://platform.claude.com/docs/en/build-with-claude/prompt-engineering/prompting-claude-opus-5)

**[Claude Opus 4.8](https://platform.claude.com/docs/en/models/opus-4-8/overview)**

The guidance for Claude Opus 4.7 also applies to Claude Opus 4.8. **Start with `xhigh` for coding and agentic use cases**, use `high` for most other intelligence-sensitive workloads, and step down to `medium` or `low` only when you’ve measured that the lower level holds quality on your evals.

The API default is `high`. Set `effort` explicitly to use a different level. The value you pass overrides the default.

When running Claude Opus 4.8 at `xhigh` or `max` effort, set a large `max_tokens` so the model has room to think and act across subagents and tool calls. Starting at 64k tokens and tuning from there is a reasonable default.

See also: [Prompting Claude Opus 4.8](https://platform.claude.com/docs/en/build-with-claude/prompt-engineering/prompting-claude-opus-4-8)

**[Claude Opus 4.7](https://platform.claude.com/docs/en/models/opus-4-7/overview)**

**Start with `xhigh` for coding and agentic use cases**, and use `high` as the minimum for most intelligence-sensitive workloads. Step down to `medium` for cost-sensitive workloads, or up to `max` only when your evals show measurable headroom at `xhigh`.

The API default is `high`. To use `xhigh`, set `effort` explicitly. The value you pass overrides the default.

* **Low effort:** Efficient, but best for short, scoped tasks. Pair `low` with explicit checklists if your task has multiple sections.
* **Medium effort:** For typical workflows where you want good results at lower cost.
* **High effort:** For advanced use cases where token consumption still matters. This is often the best balance of quality and token efficiency.
* **Xhigh effort:** The recommended starting point for coding and agentic work, and for exploratory tasks such as repeated tool calling, detailed web search, and knowledge-base search. Expect meaningfully higher token usage than at `high`.
* **Max effort:** Reserve for frontier problems. On most workloads `max` adds significant cost for relatively small quality gains, and on some structured-output or less intelligence-sensitive tasks it can lead to overthinking.

Claude Opus 4.7 also respects effort levels more strictly than Claude Opus 4.6, especially at `low` and `medium`. At lower effort levels, the model scopes its work to what was asked rather than doing more than requested. If you observe shallow reasoning on complex problems with Claude Opus 4.7, raise effort rather than prompting around it. If you must keep effort low for latency, add targeted guidance such as “This task involves multistep reasoning. Think carefully before responding.”
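That order of preference (raise effort first, and add guidance only when latency forces `low`) might look like the following sketch. The helper, its flags, the 16,000-token limit, and the choice to put the guidance in the `system` prompt are assumptions.

```python
GUIDANCE = "This task involves multistep reasoning. Think carefully before responding."


def build_opus_4_7_request(prompt: str, is_complex: bool, latency_bound: bool) -> dict:
    """Hypothetical helper: prefer raising effort over prompting around it."""
    request = {
        "model": "claude-opus-4-7",
        "max_tokens": 16_000,  # Assumed placeholder value.
        "messages": [{"role": "user", "content": prompt}],
        "output_config": {"effort": "low"},
    }
    if is_complex and not latency_bound:
        request["output_config"]["effort"] = "high"
    elif is_complex:
        # Effort has to stay low. Assumption: the guidance goes in the system prompt.
        request["system"] = GUIDANCE
    return request
```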

When running Claude Opus 4.7 at `xhigh` or `max` effort, set a large `max_tokens` so the model has room to think and act across subagents and tool calls. Starting at 64k tokens and tuning from there is a reasonable default.

See also: [Prompting best practices](https://platform.claude.com/docs/en/build-with-claude/prompt-engineering/claude-prompting-best-practices)

**[Claude Sonnet 5.5](https://platform.claude.com/docs/en/models/sonnet-5-5/overview)**

Claude Sonnet 5.5 supports all five effort levels, and `high` is the default on the Claude API. Its levels are calibrated differently, so a level doesn’t produce the same amount of thinking as on Claude Sonnet 5. Run a fresh effort sweep on your evals rather than carrying over the setting you used on Claude Sonnet 5.

Start with `high` unless your workload is agentic or latency-sensitive. For agentic coding and multistep tool use, start with `medium` for well-specified tasks and move to `high` for harder or longer ones. For chat and other latency-sensitive work, start with `medium` or `low`. Use `xhigh` or `max` only where your evals show a quality gain.

Set `max_tokens` (java, php: `maxTokens`; csharp, go: `MaxTokens`) with room for thinking and the reply. Thinking counts toward that limit even when the thinking content isn’t returned. For agentic coding, set it to 128,000, the model’s maximum, and stream the response (see [Streaming messages](https://platform.claude.com/docs/en/build-with-claude/streaming)).

To have the model respond without thinking first, send `thinking: {"type": "between_tools"}`, not `"disabled"`. This type works at `low`, `medium`, and `high` effort. At `xhigh` or `max`, it returns a 400 error, so use adaptive thinking, the default, at those levels. See [Running without up-front thinking](https://platform.claude.com/docs/en/build-with-claude/prompt-engineering/prompting-claude-sonnet-5-5#running-without-up-front-thinking).

On [supported platforms](https://platform.claude.com/docs/en/build-with-claude/effort-per-message#feature-availability), Claude Sonnet 5.5 also supports [changing effort mid-conversation](https://platform.claude.com/docs/en/build-with-claude/effort-per-message) with a per-message `output_config`, which preserves the prompt cache. With `between_tools`, effort can’t change mid-conversation: a per-message `output_config.effort` at a different level returns a 400 error. To vary effort for each turn, use adaptive thinking.
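The rules for `between_tools` can be collected into one decision. The following sketch picks a `thinking` value for Claude Sonnet 5.5 and falls back to adaptive thinking wherever `between_tools` would return an error. The helper and its flags are hypothetical.

```python
def sonnet_5_5_thinking(effort: str, skip_up_front: bool, varies_per_turn: bool) -> dict:
    """Hypothetical helper: choose a `thinking` value that is valid for the request."""
    level_allows_it = effort in ("low", "medium", "high")
    # `between_tools` also rules out per-message effort changes.
    if skip_up_front and level_allows_it and not varies_per_turn:
        return {"type": "between_tools"}
    return {"type": "adaptive"}


print(sonnet_5_5_thinking("xhigh", skip_up_front=True, varies_per_turn=False))
# {'type': 'adaptive'}
```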

See also: [Prompting Claude Sonnet 5.5](https://platform.claude.com/docs/en/build-with-claude/prompt-engineering/prompting-claude-sonnet-5-5#calibrate-effort)

**[Claude Sonnet 5](https://platform.claude.com/docs/en/models/sonnet-5/overview)**

Claude Sonnet 5 defaults to `high` effort on the Claude API and Claude Code.

* **High effort (default):** Suitable for complex reasoning, coding, and agentic tasks where quality matters more than speed or cost.
* **Xhigh effort:** For the hardest coding and agentic tasks.
* **Medium effort:** Cost-saving step-down from the default. Comparable to Claude Sonnet 4.6 at high effort.
* **Low effort:** For high-volume or latency-sensitive workloads. Suitable for chat and non-coding use cases where faster turnaround is prioritized.
* **Max effort:** For tasks requiring the highest capability, with no constraints on token spending other than the output token limit.

See also: [Prompting Claude Sonnet 5](https://platform.claude.com/docs/en/build-with-claude/prompt-engineering/prompting-claude-sonnet-5#calibrating-effort-and-thinking-depth)

**[Claude Sonnet 4.6](https://platform.claude.com/docs/en/models/sonnet-4-6/overview)**

Claude Sonnet 4.6 defaults to `high` effort. Set effort explicitly to avoid unexpected latency:

* **Medium effort (recommended):** Best balance of speed, cost, and performance for most applications. Suitable for agentic coding, tool-heavy workflows, and code generation.
* **Low effort:** For high-volume or latency-sensitive workloads. Suitable for chat and non-coding use cases where faster turnaround is prioritized.
* **High effort:** For complex reasoning and tasks where quality matters more than speed or cost.
* **Max effort:** For tasks requiring the highest capability, with no constraints on token spending other than the output token limit.

See also: [Prompting best practices](https://platform.claude.com/docs/en/build-with-claude/prompt-engineering/claude-prompting-best-practices)

## Effort with tool use

When using tools, the effort parameter affects both the explanations around tool calls and the tool calls themselves. Lower effort levels tend to:

* Combine multiple operations into fewer tool calls
* Make fewer tool calls
* Proceed directly to action without preamble
* Use terse confirmation messages after completion

Higher effort levels might:

* Make more tool calls
* Explain the plan before taking action
* Provide detailed summaries of changes
* Include more comprehensive code comments
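These are tendencies, so it can help to measure them on your own agent runs. The following sketch summarizes the responses from one run so you can compare levels. The helper is hypothetical, and it assumes each response is the parsed JSON body, with `content` blocks and `usage.output_tokens`.

```python
def tool_use_profile(responses: list[dict]) -> dict:
    """Hypothetical helper: summarize one agent run at a single effort level.

    Assumes each item is a parsed Messages API response body.
    """
    blocks = [block for response in responses for block in response["content"]]
    return {
        # Number of tool calls across the run.
        "tool_calls": sum(1 for block in blocks if block["type"] == "tool_use"),
        # Characters of visible text, such as plans and summaries.
        "text_chars": sum(len(block["text"]) for block in blocks if block["type"] == "text"),
        # Total output tokens across the run.
        "output_tokens": sum(response["usage"]["output_tokens"] for response in responses),
    }
```

Run the same task at two levels and compare the two profiles alongside your quality scores.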

## Effort with thinking

The `thinking` parameter controls whether Claude thinks in [thinking blocks](https://platform.claude.com/docs/en/build-with-claude/thinking) before answering. The `effort` parameter controls how much work Claude puts into the whole response. In adaptive mode, that includes how often and how deeply it thinks. Don’t pass `adaptive` as an `effort` value: `adaptive` is a thinking mode, not an effort level.
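The two controls live in separate fields of the request. The following sketch sets both and rejects `adaptive` as an effort value before the request is sent. The helper, the model choice, and the 16,000-token limit are assumptions for illustration.

```python
EFFORT_LEVELS = {"low", "medium", "high", "xhigh", "max"}


def adaptive_request(prompt: str, effort: str) -> dict:
    """Hypothetical helper: adaptive thinking plus an explicit effort level."""
    if effort not in EFFORT_LEVELS:
        raise ValueError(f"{effort!r} is not an effort level")
    return {
        "model": "claude-opus-5",  # Assumed example model.
        "max_tokens": 16_000,  # Assumed placeholder value.
        "messages": [{"role": "user", "content": prompt}],
        "thinking": {"type": "adaptive"},  # The thinking mode.
        "output_config": {"effort": effort},  # How much work goes into the response.
    }
```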

At higher effort levels, Claude thinks more readily and at greater length. At lower levels, Claude can skip thinking entirely for simpler problems. In a tool-use loop, follow-up requests that only process tool results can skip thinking at any level. See [Thinking and effort](https://platform.claude.com/docs/en/build-with-claude/thinking/reference/configuration#thinking-and-effort) for full guidance on how the two controls work together.

Claude Opus 4.5 is the only extended-thinking-only model that supports effort. On this model, effort works alongside [`budget_tokens`](https://platform.claude.com/docs/en/build-with-claude/extended-thinking): set the effort level for your task, then set the thinking token budget based on how much reasoning depth the task needs.
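A request that combines the two settings might look like the following sketch. The helper and the `reply_room` parameter are hypothetical. The `"enabled"` thinking type and the 1,024-token minimum budget are assumptions taken from extended thinking rather than from this page, so confirm them in the extended thinking guide.

```python
def opus_4_5_request(prompt: str, effort: str, budget_tokens: int, reply_room: int = 4096) -> dict:
    """Hypothetical helper: effort plus an extended thinking budget."""
    # Assumption: extended thinking requires a budget of at least 1,024 tokens.
    if budget_tokens < 1024:
        raise ValueError("budget_tokens must be at least 1024")
    return {
        "model": "claude-opus-4-5-20251101",
        # Leave room for the reply on top of the thinking budget.
        "max_tokens": budget_tokens + reply_room,
        "messages": [{"role": "user", "content": prompt}],
        # Assumption: the "enabled" type turns on extended thinking.
        "thinking": {"type": "enabled", "budget_tokens": budget_tokens},
        "output_config": {"effort": effort},
    }


print(opus_4_5_request("Review this design", "medium", 8000)["max_tokens"])  # 12096
```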

Claude Opus 4.5 is deprecated on [Anthropic-operated platforms](https://platform.claude.com/docs/en/about-claude/model-deprecations#overview). For the retirement date and the recommended replacement, see [Model deprecations](https://platform.claude.com/docs/en/about-claude/model-deprecations#2026-11-23-claude-opus-4-5-model). [Partner-operated platforms](https://platform.claude.com/docs/en/about-claude/model-deprecations#overview) set their own retirement schedules.

Effort works with or without thinking; see [How effort works](https://platform.claude.com/docs/en/build-with-claude/effort#how-effort-works). For per-model thinking availability, see the [per-model configuration table](https://platform.claude.com/docs/en/build-with-claude/thinking/reference/configuration#thinking-types-by-model).

## Change effort mid-conversation

You can run later turns of a conversation at a different effort level in two ways: a per-message effort change, which keeps the prompt cache, or a new top-level value on the next request, which can invalidate all or part of the cache.

### Per-message effort

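On [models that support it](https://platform.claude.com/docs/en/build-with-claude/effort-per-message#feature-availability), [per-message effort](https://platform.claude.com/docs/en/build-with-claude/effort-per-message) sets a new level with a `system` message in `messages`.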

### Top-level effort on the next request

The top-level `output_config.effort` applies to the whole request. To run a later part of a conversation at a different level, set the new value on the next request. Because top-level effort shapes the rendered prompt, changing it between requests can invalidate cached prefixes from earlier turns. If you rely on [prompt caching](https://platform.claude.com/docs/en/build-with-claude/prompt-caching) across a long session and your model doesn’t support per-message effort, pick an effort level at the start and keep it constant.
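
A minimal sketch of holding top-level effort constant across a cached session, so that changing it is a deliberate step. The `Conversation` class, its methods, the system prompt, the model choice, and the `max_tokens` value are hypothetical, and the code builds request bodies without sending them.

```python
from dataclasses import dataclass, field


@dataclass
class Conversation:
    """Hypothetical session wrapper that reuses one top-level effort value."""

    effort: str
    system_prompt: str
    messages: list = field(default_factory=list)

    def next_request(self, user_text: str) -> dict:
        """Record a user turn and return the request body for it."""
        self.messages.append({"role": "user", "content": user_text})
        return {
            "model": "claude-opus-4-6",  # Assumption: any model that supports effort
            "max_tokens": 4096,  # Illustrative value
            "output_config": {"effort": self.effort},
            "system": [
                {
                    "type": "text",
                    "text": self.system_prompt,
                    "cache_control": {"type": "ephemeral"},  # Cache breakpoint
                }
            ],
            "messages": list(self.messages),  # Snapshot of the history so far
        }

    def record_reply(self, text: str) -> None:
        """Append the assistant's reply so the next request includes it."""
        self.messages.append({"role": "assistant", "content": text})


chat = Conversation(effort="medium", system_prompt="You are a code reviewer.")
first = chat.next_request("List the modules in this project.")
chat.record_reply("(assistant reply)")  # Placeholder for the real response text
second = chat.next_request("Which module handles authentication?")
chat.record_reply("(assistant reply)")

# Changing top-level effort here can invalidate cached prefixes from earlier turns.
chat.effort = "high"
third = chat.next_request("Audit that module for security issues.")
```

To see the effect on your own traffic, compare `usage.cache_read_input_tokens` in the responses before and after the change.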

## Best practices

1. **Set effort explicitly:** The [default differs by model](https://platform.claude.com/docs/en/build-with-claude/effort#models-that-default-to-medium), and the [right starting point](https://platform.claude.com/docs/en/build-with-claude/effort#recommended-effort-levels) depends on your model and workload.
2. **Match the level to the task:** Use `low` for simple or speed-sensitive tasks, where it can significantly reduce response times and costs. Agentic coding and complex reasoning benefit from higher levels.
3. **Test your use case:** The impact of effort levels varies by task type. Evaluate performance on your specific use cases before deploying.
4. **Hold top-level effort constant within cached conversations:** Changing it between requests can [invalidate all or part of the prompt cache](https://platform.claude.com/docs/en/build-with-claude/thinking/reference/context-and-caching#prompt-caching). To vary the level and keep the cache, use [per-message effort](https://platform.claude.com/docs/en/build-with-claude/effort-per-message) on a [model that supports it](https://platform.claude.com/docs/en/build-with-claude/effort-per-message#feature-availability).
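
Matching the level to the task and testing your use case can be combined into a simple sweep: run your test cases at each level and keep the lowest one that meets your quality bar. This is a minimal sketch; the function name, the `run_case` callback, the 90% target, and the list of levels are assumptions, so use the levels your model supports.

```python
from typing import Callable, Optional, Sequence


def lowest_passing_effort(
    cases: Sequence[str],
    run_case: Callable[[str, str], bool],
    levels: Sequence[str] = ("low", "medium", "high"),  # Assumption: lowest first
    target: float = 0.9,  # Illustrative pass-rate threshold
) -> Optional[str]:
    """Return the first level whose pass rate meets the target, or None.

    run_case(case, effort) is a hypothetical callback you supply: it sends the
    request with output_config.effort set and returns True if the output passes.
    """
    if not cases:
        raise ValueError("cases must not be empty")
    for level in levels:
        passed = sum(run_case(case, level) for case in cases)
        if passed / len(cases) >= target:
            return level
    return None
```

Run the sweep separately for each task type, since a level that passes for simple lookups might fall short for agentic coding.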

## Next steps

<CardGroup>
  <Card title="Task budgets" icon="gauge" href="https://platform.claude.com/docs/en/build-with-claude/task-budgets">
    Give Claude an advisory token budget for the full agentic loop to help the model self-regulate on long agentic tasks.
  </Card>

  <Card title="Adaptive thinking" icon="compass" href="https://platform.claude.com/docs/en/build-with-claude/thinking/adaptive">
    Understand adaptive thinking, where Claude determines when and how much to think, and steer it with effort and prompting.
  </Card>

  <Card title="Thinking" icon="brain" href="https://platform.claude.com/docs/en/build-with-claude/thinking">
    Understand how thinking works, when Claude thinks by default, and how thinking interacts with effort.
  </Card>
</CardGroup>

## Availability

Effort is available on select models and is eligible for zero data retention and HIPAA readiness.

### API support

* **[Messages API](https://platform.claude.com/docs/en/build-with-claude/working-with-messages)**: Always on. Set `output_config.effort` on the request. With no value, the model’s default level applies.
* **[Managed Agents](https://platform.claude.com/docs/en/managed-agents/overview)**: Always on. Set `effort` on the agent’s model object, or in a session’s model override. With no value, a default level applies, which for some models differs from the Messages API default.

#### Claude API

| API | Status | Models |
| ----- | ----- | ----- |
| [Messages API](https://platform.claude.com/docs/en/build-with-claude/working-with-messages) | Available | [Claude Fable 5.2](https://platform.claude.com/docs/en/models/fable-5-2/overview), [Claude Mythos 5.2](https://platform.claude.com/docs/en/models/mythos-5-2/overview), [Claude Fable 5.1](https://platform.claude.com/docs/en/models/fable-5-1/overview), [Claude Mythos 5.1](https://platform.claude.com/docs/en/models/mythos-5-1/overview), [Claude Fable 5](https://platform.claude.com/docs/en/models/fable-5/overview), [Claude Mythos 5](https://platform.claude.com/docs/en/models/mythos-5/overview), Claude Mythos Preview, [Claude Opus 5.6](https://platform.claude.com/docs/en/models/opus-5-6/overview), [Claude Opus 5.5](https://platform.claude.com/docs/en/models/opus-5-5/overview), [Claude Opus 5](https://platform.claude.com/docs/en/models/opus-5/overview), [Claude Opus 4.8](https://platform.claude.com/docs/en/models/opus-4-8/overview), [Claude Opus 4.7](https://platform.claude.com/docs/en/models/opus-4-7/overview), [Claude Opus 4.6](https://platform.claude.com/docs/en/models/opus-4-6/overview), [Claude Opus 4.5](https://platform.claude.com/docs/en/models/opus-4-5/overview), [Claude Sonnet 5.6](https://platform.claude.com/docs/en/models/sonnet-5-6/overview), [Claude Sonnet 5.5](https://platform.claude.com/docs/en/models/sonnet-5-5/overview), [Claude Sonnet 5](https://platform.claude.com/docs/en/models/sonnet-5/overview), [Claude Sonnet 4.6](https://platform.claude.com/docs/en/models/sonnet-4-6/overview), [Claude Haiku 5.5](https://platform.claude.com/docs/en/models/haiku-5-5/overview) |
| [Managed Agents](https://platform.claude.com/docs/en/managed-agents/overview) | Available | Claude Fable 5.2, Claude Mythos 5.2, Claude Fable 5.1, Claude Mythos 5.1, Claude Fable 5, Claude Mythos 5, Claude Mythos Preview, Claude Opus 5.6, Claude Opus 5.5, Claude Opus 5, Claude Opus 4.8, Claude Opus 4.7, Claude Opus 4.6, Claude Opus 4.5, Claude Sonnet 5.6, Claude Sonnet 5.5, Claude Sonnet 5, Claude Sonnet 4.6, Claude Haiku 5.5 |

#### [Amazon Bedrock](https://platform.claude.com/docs/en/build-with-claude/claude-in-amazon-bedrock)

| API | Status | Models |
| ----- | ----- | ----- |
| [Messages API](https://platform.claude.com/docs/en/build-with-claude/working-with-messages) | Available | Claude Fable 5.1, Claude Mythos 5.1, Claude Fable 5, Claude Mythos 5, Claude Opus 5.5, Claude Opus 5, Claude Opus 4.8, Claude Opus 4.7, Claude Sonnet 5.5, Claude Sonnet 5, Claude Haiku 5.5 |
| [Managed Agents](https://platform.claude.com/docs/en/managed-agents/overview) | Available | Claude Fable 5.2, Claude Mythos 5.2, Claude Fable 5.1, Claude Mythos 5.1, Claude Fable 5, Claude Opus 5.6, Claude Opus 5.5, Claude Opus 5, Claude Opus 4.8, Claude Opus 4.7, Claude Opus 4.6, Claude Opus 4.5, Claude Sonnet 5.6, Claude Sonnet 5.5, Claude Sonnet 5, Claude Sonnet 4.6, Claude Haiku 5.5 |

#### [Amazon Bedrock (bedrock-runtime)](https://platform.claude.com/docs/en/build-with-claude/claude-on-amazon-bedrock-legacy)

| API | Status | Models |
| ----- | ----- | ----- |
| [Messages API](https://platform.claude.com/docs/en/build-with-claude/working-with-messages) | Available | Claude Fable 5.2, Claude Mythos 5.2, Claude Fable 5.1, Claude Mythos 5.1, Claude Fable 5, Claude Opus 5.6, Claude Opus 5.5, Claude Opus 5, Claude Opus 4.8, Claude Opus 4.7, Claude Opus 4.6, Claude Opus 4.5, Claude Sonnet 5.6, Claude Sonnet 5.5, Claude Sonnet 5, Claude Sonnet 4.6, Claude Haiku 5.5 |

#### [Claude Platform on AWS](https://platform.claude.com/docs/en/build-with-claude/claude-platform-on-aws)

| API | Status | Models |
| ----- | ----- | ----- |
| [Messages API](https://platform.claude.com/docs/en/build-with-claude/working-with-messages) | Available | Claude Fable 5.2, Claude Fable 5.1, Claude Fable 5, Claude Opus 5.6, Claude Opus 5.5, Claude Opus 5, Claude Opus 4.8, Claude Opus 4.7, Claude Opus 4.6, Claude Opus 4.5, Claude Sonnet 5.6, Claude Sonnet 5.5, Claude Sonnet 5, Claude Sonnet 4.6, Claude Haiku 5.5 |
| [Managed Agents](https://platform.claude.com/docs/en/managed-agents/overview) | Available | Claude Fable 5.2, Claude Fable 5.1, Claude Fable 5, Claude Opus 5.6, Claude Opus 5.5, Claude Opus 5, Claude Opus 4.8, Claude Opus 4.7, Claude Opus 4.6, Claude Opus 4.5, Claude Sonnet 5.6, Claude Sonnet 5.5, Claude Sonnet 5, Claude Sonnet 4.6, Claude Haiku 5.5 |

#### [Claude Models on Google Cloud (Anthropic managed)](https://platform.claude.com/docs/en/build-with-claude/claude-models-on-google-cloud/anthropic-managed)

| API | Status | Models |
| ----- | ----- | ----- |
| [Messages API](https://platform.claude.com/docs/en/build-with-claude/working-with-messages) | Available | Claude Fable 5.2, Claude Mythos 5.2, Claude Fable 5.1, Claude Mythos 5.1, Claude Fable 5, Claude Mythos 5, Claude Opus 5.6, Claude Opus 5.5, Claude Opus 5, Claude Opus 4.8, Claude Opus 4.7, Claude Opus 4.6, Claude Opus 4.5, Claude Sonnet 5.6, Claude Sonnet 5.5, Claude Sonnet 5, Claude Sonnet 4.6, Claude Haiku 5.5 |
| [Managed Agents](https://platform.claude.com/docs/en/managed-agents/overview) | Available | Claude Fable 5.2, Claude Mythos 5.2, Claude Fable 5.1, Claude Mythos 5.1, Claude Fable 5, Claude Mythos 5, Claude Opus 5.6, Claude Opus 5.5, Claude Opus 5, Claude Opus 4.8, Claude Opus 4.7, Claude Opus 4.6, Claude Opus 4.5, Claude Sonnet 5.6, Claude Sonnet 5.5, Claude Sonnet 5, Claude Sonnet 4.6, Claude Haiku 5.5 |

#### [Claude Models on Google Cloud (Google managed)](https://platform.claude.com/docs/en/build-with-claude/claude-models-on-google-cloud/google-managed), [Microsoft Foundry (hosted on Anthropic)](https://platform.claude.com/docs/en/build-with-claude/claude-in-microsoft-foundry)

| API | Status | Models |
| ----- | ----- | ----- |
| [Messages API](https://platform.claude.com/docs/en/build-with-claude/working-with-messages) | Available | Claude Fable 5.2, Claude Mythos 5.2, Claude Fable 5.1, Claude Mythos 5.1, Claude Fable 5, Claude Mythos 5, Claude Opus 5.6, Claude Opus 5.5, Claude Opus 5, Claude Opus 4.8, Claude Opus 4.7, Claude Opus 4.6, Claude Opus 4.5, Claude Sonnet 5.6, Claude Sonnet 5.5, Claude Sonnet 5, Claude Sonnet 4.6, Claude Haiku 5.5 |

#### [Microsoft Foundry (hosted on Azure)](https://platform.claude.com/docs/en/build-with-claude/claude-in-microsoft-foundry)

| API | Status | Models |
| ----- | ----- | ----- |
| [Messages API](https://platform.claude.com/docs/en/build-with-claude/working-with-messages) | Available | Claude Opus 5.5, Claude Opus 5, Claude Opus 4.8, Claude Sonnet 5.6, Claude Sonnet 5.5, Claude Sonnet 5, Claude Haiku 5.5 |

### Data handling

For details, see the [data handling overview](https://platform.claude.com/docs/en/manage-claude/api-and-data-retention#feature-eligibility).

| Item | Zero data retention | HIPAA |
| ----- | ----- | ----- |
| Status | Eligible (restrictions apply to [Covered Models](https://platform.claude.com/docs/en/manage-claude/api-and-data-retention#model-specific-data-retention-requirements)) | Eligible |

Applicable endpoints:

* `/v1/messages` with `output_config.effort`