---
title: Per-message effort
url: https://platform.claude.com/docs/en/build-with-claude/effort-per-message
description: Use a system message to change the effort level partway through a conversation and keep the prompt cache.
featureMetadata:
  status: beta
  betaHeader: mid-conversation-output-config-2026-07-01
  supportedModels:
    - claude-fable-5-2
    - claude-mythos-5-2
    - claude-fable-5-1
    - claude-mythos-5-1
    - claude-opus-5-6
    - claude-opus-5-5
    - claude-opus-5
    - claude-sonnet-5-6
    - claude-sonnet-5-5
    - claude-haiku-5-5
  supportedPlatforms:
    Claude API: beta
    Amazon Bedrock: beta
    Amazon Bedrock (bedrock-runtime):
      availability: beta
      note: Send the beta value in the `anthropic_beta` array of the request body.
    Claude Platform on AWS: beta
    Claude Models on Google Cloud (Anthropic managed): beta
    Claude Models on Google Cloud (Google managed): beta
    Microsoft Foundry: beta
---

A per-message effort change sets a new effort level for later turns of a conversation. The request’s top-level `output_config.effort` stays the same, so the cached prompt prefix still matches.

## Change the effort level

To change the level partway through a conversation:

1. Add a `role: "system"` message to `messages`, with empty `content` and the new [effort](https://platform.claude.com/docs/en/build-with-claude/effort) level in `output_config.effort`.
2. Send the `mid-conversation-output-config-2026-07-01` [beta header](https://platform.claude.com/docs/en/api/beta-headers).
3. Leave the top-level `output_config.effort` unchanged.

The following example keeps the top-level value at `high` and drops to `low` for a routine follow-up:

<CodeGroup>
  ```bash cURL
  # Effort-only system message: the new level takes effect from the next user turn.
  curl https://api.anthropic.com/v1/messages \
    -H "x-api-key: $ANTHROPIC_API_KEY" \
    -H "anthropic-version: 2026-10-21" \
    -H "anthropic-beta: mid-conversation-output-config-2026-07-01" \
    -H "content-type: application/json" \
    -d '{
      "model": "claude-opus-5-6",
      "max_tokens": 4096,
      "output_config": {"effort": "high"},
      "messages": [
        {"role": "user", "content": "Plan a migration from SQLite to PostgreSQL in three short steps."},
        {"role": "assistant", "content": "1. Export the SQLite data. 2. Create the PostgreSQL schema. 3. Import the data and verify row counts."},
        {"role": "system", "content": [], "output_config": {"effort": "low"}},
        {"role": "user", "content": "Summarize the plan in one sentence."}
      ]
    }'
  ```

  ```bash CLI
  ant beta:messages create \
    --beta mid-conversation-output-config-2026-07-01 <<'YAML'
  model: claude-opus-5-6
  max_tokens: 4096
  output_config:
    effort: high
  messages:
    - role: user
      content: Plan a migration from SQLite to PostgreSQL in three short steps.
    - role: assistant
      content: "1. Export the SQLite data. 2. Create the PostgreSQL schema. 3. Import the data and verify row counts."
    # Effort-only system message: the new level takes effect from the next user turn.
    - role: system
      content: []
      output_config:
        effort: low
    - role: user
      content: Summarize the plan in one sentence.
  YAML
  ```

  ```python Python
  import anthropic

  client = anthropic.Anthropic()

  response = client.beta.messages.create(
      model="claude-opus-5-6",
      max_tokens=4096,
      output_config={"effort": "high"},
      messages=[
          {
              "role": "user",
              "content": "Plan a migration from SQLite to PostgreSQL in three short steps.",
          },
          {
              "role": "assistant",
              "content": "1. Export the SQLite data. 2. Create the PostgreSQL schema. 3. Import the data and verify row counts.",
          },
          # Effort-only system message: the new level takes effect from the next user turn.
          {"role": "system", "content": [], "output_config": {"effort": "low"}},
          {"role": "user", "content": "Summarize the plan in one sentence."},
      ],
      betas=["mid-conversation-output-config-2026-07-01"],
  )

  for block in response.content:
      if block.type == "text":
          print(block.text)
  ```

  ```typescript TypeScript
  import Anthropic from "@anthropic-ai/sdk";

  const client = new Anthropic();

  const response = await client.beta.messages.create({
    model: "claude-opus-5-6",
    max_tokens: 4096,
    output_config: { effort: "high" },
    messages: [
      {
        role: "user",
        content: "Plan a migration from SQLite to PostgreSQL in three short steps."
      },
      {
        role: "assistant",
        content:
          "1. Export the SQLite data. 2. Create the PostgreSQL schema. 3. Import the data and verify row counts."
      },
      // Effort-only system message: the new level takes effect from the next user turn.
      { role: "system", content: [], output_config: { effort: "low" } },
      { role: "user", content: "Summarize the plan in one sentence." }
    ],
    betas: ["mid-conversation-output-config-2026-07-01"]
  });

  for (const block of response.content) {
    if (block.type === "text") {
      console.log(block.text);
    }
  }
  ```

  ```csharp C#
  using Anthropic.Models.Beta;
  using Anthropic.Models.Beta.Messages;
  // ...

  AnthropicClient client = new();

  var response = await client.Beta.Messages.Create(new MessageCreateParams
  {
      Model = Model.ClaudeOpus5_6,
      MaxTokens = 4096,
      OutputConfig = new() { Effort = Effort.High },
      Messages =
      [
          new BetaUserMessageParam { Content = "Plan a migration from SQLite to PostgreSQL in three short steps." },
          new BetaAssistantMessageParam { Content = "1. Export the SQLite data. 2. Create the PostgreSQL schema. 3. Import the data and verify row counts." },
          // Effort-only system message: the new level takes effect from the next user turn.
          new BetaSystemMessageParam
          {
              Content = new([]),
              OutputConfig = new() { Effort = BetaSystemMessageOutputConfigEffort.Low },
          },
          new BetaUserMessageParam { Content = "Summarize the plan in one sentence." },
      ],
      Betas = [AnthropicBeta.MidConversationOutputConfig2026_07_01],
  });

  foreach (var block in response.Content)
  {
      if (block.TryPickText(out var textBlock))
      {
          Console.WriteLine(textBlock.Text);
      }
  }
  ```

  ```go Go
  client := anthropic.NewClient()

  response, err := client.Beta.Messages.New(context.Background(), anthropic.BetaMessageNewParams{
  	Model:     anthropic.ModelClaudeOpus5_6,
  	MaxTokens: 4096,
  	OutputConfig: anthropic.BetaOutputConfigParam{
  		Effort: anthropic.BetaOutputConfigEffortHigh,
  	},
  	Messages: []anthropic.BetaMessageParam{
  		anthropic.NewBetaUserMessage(anthropic.NewBetaTextBlock("Plan a migration from SQLite to PostgreSQL in three short steps.")),
  		{OfAssistant: &anthropic.BetaAssistantMessageParam{
  			Content: []anthropic.BetaContentBlockParamUnion{anthropic.NewBetaTextBlock("1. Export the SQLite data. 2. Create the PostgreSQL schema. 3. Import the data and verify row counts.")},
  		}},
  		// Effort-only system message: the new level takes effect from the next user turn.
  		anthropic.NewBetaSystemMessage(anthropic.BetaSystemMessageOutputConfigParam{
  			Effort: anthropic.BetaSystemMessageOutputConfigEffortLow,
  		}),
  		anthropic.NewBetaUserMessage(anthropic.NewBetaTextBlock("Summarize the plan in one sentence.")),
  	},
  	Betas: []anthropic.AnthropicBeta{anthropic.AnthropicBetaMidConversationOutputConfig2026_07_01},
  })
  if err != nil {
  	log.Fatal(err)
  }

  for _, block := range response.Content {
  	if textBlock, ok := block.AsAny().(anthropic.BetaTextBlock); ok {
  		fmt.Println(textBlock.Text)
  	}
  }
  ```

  ```java Java
  import com.anthropic.models.beta.AnthropicBeta;
  import com.anthropic.models.beta.messages.BetaMessage;
  import com.anthropic.models.beta.messages.BetaOutputConfig;
  import com.anthropic.models.beta.messages.BetaSystemMessageOutputConfig;
  import com.anthropic.models.beta.messages.BetaSystemMessageParam;
  import com.anthropic.models.beta.messages.MessageCreateParams;
  // ...

  void main() {
      AnthropicClient client = AnthropicOkHttpClient.fromEnv();

      MessageCreateParams params = MessageCreateParams.builder()
          .model(Model.CLAUDE_OPUS_5_6)
          .maxTokens(4096L)
          .addBeta(AnthropicBeta.MID_CONVERSATION_OUTPUT_CONFIG_2026_07_01)
          .outputConfig(BetaOutputConfig.builder()
              .effort(BetaOutputConfig.Effort.HIGH)
              .build())
          .addUserMessage("Plan a migration from SQLite to PostgreSQL in three short steps.")
          .addAssistantMessage("1. Export the SQLite data. 2. Create the PostgreSQL schema. 3. Import the data and verify row counts.")
          // Effort-only system message: the new level takes effect from the next user turn.
          .addMessage(BetaSystemMessageParam.builder()
              .contentOfBlocks(List.of())
              .outputConfig(BetaSystemMessageOutputConfig.builder()
                  .effort(BetaSystemMessageOutputConfig.Effort.LOW)
                  .build())
              .build())
          .addUserMessage("Summarize the plan in one sentence.")
          .build();

      BetaMessage response = client.beta().messages().create(params);
      response.content().stream()
          .flatMap(block -> block.text().stream())
          .forEach(textBlock -> IO.println(textBlock.text()));
  }
  ```

  ```php PHP
  use Anthropic\Beta\AnthropicBeta;
  use Anthropic\Beta\Messages\BetaMessageParam;
  use Anthropic\Beta\Messages\BetaOutputConfig;
  use Anthropic\Beta\Messages\BetaSystemMessageOutputConfig;
  use Anthropic\Beta\Messages\BetaTextBlock;
  // ...

  $client = new Client();

  $response = $client->beta->messages->create(
      model: Model::CLAUDE_OPUS_5_6,
      maxTokens: 4096,
      outputConfig: BetaOutputConfig::with(effort: 'high'),
      messages: [
          BetaMessageParam::with(role: 'user', content: 'Plan a migration from SQLite to PostgreSQL in three short steps.'),
          BetaMessageParam::with(role: 'assistant', content: '1. Export the SQLite data. 2. Create the PostgreSQL schema. 3. Import the data and verify row counts.'),
          // Effort-only system message: the new level takes effect from the next user turn.
          BetaMessageParam::with(
              role: 'system',
              content: [],
              outputConfig: BetaSystemMessageOutputConfig::with(effort: 'low'),
          ),
          BetaMessageParam::with(role: 'user', content: 'Summarize the plan in one sentence.'),
      ],
      betas: [AnthropicBeta::MID_CONVERSATION_OUTPUT_CONFIG_2026_07_01],
  );

  foreach ($response->content as $block) {
      if ($block instanceof BetaTextBlock) {
          echo $block->text, PHP_EOL;
      }
  }
  ```

  ```ruby Ruby
  require "anthropic"

  client = Anthropic::Client.new

  response = client.beta.messages.create(
    model: Anthropic::Model::CLAUDE_OPUS_5_6,
    max_tokens: 4096,
    output_config: { effort: :high },
    messages: [
      { role: "user", content: "Plan a migration from SQLite to PostgreSQL in three short steps." },
      { role: "assistant", content: "1. Export the SQLite data. 2. Create the PostgreSQL schema. 3. Import the data and verify row counts." },
      # Effort-only system message: the new level takes effect from the next user turn.
      { role: "system", content: [], output_config: { effort: :low } },
      { role: "user", content: "Summarize the plan in one sentence." }
    ],
    betas: [Anthropic::AnthropicBeta::MID_CONVERSATION_OUTPUT_CONFIG_2026_07_01]
  )

  response.content.each do |block|
    case block
    when Anthropic::Beta::BetaTextBlock
      puts block.text
    end
  end
  ```

  ```rust Rust
  use anthropic::{
      Client,
      types::{
          beta::{
              AnthropicBeta,
              messages::{
                  BetaEffortLevel, BetaMessageParam, BetaOutputConfig, BetaSystemMessageOutputConfig,
                  BetaSystemMessageParam, BetaSystemMessageParamContent, MessageCreateParams,
              },
          },
          messages::Model,
      },
  };

  #[tokio::main]
  async fn main() -> anthropic::Result<()> {
      let client = Client::from_env()?;

      let low_effort = BetaSystemMessageOutputConfig::new().effort(BetaEffortLevel::Low);
      let messages = [
          BetaMessageParam::user("Plan a migration from SQLite to PostgreSQL in three short steps."),
          BetaMessageParam::assistant(
              "1. Export the SQLite data. 2. Create the PostgreSQL schema. \
               3. Import the data and verify row counts.",
          ),
          // Effort-only system message: the new level takes effect from the next user turn.
          BetaSystemMessageParam::new(BetaSystemMessageParamContent::Blocks(vec![]))
              .output_config(low_effort)
              .into(),
          BetaMessageParam::user("Summarize the plan in one sentence."),
      ];
      let params = MessageCreateParams::builder()
          .model(Model::ClaudeOpus5_6)
          .max_tokens(4096)
          .messages(messages)
          .output_config(BetaOutputConfig::new().effort(BetaEffortLevel::High))
          .add_beta(AnthropicBeta::MidConversationOutputConfig2026_07_01)
          .build();
      let response = client.beta().messages().create(params).await?;
      println!("{}", response.text());
      Ok(())
  }
  ```
</CodeGroup>

With the Amazon Bedrock InvokeModel API, send the beta in the `anthropic_beta` array of the request body instead of the header. [Availability](https://platform.claude.com/docs/en/build-with-claude/effort-per-message#feature-availability) lists that API’s supported models under Amazon Bedrock (`bedrock-runtime`).
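
The following minimal sketch shows where the beta value might sit in an InvokeModel body. The `build_invoke_body` helper is hypothetical, and the `anthropic_version` value is an assumption, so confirm it against the Bedrock documentation for your model.

```python
import json

BETA = "mid-conversation-output-config-2026-07-01"


def build_invoke_body(messages, effort="high", max_tokens=4096):
    """Hypothetical helper: serialize a request body for InvokeModel."""
    return json.dumps(
        {
            # Assumption: confirm this version string for your model.
            "anthropic_version": "bedrock-2023-05-31",
            # The beta goes in the body, not in an anthropic-beta header.
            "anthropic_beta": [BETA],
            "max_tokens": max_tokens,
            "output_config": {"effort": effort},
            "messages": messages,
        }
    )


body = build_invoke_body(
    [
        {"role": "user", "content": "Plan a migration from SQLite to PostgreSQL."},
        {"role": "assistant", "content": "1. Export. 2. Create the schema. 3. Import."},
        {"role": "system", "content": [], "output_config": {"effort": "low"}},
        {"role": "user", "content": "Summarize the plan in one sentence."},
    ]
)
print(body)
```

The body has no `model` field because InvokeModel takes the model ID as a separate parameter.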

### Where to put the message

Put the `system` message after everything you’ve already sent, and keep it in place on later requests. On models with [preserved thinking](https://platform.claude.com/docs/en/build-with-claude/preserved-thinking), inserting it earlier, moving it, or removing it invalidates the thinking blocks after it. For how the API handles those blocks, see [Set `prefix_mismatch_behavior`](https://platform.claude.com/docs/en/build-with-claude/preserved-thinking/prefix-checks#mismatch-behavior).
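
One way to follow this rule is to treat the history as append-only, so each request extends the previous one and nothing already sent moves. The `Conversation` class and its methods in this sketch are hypothetical and aren’t part of any SDK.

```python
import copy


class Conversation:
    """Hypothetical append-only message history."""

    def __init__(self):
        self._messages = []

    def add(self, role, content):
        self._messages.append({"role": role, "content": content})

    def set_effort(self, level):
        # Always append, so the change lands after everything already sent.
        self._messages.append(
            {"role": "system", "content": [], "output_config": {"effort": level}}
        )

    def messages(self):
        # Return a copy so callers can't reorder or edit the stored history.
        return copy.deepcopy(self._messages)


conversation = Conversation()
conversation.add("user", "Plan a migration from SQLite to PostgreSQL.")
first_request = conversation.messages()

conversation.add("assistant", "1. Export. 2. Create the schema. 3. Import.")
conversation.set_effort("low")
conversation.add("user", "Summarize the plan in one sentence.")
second_request = conversation.messages()

# The earlier request is an unchanged prefix of the later one.
print(second_request[: len(first_request)] == first_request)  # True
```

Because the class has no method that removes or reorders messages, the effort message stays at the same index on every later request.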

If the message sits next to a `system` message that has content, both must follow the [placement rules for mid-conversation system messages](https://platform.claude.com/docs/en/build-with-claude/mid-conversation-system-messages#limitations).

### When the new level starts

The new level starts at a `user` turn with new input and stays in effect until a later message changes it. A turn that holds only `tool_result` blocks doesn’t count as new input.

The `system` message’s position determines the starting turn:

* **Directly after a `user` turn with new input:** Claude’s reply to that turn uses the new level.
* **Anywhere else, such as after an `assistant` turn:** The level starts at the next `user` turn with new input.
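
These rules can be modeled locally to predict which level Claude’s next reply uses. The sketch below is an illustration, not the API’s implementation. Both functions and the `lookup` tool call are hypothetical, and the sketch assumes “directly after” means the immediately preceding message.

```python
def has_new_input(message):
    """Hypothetical: True for a user turn with more than tool_result blocks."""
    if message["role"] != "user":
        return False
    content = message["content"]
    if isinstance(content, str):
        return True
    return any(block["type"] != "tool_result" for block in content)


def effort_for_next_reply(messages, top_level):
    """Hypothetical: return the level expected for the reply to `messages`."""
    active, pending = top_level, None
    previous_is_new_input = False
    for message in messages:
        level = message.get("output_config", {}).get("effort")
        if message["role"] == "system" and level is not None:
            # Assumption: "directly after" means the immediately preceding message.
            if previous_is_new_input:
                active = level  # Applies to the reply to that user turn.
            else:
                pending = level  # Waits for the next user turn with new input.
        elif has_new_input(message) and pending is not None:
            active, pending = pending, None
        previous_is_new_input = has_new_input(message)
    return active


low = {"role": "system", "content": [], "output_config": {"effort": "low"}}
tool_loop = [
    {"role": "user", "content": "How many rows are in the users table?"},
    {
        "role": "assistant",
        "content": [{"type": "tool_use", "id": "t1", "name": "lookup", "input": {}}],
    },
    {
        "role": "user",
        "content": [{"type": "tool_result", "tool_use_id": "t1", "content": "42"}],
    },
    low,
]
follow_up = tool_loop + [
    {"role": "assistant", "content": "The table has 42 rows."},
    {"role": "user", "content": "Thanks. And the orders table?"},
]

print(effort_for_next_reply(tool_loop, "high"))  # high
print(effort_for_next_reply(follow_up, "high"))  # low
```

In the first case, the change follows a turn that holds only a `tool_result` block, so it waits until the user sends new input.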

## Errors

A per-message effort change can return a 400 error for the following reasons:

* **The beta header is missing.** The error is `messages.N.output_config: Extra inputs are not permitted`, where `N` is the index of the `system` message in `messages`.

* **The model doesn’t [support per-message effort](https://platform.claude.com/docs/en/build-with-claude/effort-per-message#feature-availability).** Models without it, such as Claude Fable 5, return `output_config.effort requires a model that supports per-turn effort; this model does not`. On Amazon Bedrock, those models and Claude Opus 5 return `Extra inputs are not permitted` instead.

* **[Thinking is off](https://platform.claude.com/docs/en/build-with-claude/thinking/turn-off).** The error says that [effort cannot change when thinking is disabled](https://platform.claude.com/docs/en/build-with-claude/thinking/turn-off/troubleshooting#effort-changed-during-the-conversation). To vary effort, omit the `thinking` field (`Thinking` in C# and Go) or send `thinking: {"type": "adaptive"}`. The error applies to the following models:

  * Claude Opus 5 and Claude Haiku 5.5, with `thinking: {"type": "disabled"}`
  * Claude Sonnet 5.5, with `thinking: {"type": "between_tools"}`
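
You can check for these three causes before sending a request. The `preflight` helper in this sketch is hypothetical. It uses the Claude API model list on this page and SDK-style parameters with a `betas` list, so adjust both for other platforms.

```python
BETA = "mid-conversation-output-config-2026-07-01"

# The Claude API model list. Some platforms support fewer models.
SUPPORTED_MODELS = {
    "claude-fable-5-2",
    "claude-mythos-5-2",
    "claude-fable-5-1",
    "claude-mythos-5-1",
    "claude-opus-5-6",
    "claude-opus-5-5",
    "claude-opus-5",
    "claude-sonnet-5-6",
    "claude-sonnet-5-5",
    "claude-haiku-5-5",
}

# Thinking types that block an effort change, keyed by model.
THINKING_OFF = {
    "claude-opus-5": "disabled",
    "claude-haiku-5-5": "disabled",
    "claude-sonnet-5-5": "between_tools",
}


def preflight(params):
    """Hypothetical: list the known causes of a 400 error for this request."""
    changes_effort = any(
        m["role"] == "system" and "effort" in m.get("output_config", {})
        for m in params["messages"]
    )
    if not changes_effort:
        return []

    problems = []
    if BETA not in params.get("betas", []):
        problems.append("missing beta header")
    if params["model"] not in SUPPORTED_MODELS:
        problems.append("unsupported model")
    thinking_type = params.get("thinking", {}).get("type")
    if thinking_type is not None and THINKING_OFF.get(params["model"]) == thinking_type:
        problems.append("thinking is off")
    return problems


params = {
    "model": "claude-opus-5",
    "thinking": {"type": "disabled"},
    "messages": [
        {"role": "user", "content": "Summarize the plan."},
        {"role": "system", "content": [], "output_config": {"effort": "low"}},
    ],
}
print(preflight(params))  # ['missing beta header', 'thinking is off']
```

An empty list only rules out these three causes. The API can still reject the request for other reasons.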

## Per-message or top-level effort

Prefer per-message effort over [changing the top-level value](https://platform.claude.com/docs/en/build-with-claude/effort#top-level-effort-on-the-next-request) between requests. A per-message change leaves everything before it unchanged, so the cached prefix still matches. A top-level change can invalidate all or part of the cache. On Claude Fable 5.1, a top-level change also steers the model less reliably, because the model tends to stay consistent with its earlier replies, which were written at the previous level.
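
The following sketch builds the same follow-up request both ways to show what each approach changes. The two helper functions are hypothetical, and the comparison only inspects the request parameters locally. It doesn’t measure cache behavior.

```python
def lower_effort_per_message(previous, reply, prompt, level):
    """Hypothetical: keep the top-level value and append an effort message."""
    new_messages = [
        {"role": "assistant", "content": reply},
        {"role": "system", "content": [], "output_config": {"effort": level}},
        {"role": "user", "content": prompt},
    ]
    return {**previous, "messages": previous["messages"] + new_messages}


def lower_effort_top_level(previous, reply, prompt, level):
    """Hypothetical: overwrite the top-level value for the whole request."""
    new_messages = [
        {"role": "assistant", "content": reply},
        {"role": "user", "content": prompt},
    ]
    return {
        **previous,
        "output_config": {"effort": level},
        "messages": previous["messages"] + new_messages,
    }


previous = {
    "model": "claude-opus-5-6",
    "max_tokens": 4096,
    "output_config": {"effort": "high"},
    "messages": [{"role": "user", "content": "Plan the migration."}],
}
per_message = lower_effort_per_message(previous, "1. Export.", "Summarize.", "low")
top_level = lower_effort_top_level(previous, "1. Export.", "Summarize.", "low")

# Only the per-message request keeps the earlier top-level setting.
print(per_message["output_config"] == previous["output_config"])  # True
print(top_level["output_config"] == previous["output_config"])  # False
```

To confirm cache hits on real requests with prompt caching enabled, check `usage.cache_read_input_tokens` in the response.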

## Availability

Per-message effort is in beta on select models.

### API support

* **[Managed Agents](https://platform.claude.com/docs/en/managed-agents/overview)**: Not available. Instead, set effort for a session by overriding the agent’s model settings.

#### Claude API, [Claude Models on Google Cloud (Anthropic managed)](https://platform.claude.com/docs/en/build-with-claude/claude-models-on-google-cloud/anthropic-managed), [Claude Models on Google Cloud (Google managed)](https://platform.claude.com/docs/en/build-with-claude/claude-models-on-google-cloud/google-managed), [Microsoft Foundry (hosted on Anthropic)](https://platform.claude.com/docs/en/build-with-claude/claude-in-microsoft-foundry)

| API | Status | Models |
| ----- | ----- | ----- |
| [Messages API](https://platform.claude.com/docs/en/build-with-claude/working-with-messages) | Beta | [Claude Fable 5.2](https://platform.claude.com/docs/en/models/fable-5-2/overview), [Claude Mythos 5.2](https://platform.claude.com/docs/en/models/mythos-5-2/overview), [Claude Fable 5.1](https://platform.claude.com/docs/en/models/fable-5-1/overview), [Claude Mythos 5.1](https://platform.claude.com/docs/en/models/mythos-5-1/overview), [Claude Opus 5.6](https://platform.claude.com/docs/en/models/opus-5-6/overview), [Claude Opus 5.5](https://platform.claude.com/docs/en/models/opus-5-5/overview), [Claude Opus 5](https://platform.claude.com/docs/en/models/opus-5/overview), [Claude Sonnet 5.6](https://platform.claude.com/docs/en/models/sonnet-5-6/overview), [Claude Sonnet 5.5](https://platform.claude.com/docs/en/models/sonnet-5-5/overview), [Claude Haiku 5.5](https://platform.claude.com/docs/en/models/haiku-5-5/overview) |

#### [Amazon Bedrock](https://platform.claude.com/docs/en/build-with-claude/claude-in-amazon-bedrock)

| API | Status | Models |
| ----- | ----- | ----- |
| [Messages API](https://platform.claude.com/docs/en/build-with-claude/working-with-messages) | Beta | Claude Fable 5.1, Claude Mythos 5.1, Claude Opus 5.5 |

#### [Amazon Bedrock (bedrock-runtime)](https://platform.claude.com/docs/en/build-with-claude/claude-on-amazon-bedrock-legacy)

| API | Status | Models |
| ----- | ----- | ----- |
| [Messages API](https://platform.claude.com/docs/en/build-with-claude/working-with-messages) | Beta<sup>1</sup> | Claude Fable 5.2, Claude Mythos 5.2, Claude Fable 5.1, Claude Opus 5.6, Claude Opus 5.5, Claude Sonnet 5.6 |

1. Send the beta value in the `anthropic_beta` array of the request body.

#### [Claude Platform on AWS](https://platform.claude.com/docs/en/build-with-claude/claude-platform-on-aws)

| API | Status | Models |
| ----- | ----- | ----- |
| [Messages API](https://platform.claude.com/docs/en/build-with-claude/working-with-messages) | Beta | Claude Fable 5.2, Claude Fable 5.1, Claude Opus 5.6, Claude Opus 5.5, Claude Opus 5, Claude Sonnet 5.6, Claude Sonnet 5.5, Claude Haiku 5.5 |

#### [Microsoft Foundry (hosted on Azure)](https://platform.claude.com/docs/en/build-with-claude/claude-in-microsoft-foundry)

| API | Status | Models |
| ----- | ----- | ----- |
| [Messages API](https://platform.claude.com/docs/en/build-with-claude/working-with-messages) | Beta | Claude Opus 5.5, Claude Opus 5, Claude Sonnet 5.6, Claude Sonnet 5.5, Claude Haiku 5.5 |

### Required beta headers

Beta headers give you access to experimental features and new model capabilities before they become part of the standard API. For details, see the [beta headers overview](https://platform.claude.com/docs/en/api/beta-headers). Per-message effort requires the following header value:

* `mid-conversation-output-config-2026-07-01`
