---
title: Thinking
url: https://platform.claude.com/docs/en/build-with-claude/thinking
description: Let Claude reason through a problem before it answers, and choose how much of that reasoning you see.
featureMetadata:
  status: stable
  zdr:
    eligibility: eligible
    note: Restrictions apply to [Covered Models](https://platform.claude.com/docs/en/manage-claude/api-and-data-retention#model-specific-data-retention-requirements).
  supportedModels:
    - claude-fable-5-2
    - claude-mythos-5-2
    - claude-fable-5-1
    - claude-mythos-5-1
    - claude-fable-5
    - claude-mythos-5
    - claude-mythos-preview
    - claude-opus-5-6
    - claude-opus-5-5
    - claude-opus-5
    - claude-sonnet-5-6
    - claude-sonnet-5-5
    - claude-sonnet-5
    - claude-haiku-5-5
    - claude-haiku-4-5-20251001
    - claude-opus-4-8
    - claude-opus-4-7
    - claude-opus-4-6
    - claude-sonnet-4-6
    - claude-opus-4-5-20251101
  supportedPlatforms:
    Claude API: stable
    Amazon Bedrock: stable
    Amazon Bedrock (bedrock-runtime): stable
    Claude Platform on AWS: stable
    Claude Models on Google Cloud (Anthropic managed): stable
    Claude Models on Google Cloud (Google managed): stable
    Microsoft Foundry: stable
---

**API support**: Usage differs by product.

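* **[Messages API](https://platform.claude.com/docs/en/build-with-claude/working-with-messages)**: On by default, except on some models. On models that accept it, `thinking: {"type": "disabled"}` turns it off. On models where it is off by default, set `thinking` to turn it on.
* **[Managed Agents](https://platform.claude.com/docs/en/managed-agents/overview)**: Always on. Managed Agents sets the thinking configuration; the agent definition has no `thinking` field.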

Thinking lets Claude work through a problem before it answers, the way a person uses scratch paper. Claude determines how much thinking each request needs and keeps that work apart from the answer. Tasks with several steps, such as debugging, analysis, and agent work, gain the most from it.

## When to adjust thinking

Adjust thinking when you:

* Want to see how Claude reached an answer
* Get shallow answers to hard questions
* Pay for more reasoning than routine requests need
* Run long agent tasks where users can’t tell what’s happening

By default, Claude thinks when a request calls for it, and the response leaves out the text of that thinking. Keep the default when you show only answers and both quality and cost meet your needs. Use [fast mode](https://platform.claude.com/docs/en/build-with-claude/fast-mode) when you want the same response written sooner.

## What thinking does

Claude writes a response one token at a time, and a token is a word or part of one. Without thinking, the first words are already the answer. Claude has no room to test an idea or catch a mistake first.

Thinking gives Claude that room. Before it answers, Claude restates the problem, tests approaches, checks results, and drops paths that don’t hold up. Then, it writes the answer from that work. Thinking doesn’t add facts: Claude still works from your prompt, tool results, and its training.

![Conversation: Claude compares both orders in a thinking block, then gives the answer in its own block](https://platform.claude.com/docs/images/thinking-conversation.svg)

The image shows a conversation in three parts. The user asks whether a 25% discount or a $15 coupon should come first on a $120 jacket with 8% tax. In a thinking block, Claude works out both orders before tax: the discount first gives $75.00, and the coupon first gives $78.75. Then, in a separate block, Claude answers: apply the discount first, and pay $81.00 after tax.
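
The comparison is small enough to check by hand. This minimal sketch computes both totals, assuming the store applies tax last, to the amount left after both reductions. The `totals` helper is hypothetical.

```python
from decimal import Decimal

PRICE = Decimal("120")
DISCOUNT = Decimal("0.25")
TAX = Decimal("0.08")
CENT = Decimal("0.01")


def totals(coupon: Decimal) -> dict[str, Decimal]:
    """Hypothetical helper: the final price for each order of reductions."""
    discount_first = PRICE * (1 - DISCOUNT) - coupon
    coupon_first = (PRICE - coupon) * (1 - DISCOUNT)
    # Assumption: tax applies last, after both reductions
    return {
        "discount_first": (discount_first * (1 + TAX)).quantize(CENT),
        "coupon_first": (coupon_first * (1 + TAX)).quantize(CENT),
    }


for order, total in totals(Decimal("15")).items():
    print(f"{order}: ${total}")
# discount_first: $81.00
# coupon_first: $85.05
```

The discount wins because, when the coupon comes first, the 25% also shrinks the coupon’s value: the $3.75 gap before tax is 25% of $15.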

The amount of thinking adapts to the request. With [adaptive thinking](https://platform.claude.com/docs/en/build-with-claude/thinking/adaptive), Claude thinks little or not at all about a one-fact question, and at length about a tricky bug. When it uses tools, Claude can also think after each result, which is [interleaved thinking](https://platform.claude.com/docs/en/build-with-claude/thinking/interleaved).

The thinking comes back in thinking blocks, ahead of the answer. A block holds a summary or no text, never the raw thinking. It also holds a signature, an encrypted copy of the full thinking that Claude can pick up in a later turn.

## Get a response with thinking

Set `thinking` to `{"type": "adaptive"}` and read the response by block type, because the first block isn’t always the answer. Thinking counts toward `max_tokens`, so leave room for both.

<CodeGroup>
  ```bash cURL wrap
  # The token comes from ant auth login. A workload or key holder sends its own credential.
  curl https://api.anthropic.com/v1/messages \
    -H "Authorization: Bearer $(ant auth print-credentials --access-token)" \
    -H "anthropic-version: 2026-10-21" \
    -H "content-type: application/json" \
    -d '{
      "model": "claude-opus-5-6",
      "max_tokens": 16000,
      "thinking": {"type": "adaptive"},
      "messages": [{
        "role": "user",
        "content": "A $120 jacket is 25% off, and I have a $15 coupon. Sales tax is 8%. Which should the store apply first for the lowest total, and what do I pay?"
      }]
    }'
  ```

  ```bash CLI
  ant messages create <<'YAML'
  model: claude-opus-5-6
  max_tokens: 16000
  thinking:
    type: adaptive
  messages:
    - role: user
      content: >-
        A $120 jacket is 25% off, and I have a $15 coupon. Sales
        tax is 8%. Which should the store apply first for the
        lowest total, and what do I pay?
  YAML
  ```

  ```python Python
  import anthropic

  client = anthropic.Anthropic()

  prompt = (
      "A $120 jacket is 25% off, and I have a $15 coupon. Sales "
      "tax is 8%. Which should the store apply first for the "
      "lowest total, and what do I pay?"
  )

  response = client.messages.create(
      model="claude-opus-5-6",
      max_tokens=16000,
      thinking={"type": "adaptive"},
      messages=[{"role": "user", "content": prompt}],
  )

  for block in response.content:
      if block.type == "text":
          print(block.text)
  ```

  ```typescript TypeScript
  import Anthropic from "@anthropic-ai/sdk";

  const client = new Anthropic();

  const prompt =
    "A $120 jacket is 25% off, and I have a $15 coupon. Sales " +
    "tax is 8%. Which should the store apply first for the " +
    "lowest total, and what do I pay?";

  const response = await client.messages.create({
    model: "claude-opus-5-6",
    max_tokens: 16000,
    thinking: { type: "adaptive" },
    messages: [{ role: "user", content: prompt }]
  });

  for (const block of response.content) {
    if (block.type === "text") {
      console.log(block.text);
    }
  }
  ```

  ```csharp C#
  using Anthropic;
  using Anthropic.Models.Messages;

  AnthropicClient client = new();

  var prompt =
      "A $120 jacket is 25% off, and I have a $15 coupon. Sales "
      + "tax is 8%. Which should the store apply first for the "
      + "lowest total, and what do I pay?";

  var response = await client.Messages.Create(new MessageCreateParams
  {
      Model = Model.ClaudeOpus5_6,
      MaxTokens = 16000,
      Thinking = new ThinkingConfigAdaptive(),
      Messages = [new UserMessageParam { Content = prompt }],
  });

  foreach (var block in response.Content)
  {
      if (block.TryPickText(out var text))
      {
          Console.WriteLine(text.Text);
      }
  }
  ```

  ```go Go
  package main

  import (
  	"context"
  	"fmt"
  	"log"

  	"github.com/anthropics/anthropic-sdk-go/v2"
  )

  func main() {
  	client := anthropic.NewClient()

  	prompt := "A $120 jacket is 25% off, and I have a $15 coupon. Sales " +
  		"tax is 8%. Which should the store apply first for the " +
  		"lowest total, and what do I pay?"

  	params := anthropic.MessageNewParams{
  		Model:     anthropic.ModelClaudeOpus5_6,
  		MaxTokens: 16000,
  		Thinking: anthropic.ThinkingConfigParamUnion{
  			OfAdaptive: &anthropic.ThinkingConfigAdaptiveParam{},
  		},
  		Messages: []anthropic.MessageParam{
  			anthropic.NewUserMessage(anthropic.NewTextBlock(prompt)),
  		},
  	}
  	response, err := client.Messages.New(context.Background(), params)
  	if err != nil {
  		log.Fatal(err)
  	}

  	for _, block := range response.Content {
  		if text, ok := block.AsAny().(anthropic.TextBlock); ok {
  			fmt.Println(text.Text)
  		}
  	}
  }
  ```

  ```java Java
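  import com.anthropic.client.AnthropicClient;
  import com.anthropic.client.okhttp.AnthropicOkHttpClient;
  import com.anthropic.models.messages.Message;
  import com.anthropic.models.messages.MessageCreateParams;
  import com.anthropic.models.messages.Model;
  import com.anthropic.models.messages.ThinkingConfigAdaptive;

  void main() {
      AnthropicClient client = AnthropicOkHttpClient.fromEnv();

      String prompt = "A $120 jacket is 25% off, and I have a $15 coupon. Sales "
          + "tax is 8%. Which should the store apply first for the "
          + "lowest total, and what do I pay?";

      MessageCreateParams params = MessageCreateParams.builder()
          .model(Model.CLAUDE_OPUS_5_6)
          .maxTokens(16000L)
          .thinking(ThinkingConfigAdaptive.builder().build())
          .addUserMessage(prompt)
          .build();

      Message response = client.messages().create(params);

      for (var block : response.content()) {
          block.text().ifPresent(text -> IO.println(text.text()));
      }
  }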
  ```

  ```php PHP
  <?php

  require 'vendor/autoload.php';

  use Anthropic\Client;
  use Anthropic\Messages\Model;

  $client = new Client();

  $prompt = 'A $120 jacket is 25% off, and I have a $15 coupon. Sales '
      . 'tax is 8%. Which should the store apply first for the '
      . 'lowest total, and what do I pay?';

  $response = $client->messages->create(
      model: Model::CLAUDE_OPUS_5_6,
      maxTokens: 16000,
      thinking: ['type' => 'adaptive'],
      messages: [['role' => 'user', 'content' => $prompt]],
  );

  foreach ($response->content as $block) {
      if ($block instanceof \Anthropic\Messages\TextBlock) {
          echo $block->text, PHP_EOL;
      }
  }
  ```

  ```ruby Ruby
  require "anthropic"

  client = Anthropic::Client.new

  prompt = "A $120 jacket is 25% off, and I have a $15 coupon. Sales " \
    "tax is 8%. Which should the store apply first for the " \
    "lowest total, and what do I pay?"

  response = client.messages.create(
    model: Anthropic::Model::CLAUDE_OPUS_5_6,
    max_tokens: 16_000,
    thinking: {type: :adaptive},
    messages: [{role: "user", content: prompt}]
  )

  response.content.each do |block|
    puts block.text if block.is_a?(Anthropic::Models::TextBlock)
  end
  ```

  ```rust Rust
  let client = Client::from_env()?;

  let prompt = "A $120 jacket is 25% off, and I have a $15 coupon. Sales \
      tax is 8%. Which should the store apply first for the \
      lowest total, and what do I pay?";

  let params = MessageCreateParams::builder()
      .model(Model::ClaudeOpus5_6)
      .max_tokens(16_000)
      .messages([MessageParam::user(prompt)])
      .thinking(ThinkingConfigAdaptive::new())
      .build();
  let response = client.messages().create(params).await?;

  // text() joins the text blocks and skips the other block types
  println!("{}", response.text());
  ```
</CodeGroup>

```json Response wrap
{
  "content": [
    {
      "type": "thinking",
      "thinking": "",
      "signature": "EosnCkYICxIMMb3LzNrMu..."
    },
    {
      "type": "text",
      "text": "**Apply the 25% discount first, then the $15 coupon.** You'll pay **$81.00**. ..."
    }
  ]
}
```

The thinking block has a signature and no text, because the text is hidden by default.
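
If you call the API without an SDK, the same rule applies to the parsed JSON. This minimal sketch uses a shortened copy of the response above and a hypothetical `answer_text` helper to collect the answer by block type instead of by position.

```python
# Shortened copy of the response above, as parsed JSON
response = {
    "content": [
        {
            "type": "thinking",
            "thinking": "",
            "signature": "EosnCkYICxIMMb3LzNrMu...",
        },
        {"type": "text", "text": "You'll pay **$81.00**."},
    ]
}


def answer_text(response: dict) -> str:
    """Hypothetical helper: join the text blocks and skip other types."""
    return "".join(
        block["text"] for block in response["content"] if block["type"] == "text"
    )


print(answer_text(response))  # You'll pay **$81.00**.
```

Reading `response["content"][0]["text"]` here raises a `KeyError`, because the first block is the thinking block. Filtering by type also works when Claude skips thinking and the text block comes first.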

## Show a summary of the thinking

Set `display` to `"summarized"` inside `thinking` to fill each thinking block with a readable summary. Use the summary to show users Claude’s reasoning or to debug a prompt. The cost is the same with or without it.

<CodeGroup>
  ```bash cURL wrap
  curl https://api.anthropic.com/v1/messages \
    -H "Authorization: Bearer $(ant auth print-credentials --access-token)" \
    -H "anthropic-version: 2026-10-21" \
    -H "content-type: application/json" \
    -d '{
      "model": "claude-opus-5-6",
      "max_tokens": 16000,
      "thinking": {"type": "adaptive", "display": "summarized"},
      "messages": [{
        "role": "user",
        "content": "A $120 jacket is 25% off, and I have a $15 coupon. Sales tax is 8%. Which should the store apply first for the lowest total, and what do I pay?"
      }]
    }'
  ```

  ```bash CLI
  ant messages create <<'YAML'
  model: claude-opus-5-6
  max_tokens: 16000
  thinking:
    type: adaptive
    display: summarized
  messages:
    - role: user
      content: >-
        A $120 jacket is 25% off, and I have a $15 coupon. Sales
        tax is 8%. Which should the store apply first for the
        lowest total, and what do I pay?
  YAML
  ```

  ```python Python
  import anthropic

  client = anthropic.Anthropic()

  prompt = (
      "A $120 jacket is 25% off, and I have a $15 coupon. Sales "
      "tax is 8%. Which should the store apply first for the "
      "lowest total, and what do I pay?"
  )

  response = client.messages.create(
      model="claude-opus-5-6",
      max_tokens=16000,
      thinking={"type": "adaptive", "display": "summarized"},
      messages=[{"role": "user", "content": prompt}],
  )

  for block in response.content:
      match block.type:
          case "thinking":
              print(f"Thinking: {block.thinking}\n")
          case "text":
              print(f"Answer: {block.text}")
  ```

  ```typescript TypeScript
  import Anthropic from "@anthropic-ai/sdk";

  const client = new Anthropic();

  const prompt =
    "A $120 jacket is 25% off, and I have a $15 coupon. Sales " +
    "tax is 8%. Which should the store apply first for the " +
    "lowest total, and what do I pay?";

  const response = await client.messages.create({
    model: "claude-opus-5-6",
    max_tokens: 16000,
    thinking: { type: "adaptive", display: "summarized" },
    messages: [{ role: "user", content: prompt }]
  });

  for (const block of response.content) {
    switch (block.type) {
      case "thinking":
        console.log(`Thinking: ${block.thinking}\n`);
        break;
      case "text":
        console.log(`Answer: ${block.text}`);
        break;
    }
  }
  ```

  ```csharp C#
  using Anthropic;
  using Anthropic.Models.Messages;

  AnthropicClient client = new();

  var prompt =
      "A $120 jacket is 25% off, and I have a $15 coupon. Sales "
      + "tax is 8%. Which should the store apply first for the "
      + "lowest total, and what do I pay?";

  var response = await client.Messages.Create(new MessageCreateParams
  {
      Model = Model.ClaudeOpus5_6,
      MaxTokens = 16000,
      Thinking = new ThinkingConfigAdaptive { Display = Display.Summarized },
      Messages = [new UserMessageParam { Content = prompt }],
  });

  foreach (var block in response.Content)
  {
      if (block.TryPickThinking(out var thinking))
      {
          Console.WriteLine($"Thinking: {thinking.Thinking}\n");
      }
      else if (block.TryPickText(out var text))
      {
          Console.WriteLine($"Answer: {text.Text}");
      }
  }
  ```

  ```go Go
  package main

  import (
  	"context"
  	"fmt"
  	"log"

  	"github.com/anthropics/anthropic-sdk-go/v2"
  )

  func main() {
  	client := anthropic.NewClient()

  	prompt := "A $120 jacket is 25% off, and I have a $15 coupon. Sales " +
  		"tax is 8%. Which should the store apply first for the " +
  		"lowest total, and what do I pay?"

  	params := anthropic.MessageNewParams{
  		Model:     anthropic.ModelClaudeOpus5_6,
  		MaxTokens: 16000,
  		Thinking: anthropic.ThinkingConfigParamUnion{
  			OfAdaptive: &anthropic.ThinkingConfigAdaptiveParam{
  				Display: anthropic.ThinkingConfigAdaptiveDisplaySummarized,
  			},
  		},
  		Messages: []anthropic.MessageParam{
  			anthropic.NewUserMessage(anthropic.NewTextBlock(prompt)),
  		},
  	}
  	response, err := client.Messages.New(context.Background(), params)
  	if err != nil {
  		log.Fatal(err)
  	}

  	for _, block := range response.Content {
  		switch block := block.AsAny().(type) {
  		case anthropic.ThinkingBlock:
  			fmt.Printf("Thinking: %s\n\n", block.Thinking)
  		case anthropic.TextBlock:
  			fmt.Printf("Answer: %s\n", block.Text)
  		}
  	}
  }
  ```

  ```java Java
  import com.anthropic.client.AnthropicClient;
  import com.anthropic.client.okhttp.AnthropicOkHttpClient;
  import com.anthropic.models.messages.Message;
  import com.anthropic.models.messages.MessageCreateParams;
  import com.anthropic.models.messages.Model;
  import com.anthropic.models.messages.ThinkingConfigAdaptive;

  void main() {
      AnthropicClient client = AnthropicOkHttpClient.fromEnv();

      String prompt = "A $120 jacket is 25% off, and I have a $15 coupon. Sales "
          + "tax is 8%. Which should the store apply first for the "
          + "lowest total, and what do I pay?";

      MessageCreateParams params = MessageCreateParams.builder()
          .model(Model.CLAUDE_OPUS_5_6)
          .maxTokens(16000L)
          .thinking(ThinkingConfigAdaptive.builder()
              .display(ThinkingConfigAdaptive.Display.SUMMARIZED)
              .build())
          .addUserMessage(prompt)
          .build();

      Message response = client.messages().create(params);

      for (var block : response.content()) {
          block.thinking().ifPresent(thinking ->
              IO.println("Thinking: " + thinking.thinking() + "\n"));
          block.text().ifPresent(text -> IO.println("Answer: " + text.text()));
      }
  }
  ```

  ```php PHP
  <?php

  require 'vendor/autoload.php';

  use Anthropic\Client;
  use Anthropic\Messages\Model;

  $client = new Client();

  $prompt = 'A $120 jacket is 25% off, and I have a $15 coupon. Sales '
      . 'tax is 8%. Which should the store apply first for the '
      . 'lowest total, and what do I pay?';

  $response = $client->messages->create(
      model: Model::CLAUDE_OPUS_5_6,
      maxTokens: 16000,
      thinking: ['type' => 'adaptive', 'display' => 'summarized'],
      messages: [['role' => 'user', 'content' => $prompt]],
  );

  foreach ($response->content as $block) {
      switch (true) {
          case $block instanceof \Anthropic\Messages\ThinkingBlock:
              echo "Thinking: {$block->thinking}\n\n";
              break;
          case $block instanceof \Anthropic\Messages\TextBlock:
              echo "Answer: {$block->text}\n";
              break;
      }
  }
  ```

  ```ruby Ruby
  require "anthropic"

  client = Anthropic::Client.new

  prompt = "A $120 jacket is 25% off, and I have a $15 coupon. Sales " \
    "tax is 8%. Which should the store apply first for the " \
    "lowest total, and what do I pay?"

  response = client.messages.create(
    model: Anthropic::Model::CLAUDE_OPUS_5_6,
    max_tokens: 16_000,
    thinking: {type: :adaptive, display: :summarized},
    messages: [{role: "user", content: prompt}]
  )

  response.content.each do |block|
    case block
    when Anthropic::Models::ThinkingBlock
      puts "Thinking: #{block.thinking}\n\n"
    when Anthropic::Models::TextBlock
      puts "Answer: #{block.text}"
    end
  end
  ```

  ```rust Rust
  let client = Client::from_env()?;

  let prompt = "A $120 jacket is 25% off, and I have a $15 coupon. Sales \
      tax is 8%. Which should the store apply first for the \
      lowest total, and what do I pay?";

  let params = MessageCreateParams::builder()
      .model(Model::ClaudeOpus5_6)
      .max_tokens(16_000)
      .messages([MessageParam::user(prompt)])
      .thinking(ThinkingConfigAdaptive::new().display(ThinkingDisplayMode::Summarized))
      .build();
  let response = client.messages().create(params).await?;

  for block in &response.content {
      match block {
          ContentBlock::Thinking(block) => {
              println!("Thinking: {}\n", block.thinking)
          }
          ContentBlock::Text(block) => println!("Answer: {}", block.text),
          _ => {}
      }
  }
  ```
</CodeGroup>

To show the summary in a stream, follow [Streaming thinking summaries](https://platform.claude.com/docs/en/build-with-claude/thinking/examples/streaming-thinking-summaries). On Claude Opus 5.6 and Claude Sonnet 5.6, the summary [arrives after the reasoning ends](https://platform.claude.com/docs/en/build-with-claude/thinking/reference/blocks#summaries-that-dont-stream). To show a short status line while Claude thinks, use [thinking titles](https://platform.claude.com/docs/en/build-with-claude/thinking/titles).
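
In a stream, the summary and the answer arrive as separate pieces, so route each piece by type. This minimal sketch assumes the stream sends `content_block_delta` events with `thinking_delta`, `signature_delta`, and `text_delta` deltas; check the streaming reference for the exact shapes. The sample events and the `route_deltas` helper are hypothetical.

```python
def route_deltas(events: list[dict]) -> tuple[str, str]:
    """Hypothetical helper: return (summary, answer) for display."""
    summary: list[str] = []
    answer: list[str] = []
    for event in events:
        # Assumption: these event and delta type names match the stream
        if event["type"] != "content_block_delta":
            continue
        delta = event["delta"]
        if delta["type"] == "thinking_delta":
            summary.append(delta["thinking"])
        elif delta["type"] == "text_delta":
            answer.append(delta["text"])
    return "".join(summary), "".join(answer)


def delta_event(delta: dict) -> dict:
    """Wrap a delta in an event, to keep the sample short."""
    return {"type": "content_block_delta", "delta": delta}


# Hypothetical events, trimmed to the fields used above
events = [
    {"type": "message_start"},
    delta_event({"type": "thinking_delta", "thinking": "Comparing both orders."}),
    delta_event({"type": "signature_delta", "signature": "sample-signature"}),
    delta_event({"type": "text_delta", "text": "Discount first: "}),
    delta_event({"type": "text_delta", "text": "$81.00."}),
    {"type": "message_stop"},
]

summary, answer = route_deltas(events)
print(summary)  # Comparing both orders.
print(answer)  # Discount first: $81.00.
```

The helper is for display only. It drops the signature, so keep the complete blocks separately if you continue the conversation.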

## Tune how much Claude thinks

Adjust [effort](https://platform.claude.com/docs/en/build-with-claude/effort) to change how readily and how deeply Claude thinks. Raise it when answers are shallow and lower it when routine requests cost too much or take too long. For one hard or routine turn, [steer thinking from the prompt](https://platform.claude.com/docs/en/build-with-claude/thinking/adaptive#steer-thinking-from-the-prompt).
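
One way to apply this is to pick effort by task type when you build the request. This minimal sketch assumes effort goes in `output_config` and accepts `"low"` and `"high"`; confirm the field and values on the effort page. The task labels and the `build_request` helper are hypothetical.

```python
# Hypothetical task labels. Assumption: "low" and "high" are valid effort values
EFFORT_BY_TASK = {"routine": "low", "hard": "high"}


def build_request(prompt: str, task: str) -> dict:
    """Hypothetical helper: a Messages API body with effort set per task."""
    return {
        "model": "claude-opus-5-6",
        "max_tokens": 16000,
        "thinking": {"type": "adaptive"},
        # Assumption: effort is set in output_config
        "output_config": {"effort": EFFORT_BY_TASK[task]},
        "messages": [{"role": "user", "content": prompt}],
    }


request = build_request("What is 8% of $75?", "routine")
print(request["output_config"])  # {'effort': 'low'}
```

The `thinking` value stays the same for both task types, so only effort changes between requests.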

## Continue the conversation

Add the whole response to `messages`, thinking blocks included, so that Claude keeps its earlier reasoning. Send the blocks unchanged, even the empty ones. The blocks are required when you return tool results, under the rules in [Thinking with tool use](https://platform.claude.com/docs/en/build-with-claude/thinking/reference/tool-use).

<CodeGroup exclude="shell">
  ```python Python
  import anthropic
  from anthropic.types import MessageParam

  client = anthropic.Anthropic()

  messages: list[MessageParam] = [
      {
          "role": "user",
          "content": "A $120 jacket is 25% off, and I have a $15 coupon. "
          "Sales tax is 8%. Which should the store apply first for "
          "the lowest total, and what do I pay?",
      }
  ]

  first = client.messages.create(
      model="claude-opus-5-6",
      max_tokens=16000,
      thinking={"type": "adaptive"},
      messages=messages,
  )

  messages.append({"role": "assistant", "content": first.content})
  messages.append({"role": "user", "content": "What if the coupon is $30?"})

  second = client.messages.create(
      model="claude-opus-5-6",
      max_tokens=16000,
      thinking={"type": "adaptive"},
      messages=messages,
  )

  for block in second.content:
      if block.type == "text":
          print(block.text)
  ```

  ```typescript TypeScript
  import Anthropic from "@anthropic-ai/sdk";

  const client = new Anthropic();

  const messages: Anthropic.MessageParam[] = [
    {
      role: "user",
      content:
        "A $120 jacket is 25% off, and I have a $15 coupon. " +
        "Sales tax is 8%. Which should the store apply first for " +
        "the lowest total, and what do I pay?"
    }
  ];

  const first = await client.messages.create({
    model: "claude-opus-5-6",
    max_tokens: 16000,
    thinking: { type: "adaptive" },
    messages
  });

  messages.push({ role: "assistant", content: first.content });
  messages.push({ role: "user", content: "What if the coupon is $30?" });

  const second = await client.messages.create({
    model: "claude-opus-5-6",
    max_tokens: 16000,
    thinking: { type: "adaptive" },
    messages
  });

  for (const block of second.content) {
    if (block.type === "text") {
      console.log(block.text);
    }
  }
  ```

  ```csharp C#
  using Anthropic;
  using Anthropic.Models.Messages;

  AnthropicClient client = new();

  List<MessageParam> messages =
  [
      new UserMessageParam
      {
          Content = "A $120 jacket is 25% off, and I have a $15 coupon. "
              + "Sales tax is 8%. Which should the store apply first for "
              + "the lowest total, and what do I pay?",
      },
  ];

  Task<Message> Send() => client.Messages.Create(new MessageCreateParams
  {
      Model = Model.ClaudeOpus5_6,
      MaxTokens = 16000,
      Thinking = new ThinkingConfigAdaptive(),
      Messages = messages,
  });

  var first = await Send();

  messages.Add(new AssistantMessageParam
  {
      Content = first.Content
          .Select(block => new ContentBlockParam(block.Json))
          .ToList(),
  });
  messages.Add(new UserMessageParam { Content = "What if the coupon is $30?" });

  var second = await Send();

  foreach (var block in second.Content)
  {
      if (block.TryPickText(out var text))
      {
          Console.WriteLine(text.Text);
      }
  }
  ```

  ```go Go
  package main

  import (
  	"context"
  	"fmt"
  	"log"

  	"github.com/anthropics/anthropic-sdk-go/v2"
  )

  func main() {
  	client := anthropic.NewClient()

  	prompt := "A $120 jacket is 25% off, and I have a $15 coupon. " +
  		"Sales tax is 8%. Which should the store apply first for " +
  		"the lowest total, and what do I pay?"

  	params := anthropic.MessageNewParams{
  		Model:     anthropic.ModelClaudeOpus5_6,
  		MaxTokens: 16000,
  		Thinking: anthropic.ThinkingConfigParamUnion{
  			OfAdaptive: &anthropic.ThinkingConfigAdaptiveParam{},
  		},
  		Messages: []anthropic.MessageParam{
  			anthropic.NewUserMessage(anthropic.NewTextBlock(prompt)),
  		},
  	}

  	first, err := client.Messages.New(context.Background(), params)
  	if err != nil {
  		log.Fatal(err)
  	}

  	params.Messages = append(params.Messages,
  		first.ToParam(),
  		anthropic.NewUserMessage(
  			anthropic.NewTextBlock("What if the coupon is $30?"),
  		),
  	)

  	second, err := client.Messages.New(context.Background(), params)
  	if err != nil {
  		log.Fatal(err)
  	}

  	for _, block := range second.Content {
  		if text, ok := block.AsAny().(anthropic.TextBlock); ok {
  			fmt.Println(text.Text)
  		}
  	}
  }
  ```

  ```java Java
  import com.anthropic.client.AnthropicClient;
  import com.anthropic.client.okhttp.AnthropicOkHttpClient;
  import com.anthropic.models.messages.Message;
  import com.anthropic.models.messages.MessageCreateParams;
  import com.anthropic.models.messages.Model;
  import com.anthropic.models.messages.ThinkingConfigAdaptive;

  void main() {
      AnthropicClient client = AnthropicOkHttpClient.fromEnv();

      MessageCreateParams.Builder params = MessageCreateParams.builder()
          .model(Model.CLAUDE_OPUS_5_6)
          .maxTokens(16000L)
          .thinking(ThinkingConfigAdaptive.builder().build())
          .addUserMessage("A $120 jacket is 25% off, and I have a $15 coupon. "
              + "Sales tax is 8%. Which should the store apply first for "
              + "the lowest total, and what do I pay?");

      Message first = client.messages().create(params.build());

      params.addMessage(first);
      params.addUserMessage("What if the coupon is $30?");

      Message second = client.messages().create(params.build());

      for (var block : second.content()) {
          block.text().ifPresent(text -> IO.println(text.text()));
      }
  }
  ```

  ```php PHP
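  <?php

  require 'vendor/autoload.php';

  use Anthropic\Client;
  use Anthropic\Messages\AssistantMessageParam; // Assumed namespace, same as TextBlock
  use Anthropic\Messages\Model;

  $client = new Client();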

  $messages = [
      [
          'role' => 'user',
          'content' => 'A $120 jacket is 25% off, and I have a $15 coupon. '
              . 'Sales tax is 8%. Which should the store apply first for '
              . 'the lowest total, and what do I pay?',
      ],
  ];

  $first = $client->messages->create(
      model: Model::CLAUDE_OPUS_5_6,
      maxTokens: 16000,
      thinking: ['type' => 'adaptive'],
      messages: $messages,
  );

  $messages[] = AssistantMessageParam::fromArray(['content' => $first->content]);
  $messages[] = ['role' => 'user', 'content' => 'What if the coupon is $30?'];

  $second = $client->messages->create(
      model: Model::CLAUDE_OPUS_5_6,
      maxTokens: 16000,
      thinking: ['type' => 'adaptive'],
      messages: $messages,
  );

  foreach ($second->content as $block) {
      if ($block instanceof \Anthropic\Messages\TextBlock) {
          echo $block->text, PHP_EOL;
      }
  }
  ```

  ```ruby Ruby
  require "anthropic"

  client = Anthropic::Client.new

  messages = [
    {
      role: "user",
      content: "A $120 jacket is 25% off, and I have a $15 coupon. " \
        "Sales tax is 8%. Which should the store apply first for " \
        "the lowest total, and what do I pay?"
    }
  ]

  first = client.messages.create(
    model: Anthropic::Model::CLAUDE_OPUS_5_6,
    max_tokens: 16_000,
    thinking: {type: :adaptive},
    messages: messages
  )

  messages << {role: "assistant", content: first.content}
  messages << {role: "user", content: "What if the coupon is $30?"}

  second = client.messages.create(
    model: Anthropic::Model::CLAUDE_OPUS_5_6,
    max_tokens: 16_000,
    thinking: {type: :adaptive},
    messages: messages
  )

  second.content.each do |block|
    puts block.text if block.is_a?(Anthropic::Models::TextBlock)
  end
  ```

  ```rust Rust
  let client = Client::from_env()?;

  let prompt = "A $120 jacket is 25% off, and I have a $15 coupon. \
      Sales tax is 8%. Which should the store apply first for \
      the lowest total, and what do I pay?";

  let params = MessageCreateParams::builder()
      .model(Model::ClaudeOpus5_6)
      .max_tokens(16_000)
      .messages([MessageParam::user(prompt)])
      .thinking(ThinkingConfigAdaptive::new())
      .build();
  let first = client.messages().create(&params).await?;

  let params = params
      .add_message(first)
      .add_message(MessageParam::user("What if the coupon is $30?"));
  let second = client.messages().create(params).await?;

  println!("{}", second.text());
  ```
</CodeGroup>
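
The same step applies in a tool loop, where the thinking blocks are required. This minimal sketch builds the next `messages` list from parsed JSON, assuming the usual `tool_use` and `tool_result` block shapes. The `get_tax_rate` tool, its ID, the sample response, and both helpers are hypothetical.

```python
def run_tool(name: str, tool_input: dict) -> str:
    """Hypothetical tool runner with one canned result."""
    return "8%" if name == "get_tax_rate" else "unknown tool"


def add_tool_results(messages: list[dict], response: dict) -> list[dict]:
    """Hypothetical helper: return the history for the next request."""
    results = [
        {
            "type": "tool_result",
            "tool_use_id": block["id"],
            "content": run_tool(block["name"], block["input"]),
        }
        for block in response["content"]
        if block["type"] == "tool_use"
    ]
    return messages + [
        # Every block goes back unchanged, including the empty thinking block
        {"role": "assistant", "content": response["content"]},
        {"role": "user", "content": results},
    ]


# Hypothetical response that thinks, then calls a tool
response = {
    "content": [
        {"type": "thinking", "thinking": "", "signature": "sample-signature"},
        {"type": "tool_use", "id": "tool_1", "name": "get_tax_rate", "input": {}},
    ]
}

history = add_tool_results(
    [{"role": "user", "content": "What do I pay for the jacket?"}], response
)
print([message["role"] for message in history])  # ['user', 'assistant', 'user']
```

The helper filters blocks only to find the tool calls. The assistant message it appends keeps the full, unfiltered content.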

## Show progress during tool use

[Progress updates](https://platform.claude.com/docs/en/build-with-claude/thinking/progress-updates) are short notes that Claude writes between tool calls about what it found and what comes next. Show them as a status line while the reasoning stays hidden.

## Managed Agents

In Managed Agents, thinking is always on, and an agent has no `thinking` field. Set [effort](https://platform.claude.com/docs/en/build-with-claude/effort) on the agent’s model to tune it. A session reports thinking with an `agent.thinking` event, one of the [session events](https://platform.claude.com/docs/en/managed-agents/events-and-streaming). The event has no text.
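
Because the event has no text, it can signal that Claude is thinking but not what about. This minimal sketch turns it into a status label, assuming each event is a dictionary with its name in a `type` field. The `other.event` name and the `status_for` helper are hypothetical.

```python
from typing import Optional


def status_for(event: dict) -> Optional[str]:
    """Hypothetical helper: a status label, or None to leave the display as is."""
    # Assumption: the event name is in a "type" field
    if event["type"] == "agent.thinking":
        # The event carries no text, so use a fixed label
        return "Thinking..."
    return None


# "other.event" is a hypothetical stand-in for any other session event
for event in [{"type": "agent.thinking"}, {"type": "other.event"}]:
    label = status_for(event)
    if label is not None:
        print(label)  # Thinking...
```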

## Considerations

* **Cost:** You pay for all thinking as output tokens, whether or not you see it. [Thinking pricing](https://platform.claude.com/docs/en/build-with-claude/thinking/pricing) shows how to measure and limit it.
* **Cut-off answers:** Long thinking can use all of `max_tokens` (`maxTokens` in PHP, `.maxTokens()` in Java, `MaxTokens` in C# and Go) before the answer starts. Raise the limit or lower effort. [Resumable Messages](https://platform.claude.com/docs/en/build-with-claude/resumption), which are in beta, let Claude continue the same reasoning in another request.
* **Context:** Earlier thinking blocks stay in the conversation and count as input. [Thinking block clearing](https://platform.claude.com/docs/en/build-with-claude/context-editing#thinking-block-clearing) frees that space.
* **Caching:** Changing the thinking type between requests causes cache misses on cached messages. [Thinking context and caching](https://platform.claude.com/docs/en/build-with-claude/thinking/reference/context-and-caching) lists what each change invalidates.
* **Edited history:** Changing the system prompt, tools, or earlier messages can make later thinking blocks invalid. [Preserved thinking](https://platform.claude.com/docs/en/build-with-claude/preserved-thinking) says which edits are safe.
* **Conflicts:** A forced tool call or a prefill skips thinking or returns an error. The [Other request fields](https://platform.claude.com/docs/en/build-with-claude/thinking/reference/configuration#other-request-fields) section of Thinking configuration lists how each field behaves.
* **Special cases:** [Extended thinking](https://platform.claude.com/docs/en/build-with-claude/extended-thinking), a fixed token budget, is deprecated and belongs to earlier models. A few models let you [turn off thinking](https://platform.claude.com/docs/en/build-with-claude/thinking/turn-off), but lower effort is the better first step.
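
A cut-off response is easy to miss, because it can hold a thinking block and no answer. This minimal sketch detects that case and picks a larger limit for a retry. It assumes the response sets `stop_reason` to `"max_tokens"` when it hits the limit. The helpers, the doubling rule, and the 64,000-token ceiling are hypothetical choices.

```python
from typing import Optional

CEILING = 64_000  # Hypothetical cap; use your model's output limit or budget


def cut_off_state(response: dict) -> str:
    """Hypothetical helper: report how far the response got."""
    # Assumption: stop_reason is "max_tokens" when the limit is reached
    if response["stop_reason"] != "max_tokens":
        return "not_cut_off"
    has_text = any(
        block["type"] == "text" and block["text"] for block in response["content"]
    )
    return "partial_answer" if has_text else "no_answer"


def next_max_tokens(current: int) -> Optional[int]:
    """Double the limit up to the cap, or return None once the cap is reached."""
    if current >= CEILING:
        return None
    return min(current * 2, CEILING)


# Hypothetical response in which thinking used the whole limit
response = {
    "stop_reason": "max_tokens",
    "content": [{"type": "thinking", "thinking": "", "signature": "sample"}],
}

print(cut_off_state(response))  # no_answer
print(next_max_tokens(16_000))  # 32000
```

When `next_max_tokens` returns `None`, lower effort instead. A retry pays for its thinking again as output tokens, so a cap also limits cost.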

## More on thinking

<CardGroup cols={2}>
  <Card title="Pricing" icon="coins" href="https://platform.claude.com/docs/en/build-with-claude/thinking/pricing">
    How thinking tokens are billed, where the response reports them, and how to limit what thinking costs.
  </Card>

  <Card title="Troubleshooting" icon="tool" href="https://platform.claude.com/docs/en/build-with-claude/thinking-troubleshooting">
    Fix empty or missing thinking blocks, cut-off answers, lost cache hits, and errors about thinking blocks.
  </Card>

  <Card title="FAQ" icon="help" href="https://platform.claude.com/docs/en/build-with-claude/thinking/faq">
    Short answers about what thinking shows, what it costs, and what to store and send back.
  </Card>
</CardGroup>

## Reference

<CardGroup cols={2}>
  <Card title="Thinking configuration" icon="file" href="https://platform.claude.com/docs/en/build-with-claude/thinking/reference/configuration">
    The `thinking` field, what each model does with each value, display defaults, and the limits that apply with thinking.
  </Card>

  <Card title="Thinking blocks" icon="file" href="https://platform.claude.com/docs/en/build-with-claude/thinking/reference/blocks">
    The thinking and redacted thinking blocks in a response, their summaries and signatures, how they stream, and how to send them back.
  </Card>

  <Card title="Thinking with tool use" icon="file" href="https://platform.claude.com/docs/en/build-with-claude/thinking/reference/tool-use">
    How thinking works in a tool loop, with the blocks to send back, changes during a turn, tool choice, and where thinking appears.
  </Card>

  <Card title="Thinking context and caching" icon="file" href="https://platform.claude.com/docs/en/build-with-claude/thinking/reference/context-and-caching">
    Which earlier thinking blocks each model keeps, how thinking counts against the context window, and what invalidates the prompt cache.
  </Card>
</CardGroup>

## Examples

<CardGroup cols={2}>
  <Card title="Streaming thinking summaries" icon="lightbulb" href="https://platform.claude.com/docs/en/build-with-claude/thinking/examples/streaming-thinking-summaries">
    Show a summary of Claude’s thinking as it arrives, followed by the answer.
  </Card>

  <Card title="Build an agent that thinks across tool calls" icon="graduation-cap" href="https://platform.claude.com/docs/en/build-with-claude/thinking/examples/think-with-tools-across-turns">
    Build a small inventory agent that reasons between tool calls and keeps its reasoning from one turn to the next.
  </Card>
</CardGroup>

## Learn more

<CardGroup cols={2}>
  <Card title="Work with thinking blocks" icon="book" href="https://platform.claude.com/cookbook/extended-thinking-extended-thinking">
    Use adaptive thinking, read and stream Claude’s reasoning, and count the tokens it uses.
  </Card>

  <Card title="Use thinking with tools" icon="book" href="https://platform.claude.com/cookbook/extended-thinking-extended-thinking-with-tool-use">
    Combine adaptive thinking with one or more tool calls, and pass thinking blocks back correctly.
  </Card>
</CardGroup>

## Related topics

<CardGroup cols={2}>
  <Card title="Effort" icon="sliders" href="https://platform.claude.com/docs/en/build-with-claude/effort">
    Control how many tokens Claude spends on a response, and trade depth for speed and cost with one model.
  </Card>

  <Card title="Preserved thinking" icon="stack" href="https://platform.claude.com/docs/en/build-with-claude/preserved-thinking">
    The checks that determine whether Claude can use the thinking blocks that you send back from earlier turns.
  </Card>
</CardGroup>

## Availability

Thinking is available on every model. It is eligible for zero data retention and HIPAA readiness, with the exceptions listed under [Data handling](#data-handling).

### API support

* **[Messages API](https://platform.claude.com/docs/en/build-with-claude/working-with-messages)**: On by default. `thinking: {"type": "disabled"}` turns it off on models that accept that value. On models where it is off by default, set `thinking` to turn it on.
* **[Managed Agents](https://platform.claude.com/docs/en/managed-agents/overview)**: Always on. Managed Agents sets the thinking configuration; the agent definition has no `thinking` field.
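
The three Messages API cases (keep the default, turn thinking off, turn it on) differ only in the `thinking` field of the request body. This minimal sketch builds all three. The `build_body` helper, the model ID, the prompt, and the `max_tokens` value are hypothetical, and `{"type": "adaptive"}` is an assumed value for turning thinking on, so check it against the values your model accepts.

```python
import json

MODEL = "your-model-id"  # Placeholder: replace with a real model ID.


def build_body(prompt, thinking=None):
    """Hypothetical helper that builds a Messages API request body."""
    body = {
        "model": MODEL,
        "max_tokens": 16000,  # Assumed value, for illustration only.
        "messages": [{"role": "user", "content": prompt}],
    }
    # Leaving the field out keeps the model's default thinking behavior.
    if thinking is not None:
        body["thinking"] = thinking
    return body


prompt = "Why does this loop never exit?"  # Hypothetical prompt.

default_body = build_body(prompt)
# Works only on models that accept "disabled".
disabled_body = build_body(prompt, {"type": "disabled"})
# Assumption: the model is off by default and accepts "adaptive".
enabled_body = build_body(prompt, {"type": "adaptive"})

for body in (default_body, disabled_body, enabled_body):
    print(json.dumps(body))
```

Omitting the field, rather than hard-coding a value, can keep one code path working across models that accept different values.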

#### Claude API, [Claude Platform on AWS](https://platform.claude.com/docs/en/build-with-claude/claude-platform-on-aws), [Claude Models on Google Cloud (Anthropic managed)](https://platform.claude.com/docs/en/build-with-claude/claude-models-on-google-cloud/anthropic-managed)

| API | Status | Models |
| ----- | ----- | ----- |
| [Messages API](https://platform.claude.com/docs/en/build-with-claude/working-with-messages) | Available | [All models](https://platform.claude.com/docs/en/models/overview) |
| [Managed Agents](https://platform.claude.com/docs/en/managed-agents/overview) | Available | All models |

#### [Amazon Bedrock](https://platform.claude.com/docs/en/build-with-claude/claude-in-amazon-bedrock), [Amazon Bedrock (bedrock-runtime)](https://platform.claude.com/docs/en/build-with-claude/claude-on-amazon-bedrock-legacy), [Claude Models on Google Cloud (Google managed)](https://platform.claude.com/docs/en/build-with-claude/claude-models-on-google-cloud/google-managed), [Microsoft Foundry](https://platform.claude.com/docs/en/build-with-claude/claude-in-microsoft-foundry)

| API | Status | Models |
| ----- | ----- | ----- |
| [Messages API](https://platform.claude.com/docs/en/build-with-claude/working-with-messages) | Available | All models |

### Data handling

For eligibility across features, see the [Data handling overview](https://platform.claude.com/docs/en/manage-claude/api-and-data-retention#feature-eligibility).

| Item | Zero data retention | HIPAA |
| ----- | ----- | ----- |
| Status | Eligible (restrictions apply to [Covered Models](https://platform.claude.com/docs/en/manage-claude/api-and-data-retention#model-specific-data-retention-requirements)) | Eligible |
| Details | — | Thinking titles aren’t HIPAA eligible. A request from a HIPAA-enabled organization that sends the `thinking-display-titles-2026-12-01` beta header returns a 400 error. |
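
One way to avoid that 400 error is to drop the thinking titles beta before the request goes out. This minimal sketch assumes that your app already knows whether the organization is HIPAA-enabled and that beta names travel as a comma-separated list in the `anthropic-beta` header. The `beta_headers` helper, the `hipaa_enabled` flag, and `example-other-beta` are hypothetical.

```python
TITLES_BETA = "thinking-display-titles-2026-12-01"


def beta_headers(betas, hipaa_enabled):
    """Hypothetical helper that returns the beta header for a request."""
    if hipaa_enabled:
        # Thinking titles aren't HIPAA eligible, so remove that beta.
        betas = [name for name in betas if name != TITLES_BETA]
    if not betas:
        return {}  # Send no header rather than an empty one.
    # Assumption: several betas share one comma-separated header value.
    return {"anthropic-beta": ",".join(betas)}


requested = [TITLES_BETA, "example-other-beta"]  # Second name is made up.

print(beta_headers(requested, hipaa_enabled=True))
print(beta_headers(requested, hipaa_enabled=False))
```

The sketch drops the beta silently. Without the beta header, `display: "titles"` returns a 400 error, so also use a display value other than `"titles"`. If your interface depends on titles, raising an error at that point may be the better choice.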

Applicable endpoints:

* `/v1/messages` with `thinking`
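
This minimal sketch shows what a request to that endpoint might look like on the Claude API. It builds the request without sending it. The `ANTHROPIC_API_KEY` variable, the model ID, the prompt, the `max_tokens` value, and the `adaptive` type are assumptions, and other platforms may use different URLs and authentication.

```python
import json
import os
import urllib.request

payload = {
    "model": "your-model-id",  # Placeholder: replace with a real model ID.
    "max_tokens": 16000,  # Assumed value, for illustration only.
    "thinking": {"type": "adaptive"},  # Assumption: the model accepts it.
    "messages": [{"role": "user", "content": "Plan a database migration."}],
}

# Claude API base URL and headers.
request = urllib.request.Request(
    "https://api.anthropic.com/v1/messages",
    data=json.dumps(payload).encode("utf-8"),
    headers={
        "content-type": "application/json",
        "anthropic-version": "2026-10-21",
        "x-api-key": os.environ.get("ANTHROPIC_API_KEY", ""),
    },
    method="POST",
)

print(request.get_method(), request.full_url)
```

To send it, set a valid key and model ID, then pass `request` to `urllib.request.urlopen`.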

For each model’s default and accepted values, see [Thinking configuration](https://platform.claude.com/docs/en/build-with-claude/thinking/reference/configuration).