---
title: Extended thinking
url: https://platform.claude.com/docs/en/build-with-claude/extended-thinking
description: A deprecated setting for earlier models. Set a fixed thinking budget with budget_tokens where adaptive thinking isn't available.
featureMetadata:
  supportedModels:
    - claude-mythos-preview
    - claude-haiku-4-5-20251001
    - claude-opus-4-6
    - claude-sonnet-4-6
    - claude-opus-4-5-20251101
  supportedPlatforms:
    Claude API: stable
    Amazon Bedrock: stable
    Amazon Bedrock (bedrock-runtime): stable
    Claude Platform on AWS: stable
    Claude Models on Google Cloud (Anthropic managed): stable
    Claude Models on Google Cloud (Google managed): stable
    Microsoft Foundry: stable
---

<Warning>
  Extended thinking is a legacy feature.

  Extended thinking (`thinking.type: "enabled"` with `budget_tokens`) is deprecated. Claude 4.7 and later models do not support it and reject requests that use it, returning a 400 error.

  * Recommended alternative: [Adaptive thinking](https://platform.claude.com/docs/en/build-with-claude/thinking/adaptive)
  * Migration guide: [Extended thinking migration](https://platform.claude.com/docs/en/build-with-claude/extended-thinking/migration)
</Warning>

Extended thinking is a thinking mode for earlier models in which you set a token budget on each request. Claude thinks against that budget before it starts its answer. You need it only to get thinking from a model that lacks adaptive thinking.

## When to use extended thinking

Use extended thinking when you:

* Need thinking from a model that rejects adaptive thinking
* Maintain code that sets a thinking budget, until you can migrate it

Use [adaptive thinking](https://platform.claude.com/docs/en/build-with-claude/thinking/adaptive) for everything else, including any model that accepts both. Adjust [effort](https://platform.claude.com/docs/en/build-with-claude/effort) when you want control over depth and cost on those models.
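
One way to apply this rule is to pick the `thinking` value from the model ID. This is a minimal sketch: `thinking_config` and `MODELS_WITHOUT_ADAPTIVE` are hypothetical names, the set lists the IDs of Claude Haiku 4.5 and Claude Opus 4.5, and every other model gets adaptive thinking.

```python
# These Claude 4.5 model IDs lack adaptive thinking.
MODELS_WITHOUT_ADAPTIVE = {
    "claude-haiku-4-5",
    "claude-haiku-4-5-20251001",
    "claude-opus-4-5",
    "claude-opus-4-5-20251101",
}


def thinking_config(model: str, fallback_budget: int = 10000) -> dict:
    """Hypothetical helper: return the value to send as `thinking`."""
    if model in MODELS_WITHOUT_ADAPTIVE:
        # Extended thinking is the only option here, so send a budget.
        return {"type": "enabled", "budget_tokens": fallback_budget}
    # Use adaptive thinking for everything else.
    return {"type": "adaptive"}


print(thinking_config("claude-haiku-4-5"))
print(thinking_config("claude-sonnet-4-6"))
```

Listing the exceptions, rather than the models that accept adaptive thinking, means a newer model ID never receives a budget that it would reject.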

Setting a thinking budget is available only on the Messages API. With Managed Agents, set [effort](https://platform.claude.com/docs/en/build-with-claude/effort) on the agent’s model.

## What extended thinking does

With extended thinking, Claude thinks at the start of each assistant turn, whether or not the request is hard. The budget is a target, not a cap: Claude can stop well short of it, and only `max_tokens` is a hard limit. Thinking blocks, summaries, signatures, and billing work as they do for all [thinking](https://platform.claude.com/docs/en/build-with-claude/thinking).
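
Because `max_tokens` is the hard limit, it can be worth checking whether a response hit it, and whether any answer text came through first. This is a minimal sketch that assumes the response is a parsed JSON dictionary with `stop_reason` and `content`; `answer_status`, its return values, and the sample response are hypothetical.

```python
def answer_status(message: dict) -> str:
    """Hypothetical helper: report whether `max_tokens` cut the response short."""
    if message["stop_reason"] != "max_tokens":
        return "within_limit"
    # The hard limit was reached. Check whether any answer text was produced.
    has_text = any(block["type"] == "text" for block in message["content"])
    return "answer_truncated" if has_text else "no_answer"


# Hypothetical response in which thinking used the whole limit.
sample = {
    "stop_reason": "max_tokens",
    "content": [{"type": "thinking", "thinking": "Apply the discount first..."}],
}
print(answer_status(sample))  # no_answer
```

In either of the last two cases, raising `max_tokens` or lowering the budget should leave more room for the answer.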

## Set a thinking budget

Set `thinking.type` to `"enabled"` and add `budget_tokens`. The budget must be at least 1,024 tokens and less than `max_tokens`. Thinking counts toward `max_tokens`, so the gap between the two values leaves room for the answer.

<CodeGroup>
  ```bash cURL wrap
  # The token comes from `ant auth login`. With an API key or a workload credential, send that instead.
  curl https://api.anthropic.com/v1/messages \
    -H "Authorization: Bearer $(ant auth print-credentials --access-token)" \
    -H "anthropic-version: 2026-10-21" \
    -H "content-type: application/json" \
    -d '{
      "model": "claude-haiku-4-5",
      "max_tokens": 16000,
      "thinking": {"type": "enabled", "budget_tokens": 10000},
      "messages": [{
        "role": "user",
        "content": "A $120 jacket is 25% off, and I have a $15 coupon. Sales tax is 8%. Which should the store apply first for the lowest total, and what do I pay?"
      }]
    }'
  ```

  ```bash CLI
  ant messages create <<'YAML'
  model: claude-haiku-4-5
  max_tokens: 16000
  thinking:
    type: enabled
    budget_tokens: 10000
  messages:
    - role: user
      content: >-
        A $120 jacket is 25% off, and I have a $15 coupon. Sales
        tax is 8%. Which should the store apply first for the
        lowest total, and what do I pay?
  YAML
  ```

  ```python Python
  import anthropic

  client = anthropic.Anthropic()

  prompt = (
      "A $120 jacket is 25% off, and I have a $15 coupon. Sales "
      "tax is 8%. Which should the store apply first for the "
      "lowest total, and what do I pay?"
  )

  response = client.messages.create(
      model="claude-haiku-4-5",
      max_tokens=16000,
      thinking={"type": "enabled", "budget_tokens": 10000},
      messages=[{"role": "user", "content": prompt}],
  )

  for block in response.content:
      match block.type:
          case "thinking":
              print(f"Thinking: {block.thinking}\n")
          case "text":
              print(f"Answer: {block.text}")
  ```

  ```typescript TypeScript
  import Anthropic from "@anthropic-ai/sdk";

  const client = new Anthropic();

  const prompt =
    "A $120 jacket is 25% off, and I have a $15 coupon. Sales " +
    "tax is 8%. Which should the store apply first for the " +
    "lowest total, and what do I pay?";

  const response = await client.messages.create({
    model: "claude-haiku-4-5",
    max_tokens: 16000,
    thinking: { type: "enabled", budget_tokens: 10000 },
    messages: [{ role: "user", content: prompt }]
  });

  for (const block of response.content) {
    switch (block.type) {
      case "thinking":
        console.log(`Thinking: ${block.thinking}\n`);
        break;
      case "text":
        console.log(`Answer: ${block.text}`);
        break;
    }
  }
  ```

  ```csharp C#
  using System;
  using Anthropic;
  using Anthropic.Models.Messages;

  AnthropicClient client = new();

  var prompt =
      "A $120 jacket is 25% off, and I have a $15 coupon. Sales "
      + "tax is 8%. Which should the store apply first for the "
      + "lowest total, and what do I pay?";

  var response = await client.Messages.Create(new MessageCreateParams
  {
      Model = Model.ClaudeHaiku4_5,
      MaxTokens = 16000,
      Thinking = new ThinkingConfigEnabled { BudgetTokens = 10000 },
      Messages = [new UserMessageParam { Content = prompt }],
  });

  foreach (var block in response.Content)
  {
      if (block.TryPickThinking(out var thinking))
      {
          Console.WriteLine($"Thinking: {thinking.Thinking}\n");
      }
      else if (block.TryPickText(out var text))
      {
          Console.WriteLine($"Answer: {text.Text}");
      }
  }
  ```

  ```go Go
  package main

  import (
  	"context"
  	"fmt"
  	"log"

  	"github.com/anthropics/anthropic-sdk-go/v2"
  )

  func main() {
  	client := anthropic.NewClient()

  	prompt := "A $120 jacket is 25% off, and I have a $15 coupon. Sales " +
  		"tax is 8%. Which should the store apply first for the " +
  		"lowest total, and what do I pay?"

  	params := anthropic.MessageNewParams{
  		Model:     anthropic.ModelClaudeHaiku4_5,
  		MaxTokens: 16000,
  		Thinking:  anthropic.ThinkingConfigParamOfEnabled(10000),
  		Messages: []anthropic.MessageParam{
  			anthropic.NewUserMessage(anthropic.NewTextBlock(prompt)),
  		},
  	}
  	response, err := client.Messages.New(context.Background(), params)
  	if err != nil {
  		log.Fatal(err)
  	}

  	// Print thinking blocks and text blocks separately.
  	for _, block := range response.Content {
  		switch block := block.AsAny().(type) {
  		case anthropic.ThinkingBlock:
  			fmt.Printf("Thinking: %s\n\n", block.Thinking)
  		case anthropic.TextBlock:
  			fmt.Printf("Answer: %s\n", block.Text)
  		}
  	}
  }
  ```

  ```java Java
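  import com.anthropic.client.AnthropicClient;
  import com.anthropic.client.okhttp.AnthropicOkHttpClient;
  import com.anthropic.models.messages.Message;
  import com.anthropic.models.messages.MessageCreateParams;
  import com.anthropic.models.messages.Model;

  // Compact source file: IO.println and an instance main method need Java 25 or later.
  void main() {
      AnthropicClient client = AnthropicOkHttpClient.fromEnv();

      String prompt = "A $120 jacket is 25% off, and I have a $15 coupon. Sales "
          + "tax is 8%. Which should the store apply first for the "
          + "lowest total, and what do I pay?";

      MessageCreateParams params = MessageCreateParams.builder()
          .model(Model.CLAUDE_HAIKU_4_5)
          .maxTokens(16000L)
          .enabledThinking(10000L)
          .addUserMessage(prompt)
          .build();

      Message response = client.messages().create(params);

      // Print thinking blocks and text blocks separately.
      for (var block : response.content()) {
          block.thinking().ifPresent(thinking ->
              IO.println("Thinking: " + thinking.thinking() + "\n"));
          block.text().ifPresent(text -> IO.println("Answer: " + text.text()));
      }
  }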
  ```

  ```php PHP
  <?php

  require 'vendor/autoload.php';

  use Anthropic\Client;
  use Anthropic\Messages\Model;

  $client = new Client();

  $prompt = 'A $120 jacket is 25% off, and I have a $15 coupon. Sales '
      . 'tax is 8%. Which should the store apply first for the '
      . 'lowest total, and what do I pay?';

  $response = $client->messages->create(
      model: Model::CLAUDE_HAIKU_4_5,
      maxTokens: 16000,
      thinking: ['type' => 'enabled', 'budgetTokens' => 10000],
      messages: [['role' => 'user', 'content' => $prompt]],
  );

  foreach ($response->content as $block) {
      switch (true) {
          case $block instanceof \Anthropic\Messages\ThinkingBlock:
              echo "Thinking: {$block->thinking}\n\n";
              break;
          case $block instanceof \Anthropic\Messages\TextBlock:
              echo "Answer: {$block->text}\n";
              break;
      }
  }
  ```

  ```ruby Ruby
  require "anthropic"

  client = Anthropic::Client.new

  prompt = "A $120 jacket is 25% off, and I have a $15 coupon. Sales " \
    "tax is 8%. Which should the store apply first for the " \
    "lowest total, and what do I pay?"

  response = client.messages.create(
    model: Anthropic::Model::CLAUDE_HAIKU_4_5,
    max_tokens: 16_000,
    thinking: {type: :enabled, budget_tokens: 10_000},
    messages: [{role: "user", content: prompt}]
  )

  response.content.each do |block|
    case block
    when Anthropic::Models::ThinkingBlock
      puts "Thinking: #{block.thinking}\n\n"
    when Anthropic::Models::TextBlock
      puts "Answer: #{block.text}"
    end
  end
  ```

  ```rust Rust
  let client = Client::from_env()?;

  let prompt = "A $120 jacket is 25% off, and I have a $15 coupon. Sales \
      tax is 8%. Which should the store apply first for the \
      lowest total, and what do I pay?";

  let params = MessageCreateParams::builder()
      .model(Model::ClaudeHaiku4_5)
      .max_tokens(16_000)
      .messages([MessageParam::user(prompt)])
      .thinking(ThinkingConfigEnabled::new(10_000))
      .build();
  let response = client.messages().create(params).await?;

  for block in &response.content {
      match block {
          ContentBlock::Thinking(block) => {
              println!("Thinking: {}\n", block.thinking)
          }
          ContentBlock::Text(block) => println!("Answer: {}", block.text),
          _ => {}
      }
  }
  ```
</CodeGroup>
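
If you compute the budget at run time, you can check both limits before sending the request. This is a minimal sketch that covers only the two rules stated in this section; `enabled_thinking` is a hypothetical helper, not part of any SDK.

```python
MIN_BUDGET_TOKENS = 1024


def enabled_thinking(budget_tokens: int, max_tokens: int) -> dict:
    """Hypothetical helper: build the `thinking` value or raise on a bad budget."""
    if budget_tokens < MIN_BUDGET_TOKENS:
        raise ValueError(f"budget_tokens must be at least {MIN_BUDGET_TOKENS}")
    # Equal values are also invalid: the budget must be strictly lower.
    if budget_tokens >= max_tokens:
        raise ValueError("budget_tokens must be less than max_tokens")
    return {"type": "enabled", "budget_tokens": budget_tokens}


print(enabled_thinking(10000, 16000))  # {'type': 'enabled', 'budget_tokens': 10000}
```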

## Tune the budget

Start near 1,024 tokens for simple tasks and at 16,000 or more for complex ones, then adjust based on your results. A larger budget allows more reasoning, with diminishing returns and higher latency. Read `usage.output_tokens_details.thinking_tokens` to see how many tokens Claude spent on thinking.
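
One possible way to adjust from results is to collect that field across representative requests and size the budget from the high end. This is a minimal sketch that assumes parsed JSON responses; `suggest_budget`, the 90th-percentile choice, the 25% headroom, and the sample counts are all illustrative assumptions.

```python
import math

MIN_BUDGET_TOKENS = 1024


def suggest_budget(messages: list[dict], headroom: float = 1.25) -> int:
    """Hypothetical heuristic: 90th-percentile thinking usage plus headroom."""
    used = sorted(
        m["usage"]["output_tokens_details"]["thinking_tokens"] for m in messages
    )
    # Nearest-rank 90th percentile. Assumes `messages` is not empty.
    p90 = used[math.ceil(len(used) * 9 / 10) - 1]
    # Never go below the minimum allowed budget.
    return max(MIN_BUDGET_TOKENS, math.ceil(p90 * headroom))


# Illustrative token counts, not measured results.
samples = [
    {"usage": {"output_tokens_details": {"thinking_tokens": n}}}
    for n in (800, 1500, 2200, 3000, 4000)
]
print(suggest_budget(samples))  # 5000
```

Usage can shift when the budget changes, so treat the result as the next value to test and compare answer quality as well as token counts.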

## Move to adaptive thinking

Remove `budget_tokens`, set `thinking.type` to `"adaptive"`, and pick an effort level. [Extended thinking migration](https://platform.claude.com/docs/en/build-with-claude/extended-thinking/migration) covers the steps and the behavior changes to expect.
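
Those three changes can be sketched as a transform on the request body. `to_adaptive` is a hypothetical helper, and the sketch assumes that effort is sent as `output_config.effort`, that `"medium"` is a valid level, and that the model in the request accepts adaptive thinking.

```python
def to_adaptive(request: dict, effort: str = "medium") -> dict:
    """Hypothetical helper: return a copy of `request` that uses adaptive thinking."""
    # Drop the budget and keep any other thinking settings.
    thinking = {k: v for k, v in request["thinking"].items() if k != "budget_tokens"}
    thinking["type"] = "adaptive"
    # Assumption: effort lives under `output_config`.
    output_config = {**request.get("output_config", {}), "effort": effort}
    return {**request, "thinking": thinking, "output_config": output_config}


old_request = {
    "model": "claude-sonnet-4-6",  # Assumption: accepts both thinking types.
    "max_tokens": 16000,
    "thinking": {"type": "enabled", "budget_tokens": 10000},
    "messages": [{"role": "user", "content": "What do I pay?"}],
}
new_request = to_adaptive(old_request)
print(new_request["thinking"])  # {'type': 'adaptive'}
```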

## Considerations

* **Caching:** Changing the budget between requests causes cache misses on messages. Keep the same budget for the whole conversation.
* **Tool use:** With extended thinking, forced tool calls return an error, and thinking between tool calls (interleaved thinking) requires a beta feature. [Extended thinking reference](https://platform.claude.com/docs/en/build-with-claude/extended-thinking/reference) covers both rules.
* **Long requests:** For budgets over 32,000 tokens, use [batch processing](https://platform.claude.com/docs/en/build-with-claude/batch-processing) to avoid timeouts.
* **Cache pre-warming:** The budget must be less than `max_tokens`, so a request with `max_tokens` set to 0 can’t have one. As a result, [cache pre-warming](https://platform.claude.com/docs/en/build-with-claude/prompt-caching#pre-warming-the-cache) doesn’t work with extended thinking.
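
Most of these considerations can be checked locally before a request goes out. This is a minimal sketch: `preflight` and its issue labels are hypothetical, it assumes that `tool_choice` types `"any"` and `"tool"` are the forced ones, and it does not check the beta for thinking between tool calls.

```python
from typing import Optional


def preflight(request: dict, previous_budget: Optional[int] = None) -> list[str]:
    """Hypothetical helper: list likely problems with an extended thinking request."""
    thinking = request.get("thinking", {})
    if thinking.get("type") != "enabled":
        return []  # These checks apply only to extended thinking.

    budget = thinking["budget_tokens"]
    issues = []
    # A new budget in the same conversation causes cache misses on messages.
    if previous_budget is not None and previous_budget != budget:
        issues.append("cache_miss")
    # Assumption: "any" and "tool" force a tool call.
    if request.get("tool_choice", {}).get("type") in {"any", "tool"}:
        issues.append("forced_tool_call")
    # Large budgets risk timeouts outside batch processing.
    if budget > 32000:
        issues.append("use_batch")
    # Cache pre-warming sets max_tokens to 0, which leaves no valid budget.
    if request["max_tokens"] == 0:
        issues.append("pre_warming_unsupported")
    return issues


request = {
    "max_tokens": 48000,
    "thinking": {"type": "enabled", "budget_tokens": 40000},
    "tool_choice": {"type": "any"},
}
print(preflight(request, previous_budget=10000))
# ['cache_miss', 'forced_tool_call', 'use_batch']
```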

## More on extended thinking

<CardGroup cols={2}>
  <Card title="Migration" icon="arrow-right" href="https://platform.claude.com/docs/en/build-with-claude/extended-thinking/migration">
    Move requests that set `budget_tokens` to adaptive thinking and effort.
  </Card>

  <Card title="Troubleshooting" icon="tool" href="https://platform.claude.com/docs/en/build-with-claude/extended-thinking/troubleshooting">
    Fix errors about `budget_tokens` and `"enabled"`, and thinking that’s missing between tool calls.
  </Card>
</CardGroup>

## Reference

<CardGroup cols={2}>
  <Card title="Extended thinking reference" icon="file" href="https://platform.claude.com/docs/en/build-with-claude/extended-thinking/reference">
    Budget rules, model support, interleaving, turn structure, and caching for extended thinking.
  </Card>
</CardGroup>

## Availability

Extended thinking is available on some earlier models and deprecated on others. The supported models vary by platform.

### API support

* **[Managed Agents](https://platform.claude.com/docs/en/managed-agents/overview)**: Not available. On Claude 4.5 models, Managed Agents turns on extended thinking itself with a fixed budget you can’t change. On newer models, it uses adaptive thinking. Use [effort](https://platform.claude.com/docs/en/build-with-claude/effort) instead.

#### Claude API

| API | Status | Models |
| ----- | ----- | ----- |
| [Messages API](https://platform.claude.com/docs/en/build-with-claude/working-with-messages) | Available | Claude Mythos Preview, [Claude Opus 4.5](https://platform.claude.com/docs/en/models/opus-4-5/overview), [Claude Haiku 4.5](https://platform.claude.com/docs/en/models/haiku-4-5/overview) |
| [Messages API](https://platform.claude.com/docs/en/build-with-claude/working-with-messages) | Deprecated | [Claude Opus 4.6](https://platform.claude.com/docs/en/models/opus-4-6/overview), [Claude Sonnet 4.6](https://platform.claude.com/docs/en/models/sonnet-4-6/overview) |

#### [Amazon Bedrock](https://platform.claude.com/docs/en/build-with-claude/claude-in-amazon-bedrock), [Microsoft Foundry (hosted on Azure)](https://platform.claude.com/docs/en/build-with-claude/claude-in-microsoft-foundry)

| API | Status | Models |
| ----- | ----- | ----- |
| [Messages API](https://platform.claude.com/docs/en/build-with-claude/working-with-messages) | Available | Claude Haiku 4.5 |

#### [Amazon Bedrock (bedrock-runtime)](https://platform.claude.com/docs/en/build-with-claude/claude-on-amazon-bedrock-legacy), [Claude Platform on AWS](https://platform.claude.com/docs/en/build-with-claude/claude-platform-on-aws), [Claude Models on Google Cloud (Anthropic managed)](https://platform.claude.com/docs/en/build-with-claude/claude-models-on-google-cloud/anthropic-managed), [Claude Models on Google Cloud (Google managed)](https://platform.claude.com/docs/en/build-with-claude/claude-models-on-google-cloud/google-managed), [Microsoft Foundry (hosted on Anthropic)](https://platform.claude.com/docs/en/build-with-claude/claude-in-microsoft-foundry)

| API | Status | Models |
| ----- | ----- | ----- |
| [Messages API](https://platform.claude.com/docs/en/build-with-claude/working-with-messages) | Available | Claude Opus 4.5, Claude Haiku 4.5 |
| [Messages API](https://platform.claude.com/docs/en/build-with-claude/working-with-messages) | Deprecated | Claude Opus 4.6, Claude Sonnet 4.6 |