---
title: Preserved thinking
url: https://platform.claude.com/docs/en/build-with-claude/preserved-thinking
description: On Claude models that run the prefix check, preserved thinking determines whether the model can use a thinking block you send back from an earlier turn.
featureMetadata:
  status: stable
  supportedModels:
    - claude-fable-5-2
    - claude-mythos-5-2
    - claude-fable-5-1
    - claude-mythos-5-1
    - claude-opus-5-6
    - claude-opus-5-5
    - claude-sonnet-5-6
    - claude-sonnet-5-5
    - claude-haiku-5-5
  supportedPlatforms:
    Claude API: stable
    Amazon Bedrock: stable
    Amazon Bedrock (bedrock-runtime): stable
    Claude Platform on AWS: stable
    Claude Models on Google Cloud (Anthropic managed): stable
    Claude Models on Google Cloud (Google managed): stable
    Microsoft Foundry: stable
---

Claude can build on its reasoning from earlier turns when your code sends the thinking blocks back. *Preserved thinking* determines which of those blocks it can use. On [models with preserved thinking](https://platform.claude.com/docs/en/build-with-claude/preserved-thinking/prefix-checks#outcomes), usable blocks stay in context and are billed as input. [Send assistant turns back exactly](https://platform.claude.com/docs/en/build-with-claude/preserved-thinking/change-tools-or-instructions#append-assistant-turns-exactly-as-returned) as the API returned them.
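
The following is a minimal sketch of sending a turn back unchanged. It assumes the response is a parsed JSON body with a `content` list. The helper `append_assistant_turn`, the sample response, and its `signature` value are hypothetical.

```python
import copy


def append_assistant_turn(messages, response):
    """Hypothetical helper: return a new history ending with the turn as returned."""
    # Assumption: `response` is a parsed response body with a "content" list.
    # Copy every block, thinking included, without filtering or rewriting it.
    turn = {"role": "assistant", "content": copy.deepcopy(response["content"])}
    return [*messages, turn]


history = [{"role": "user", "content": "Is 91 prime?"}]

# Placeholder data, not real API output.
response = {
    "content": [
        {"type": "thinking", "thinking": "91 = 7 * 13", "signature": "placeholder"},
        {"type": "text", "text": "No. 91 is 7 times 13."},
    ]
}

history = append_assistant_turn(history, response)
history.append({"role": "user", "content": "What about 97?"})
```

Storing only the `text` blocks would lose the reasoning, so the sketch keeps the whole `content` list.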

If a request already failed with `The block is bound to a different conversation`, start at [Fix a thinking block bound to a different conversation](https://platform.claude.com/docs/en/build-with-claude/preserved-thinking/fix-bound-to-a-different-conversation).

## What a thinking block is tied to

On models with preserved thinking, a thinking block is tied to the following:

* **What came before it:** `system`, `tools`, and every earlier message. If any of them changes, the block fails the [prefix check](https://platform.claude.com/docs/en/build-with-claude/preserved-thinking/prefix-checks#prefix-check), and the request can get a 400 error. To avoid this, only add to the end of a conversation (see [Change tools or instructions without failing the prefix check](https://platform.claude.com/docs/en/build-with-claude/preserved-thinking/change-tools-or-instructions)).
* **The model:** a model can read thinking blocks from only some other models (see [Which model switches keep the reasoning](https://platform.claude.com/docs/en/build-with-claude/preserved-thinking#which-model-switches-keep-reasoning)).
* **The account:** blocks from some models are tied to an account (see [Accounts and cloud platforms](https://platform.claude.com/docs/en/build-with-claude/preserved-thinking#account-bound-thinking)).
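
You can approximate the first rule in your own tests. The following sketch compares two consecutive request bodies and reports whether the second one only appends messages. The function `only_appends` is hypothetical, and plain equality is a stand-in for the API’s prefix check, which may compare requests differently.

```python
def only_appends(previous, current):
    """Hypothetical client-side check, not the API's own prefix check."""
    # Assumption: any difference in these fields counts as a change.
    for field in ("system", "tools"):
        if previous.get(field) != current.get(field):
            return False
    # The new message list must start with the old one, unchanged.
    old = previous["messages"]
    return current["messages"][: len(old)] == old


first = {"system": "Be brief.", "messages": [{"role": "user", "content": "Hi"}]}

# Same system prompt, with two messages added at the end.
appended = {
    "system": "Be brief.",
    "messages": first["messages"]
    + [
        {"role": "assistant", "content": "Hello."},
        {"role": "user", "content": "Thanks"},
    ],
}

# Same messages as `appended`, but the system prompt changed.
edited = {**appended, "system": "Be detailed."}

print(only_appends(first, appended))  # True
print(only_appends(first, edited))  # False
```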

[`prefix_mismatch_behavior`](https://platform.claude.com/docs/en/build-with-claude/preserved-thinking/prefix-checks#preserved-thinking-controls) chooses whether a request that fails the prefix check gets a 400 error or the API drops the failing blocks. The response’s [`input_transformations`](https://platform.claude.com/docs/en/build-with-claude/preserved-thinking/fix-bound-to-a-different-conversation#input-transformations) lists thinking blocks the API dropped or let through. Dropping thinking has a cost (see [What dropping thinking costs](https://platform.claude.com/docs/en/build-with-claude/preserved-thinking/fix-bound-to-a-different-conversation#drop-block-cost)).

## Switch models and back

Change the model ID and keep sending the whole conversation. Don’t remove thinking, and don’t keep a separate history for each model.

A thinking block that the new model can’t use never causes an error. The API drops it for that request and doesn’t bill it, and Claude answers without that reasoning. For example, Claude Opus 5.5 can’t read Claude Fable 5.1’s blocks:

<Frame>
  ![One history sent to Claude Fable 5.1, Claude Opus 5.5, then Claude Fable 5.1: its blocks are dropped once, then read again](https://platform.claude.com/docs/images/preserved-thinking-switch-and-back.svg)

  * **On Claude Fable 5.1 (messages 1 and 2):** thinking 1 is read, and thinking 2 is new.
  * **Switch to Claude Opus 5.5 (messages 1 to 3):** thinking 1 and 2 are not read, with no error, and thinking 3 is new.
  * **Back on Claude Fable 5.1 (messages 1 to 4):** thinking 1 and 2 are read again, thinking 3 is read, and thinking 4 is new.
</Frame>

When you switch back, Claude Fable 5.1 reads its blocks again, because the API never changes your messages. A dropped block doesn’t count as a change to the conversation, so both models’ blocks stay valid. A switch loses reasoning permanently only if your code removes it.
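
The following sketch models this example offline, without calling the API. It assumes each turn produces one thinking block and tracks only which model wrote it. The names `READS`, `history`, and `log` are hypothetical.

```python
FABLE, OPUS = "claude-fable-5-1", "claude-opus-5-5"

# Whose blocks each model can read, limited to these two models.
READS = {FABLE: {FABLE, OPUS}, OPUS: {OPUS}}

history = []  # Author of each thinking block. Entries are never removed.
log = []  # Which numbered blocks each request reads.

# Assumption: one new thinking block per request.
for model in (FABLE, FABLE, OPUS, FABLE):
    readable = [n for n, author in enumerate(history, 1) if author in READS[model]]
    log.append((model, readable))
    history.append(model)

for model, readable in log:
    print(model, readable)
```

The Claude Opus 5.5 request reads no earlier blocks. The last request reads blocks 1, 2, and 3, because nothing was removed from `history`.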

When you plan a switch, do the following:

* **Look up the two models.** Even a switch to a more capable model can drop the reasoning, so check the [table of model switches](https://platform.claude.com/docs/en/build-with-claude/preserved-thinking#which-model-switches-keep-reasoning).
* **Check your thinking setting.** A [thinking type that the new model doesn’t accept](https://platform.claude.com/docs/en/build-with-claude/preserved-thinking#thinking-type-on-switch) causes a 400 error.
* **Keep the system prompt, tools, and earlier messages the same.** The exception is a [model that doesn’t accept system messages](https://platform.claude.com/docs/en/build-with-claude/preserved-thinking#unchosen-switches-details). On a [model with preserved thinking](https://platform.claude.com/docs/en/build-with-claude/preserved-thinking/prefix-checks#outcomes), a request that fails the [prefix check](https://platform.claude.com/docs/en/build-with-claude/preserved-thinking/prefix-checks#prefix-check) can get a 400 error.
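
A minimal sketch of a planned switch, assuming your code holds the request as a plain dictionary and both models accept its `thinking` setting. The helper `switch_model` and the sample values are hypothetical.

```python
import copy


def switch_model(request, model):
    """Hypothetical helper: copy the request and change only the model ID."""
    switched = copy.deepcopy(request)
    switched["model"] = model
    return switched


# Placeholder request. Assumption: both models accept this thinking type.
request = {
    "model": "claude-fable-5-1",
    "max_tokens": 1024,
    "thinking": {"type": "adaptive"},
    "system": "You review pull requests.",
    "messages": [
        {"role": "user", "content": "Review this change."},
        {
            "role": "assistant",
            "content": [
                {"type": "thinking", "thinking": "...", "signature": "placeholder"},
                {"type": "text", "text": "Looks correct."},
            ],
        },
        {"role": "user", "content": "Check the tests too."},
    ],
}

# The thinking block stays in the history even though this model can't read it.
on_opus = switch_model(request, "claude-opus-5-5")
```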

## Switches your code doesn’t make

A router, [a fallback after a refusal](https://platform.claude.com/docs/en/build-with-claude/preserved-thinking#after-a-refusal), or a server-side fallback can switch models for you, and [another provider’s model can take a turn](https://platform.claude.com/docs/en/build-with-claude/preserved-thinking#other-provider-turns). Keep sending the whole conversation. A turn that holds a `fallback` block has its own rule. For which blocks to leave out, see [Send the turn back](https://platform.claude.com/docs/en/build-with-claude/refusals-and-fallback/server-side-fallback/responses#send-the-turn-back).

Any switch can pick a model that doesn’t accept system messages. See [When a model doesn’t accept system messages](https://platform.claude.com/docs/en/build-with-claude/preserved-thinking#unchosen-switches-details).

## Accounts and cloud platforms

A move to another account or cloud platform works like a model switch: keep sending the full history. In Claude Code and the Claude Agent SDK, a conversation from another organization [can get a 403 error](https://platform.claude.com/docs/en/build-with-claude/preserved-thinking#another-organization-403).

Thinking blocks from the following models work only in the account that produced them or a linked one:

* Claude Fable 5.2
* Claude Mythos 5.2
* Claude Opus 5.6
* Claude Sonnet 5.6
* Claude Sonnet 5.5
* Claude Haiku 5.5

In any other account, the API drops those blocks and doesn’t bill them. The drop doesn’t fail the request. [What counts as your account](https://platform.claude.com/docs/en/build-with-claude/preserved-thinking#accounts-by-platform) depends on the platform.

The API can also drop [blocks from an account that isn’t in good standing](https://platform.claude.com/docs/en/build-with-claude/preserved-thinking#good-standing).
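
If you record which model and account produced each turn, you can estimate which blocks survive a move. The following sketch covers only the account rule, not model compatibility or good standing. The function name, the account labels, and the `linked` parameter are hypothetical.

```python
# Models whose blocks work only in the producing account or a linked one.
ACCOUNT_BOUND = {
    "claude-fable-5-2",
    "claude-mythos-5-2",
    "claude-opus-5-6",
    "claude-sonnet-5-6",
    "claude-sonnet-5-5",
    "claude-haiku-5-5",
}


def passes_account_rule(block_model, block_account, request_account, linked=()):
    """Hypothetical estimate of whether the account rule keeps a block."""
    if block_model not in ACCOUNT_BOUND:
        return True
    # Assumption: `linked` holds the accounts linked to `block_account`.
    return request_account == block_account or request_account in linked


print(passes_account_rule("claude-opus-5-6", "org-a", "org-b"))  # False
print(passes_account_rule("claude-opus-5-5", "org-a", "org-b"))  # True
```

Use an estimate like this for planning or logging only. Keep sending the blocks either way, because a drop doesn’t fail the request.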

## Secrets and untrusted text

Send [a file your user wouldn’t expect Claude to trust](https://platform.claude.com/docs/en/build-with-claude/preserved-thinking/change-tools-or-instructions#untrusted-text) only in a `tool_result` block. When you [remove secrets, personal data, or injected text](https://platform.claude.com/docs/en/build-with-claude/preserved-thinking/change-tools-or-instructions#remove-sensitive-content) from your history, also remove every thinking block after the first place they appear. Claude then works without that reasoning.
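
The following is a minimal sketch of that removal for one known string. It assumes messages are plain dictionaries and treats both `thinking` and `redacted_thinking` blocks as thinking. The helpers `redact` and `scrub`, the `[removed]` marker, and the sample data are hypothetical.

```python
# Assumption: both block types count as thinking.
THINKING_TYPES = {"thinking", "redacted_thinking"}


def redact(value, secret):
    """Hypothetical helper: replace the secret in nested strings, lists, and dicts."""
    if isinstance(value, str):
        return value.replace(secret, "[removed]")
    if isinstance(value, list):
        return [redact(item, secret) for item in value]
    if isinstance(value, dict):
        return {key: redact(item, secret) for key, item in value.items()}
    return value


def scrub(messages, secret):
    """Hypothetical helper: redact, and drop thinking from the first match onward."""
    cleaned, seen = [], False
    for message in messages:
        content = message["content"]
        if isinstance(content, str):
            new_content = redact(content, secret)
            seen = seen or new_content != content
        else:
            new_content = []
            for block in content:
                redacted = redact(block, secret)
                seen = seen or redacted != block
                if seen and block["type"] in THINKING_TYPES:
                    continue  # Drop the block instead of editing it.
                new_content.append(redacted)
        cleaned.append({**message, "content": new_content})
    return cleaned


def turn(thinking, text):
    """Build a placeholder assistant turn."""
    return {
        "role": "assistant",
        "content": [
            {"type": "thinking", "thinking": thinking, "signature": "placeholder"},
            {"type": "text", "text": text},
        ],
    }


history = [
    {"role": "user", "content": "Hello"},
    turn("A greeting.", "Hi."),
    {"role": "user", "content": "My password is example-secret"},
    turn("The user shared a password.", "Noted."),
]
cleaned = scrub(history, "example-secret")
```

The first thinking block comes before the secret, so it stays. The second one is removed. The sketch doesn’t scan `system` or `tools`, and it doesn’t handle a turn that ends up with no blocks.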

## Have an agent check your code

In Claude Code, run `claude update`, then run this prompt in the repository that builds your requests:

```text
/claude-api preserved-thinking-migration
```

If you use another agent, give it [Change tools or instructions without failing the prefix check](https://platform.claude.com/docs/en/build-with-claude/preserved-thinking/change-tools-or-instructions), and ask it to fix every place where your code changes `system`, `tools`, or an earlier message between requests.

## Technical details

### Which model switches keep the reasoning

Model switches work the same way on every platform. In the following table, each row is the model that produced the blocks, and each column is the model you move to. A checkmark means that model reads the blocks, and a dash means it can’t. After several switches, read one row for each model in your history.

| From Claude model | To Fable 5.2,<br />Mythos 5.2 | To Fable 5.1,<br />Mythos 5.1 | To Opus<br />5.6 | To Opus<br />5.5 | To Sonnet<br />5.6 | To Sonnet<br />5.5 | To Haiku<br />5.5 |
| ----- | ----- | ----- | ----- | ----- | ----- | ----- | ----- |
| Fable 5.2, Mythos 5.2 | ✅ | — | ✅ | — | — | — | — |
| Fable 5.1, Mythos 5.1 | ✅ | ✅ | — | — | — | — | — |
| Fable 5, Mythos 5 | ✅ | ✅ | — | — | — | — | — |
| Opus 5.6 | — | — | ✅ | — | — | — | — |
| Opus 5.5 | ✅ | ✅ | ✅ | ✅ | ✅ | — | — |
| Opus 5 | ✅ | ✅ | ✅ | ✅ | ✅ | — | — |
| Sonnet 5.6 | — | — | ✅ | — | ✅ | — | — |
| Sonnet 5.5 | ✅ | — | ✅ | ✅ | ✅ | ✅ | — |
| Haiku 5.5 | ✅ | — | ✅ | ✅ | ✅ | ✅ | ✅ |

If a model has no row or no column, use [Earlier models](https://platform.claude.com/docs/en/build-with-claude/preserved-thinking#earlier-models). To move a conversation between platforms, see [Accounts and cloud platforms](https://platform.claude.com/docs/en/build-with-claude/preserved-thinking#account-bound-thinking).
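
A router can encode the table as data and check one row for each model in the history. The following sketch copies the table as it appears on this page, so it can go out of date. The names `READ_BY` and `kept_after_switch` are hypothetical.

```python
# One entry per table row: the models that read blocks from the key model.
READ_BY = {
    "Fable 5.2": {"Fable 5.2", "Opus 5.6"},
    "Fable 5.1": {"Fable 5.2", "Fable 5.1"},
    "Fable 5": {"Fable 5.2", "Fable 5.1"},
    "Opus 5.6": {"Opus 5.6"},
    "Opus 5.5": {"Fable 5.2", "Fable 5.1", "Opus 5.6", "Opus 5.5", "Sonnet 5.6"},
    "Opus 5": {"Fable 5.2", "Fable 5.1", "Opus 5.6", "Opus 5.5", "Sonnet 5.6"},
    "Sonnet 5.6": {"Opus 5.6", "Sonnet 5.6"},
    "Sonnet 5.5": {"Fable 5.2", "Opus 5.6", "Opus 5.5", "Sonnet 5.6", "Sonnet 5.5"},
    "Haiku 5.5": {
        "Fable 5.2", "Opus 5.6", "Opus 5.5", "Sonnet 5.6", "Sonnet 5.5", "Haiku 5.5",
    },
}


def kept_after_switch(history_models, target):
    """Hypothetical helper: map each earlier model to whether `target` reads it."""
    # Mythos shares its row and column with the Fable model of the same version.
    # Assumption: every source has a row and the target has a column in the table.
    column = target.replace("Mythos", "Fable")
    return {
        source: column in READ_BY[source.replace("Mythos", "Fable")]
        for source in history_models
    }


result = kept_after_switch(["Opus 5.5", "Fable 5.1", "Haiku 5.5"], "Opus 5.6")
print(result)  # {'Opus 5.5': True, 'Fable 5.1': False, 'Haiku 5.5': True}
```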

### Earlier models, such as Claude Opus 5 and Claude Sonnet 5

Every Claude model reads blocks from Claude Opus 4.8, Claude Sonnet 5, Claude Haiku 4.5, and earlier Claude Opus, Claude Sonnet, and Claude Haiku models.

For a switch to an earlier model, use the following table:

| To Claude model | Reads blocks only from |
| ----- | ----- |
| Opus 4.8, Sonnet 5, Haiku 4.5, and earlier Opus, Sonnet, and Haiku models | Each other |
| Opus 5 | Itself, and the models in the first row |
| Fable 5 and Mythos 5 | Each other, Mythos Preview, Opus 5, and the models in the first row |

A switch from Claude Mythos Preview keeps the reasoning only if you move to Claude Fable 5 or Claude Mythos 5.
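
Each row of this table builds on the first, which a sketch can express with set unions. It lists only the three named models in the first row and assumes each model also reads its own blocks. The names `BASE`, `READS_FROM`, and `earlier_model_reads` are hypothetical.

```python
# First row. Add any earlier Opus, Sonnet, or Haiku models you use.
BASE = frozenset({"Opus 4.8", "Sonnet 5", "Haiku 4.5"})

# Assumption: "each other" includes a model's own blocks.
READS_FROM = {model: BASE for model in BASE}
READS_FROM["Opus 5"] = BASE | {"Opus 5"}
for model in ("Fable 5", "Mythos 5"):
    READS_FROM[model] = BASE | {"Fable 5", "Mythos 5", "Mythos Preview", "Opus 5"}


def earlier_model_reads(target, source):
    """Hypothetical helper: whether `target` reads blocks that `source` produced."""
    return source in READS_FROM[target]


print(earlier_model_reads("Fable 5", "Mythos Preview"))  # True
print(earlier_model_reads("Opus 5", "Opus 5.5"))  # False
```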

### Thinking settings on the new model

[Models with preserved thinking](https://platform.claude.com/docs/en/build-with-claude/preserved-thinking/prefix-checks#outcomes) reject `thinking: {"type": "enabled"}` with a 400 error. When you move a conversation to one of them from a model whose requests set `"enabled"`, send `"adaptive"` instead. Leaving `thinking` out gives adaptive thinking on these models too.

If your requests set `"disabled"` or `"between_tools"`, check [which thinking types the new model accepts](https://platform.claude.com/docs/en/build-with-claude/thinking/reference/configuration#thinking-types-by-model).
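
A minimal sketch of the `"enabled"` rule. The helper `thinking_for` is hypothetical. It drops `budget_tokens`, which `"adaptive"` doesn't take, keeps `display`, which both types accept, and leaves every other thinking type for you to check.

```python
# Models with preserved thinking.
PRESERVED_THINKING = {
    "claude-fable-5-2", "claude-mythos-5-2",
    "claude-fable-5-1", "claude-mythos-5-1",
    "claude-opus-5-6", "claude-opus-5-5",
    "claude-sonnet-5-6", "claude-sonnet-5-5",
    "claude-haiku-5-5",
}


def thinking_for(model, thinking):
    """Hypothetical helper: return the `thinking` value to send to `model`."""
    if model in PRESERVED_THINKING and thinking and thinking.get("type") == "enabled":
        # "adaptive" has no `budget_tokens` field; `display` carries over.
        adaptive = {"type": "adaptive"}
        if "display" in thinking:
            adaptive["display"] = thinking["display"]
        return adaptive
    # None, "adaptive", "disabled", and "between_tools" pass through unchecked.
    return thinking


print(thinking_for("claude-opus-5-5", {"type": "enabled"}))  # {'type': 'adaptive'}
```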

### When a model doesn’t accept system messages

Only [select models](https://platform.claude.com/docs/en/build-with-claude/mid-conversation-system-messages#feature-availability) accept `role: "system"` messages. Claude Opus 4.7, for example, rejects them with a 400 error. Keep the messages in your stored history, and build each request in the code that picks the model, such as your router:

* **On a model that doesn’t accept them:** Leave them out. Move any instructions or tool changes the model needs to that request’s top-level system prompt and tools.
* **Back on a model that accepts them:** Send the full stored history again, with the original system prompt and tools. Otherwise, the request can fail the [prefix check](https://platform.claude.com/docs/en/build-with-claude/preserved-thinking/prefix-checks#prefix-check) and get a 400 error.

On the Claude API, these temporary changes are safe on models without preserved thinking, because the check [skips those models and their blocks](https://platform.claude.com/docs/en/build-with-claude/preserved-thinking/prefix-checks#enforcement).
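
Both cases can share one request builder that never changes the stored history. This sketch assumes system content is plain text, handles instructions but not tool changes, and leaves out other request fields. The names `build_request` and `NO_SYSTEM_MESSAGES` are hypothetical, and the model ID for Claude Opus 4.7 is an assumption.

```python
# Assumed model ID. Fill this set in from the feature availability list.
NO_SYSTEM_MESSAGES = {"claude-opus-4-7"}


def build_request(model, system, tools, stored):
    """Hypothetical helper: build one request without changing `stored`."""
    if model not in NO_SYSTEM_MESSAGES:
        # Send the full history with the original system prompt and tools.
        return {"model": model, "system": system, "tools": tools, "messages": list(stored)}
    # Assumption: system content is a string. Move it to the top level for this request.
    moved = [m["content"] for m in stored if m["role"] == "system"]
    return {
        "model": model,
        "system": "\n\n".join([system, *moved]),
        "tools": tools,
        "messages": [m for m in stored if m["role"] != "system"],
    }


stored = [
    {"role": "user", "content": "Summarize the report."},
    {"role": "assistant", "content": "It covers three regions."},
    {"role": "user", "content": "Now list the risks."},
    {"role": "system", "content": "Answer in French."},
]

on_older = build_request("claude-opus-4-7", "Be brief.", [], stored)
back = build_request("claude-opus-5-5", "Be brief.", [], stored)
```

Because the merged system prompt exists only in `on_older`, the request in `back` carries the original system prompt and all four messages.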

### After a refusal

None of the [permitted fallback models](https://platform.claude.com/docs/en/build-with-claude/refusals-and-fallback/reference/fallback-models#permitted-fallback-models) can read the refusing model’s thinking, so the fallback model answers without it. Back on the model you asked for, Claude reads both models’ thinking.

### A turn from another provider’s model

Add a turn from another provider’s model to the end of the conversation, as `text` and `tool_use` content. Claude’s earlier thinking stays valid.
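
A minimal sketch of the conversion. The input shape (`text`, plus `calls` with `id`, `name`, and JSON-encoded `arguments`) is a hypothetical stand-in for your provider’s format, and the helper and tool names are also hypothetical.

```python
import json


def append_external_turn(messages, external):
    """Hypothetical helper: append another provider's turn as text and tool_use."""
    # Assumption: `external` has optional "text" and "calls" fields.
    content = []
    if external.get("text"):
        content.append({"type": "text", "text": external["text"]})
    for call in external.get("calls", []):
        content.append(
            {
                "type": "tool_use",
                "id": call["id"],
                "name": call["name"],
                "input": json.loads(call["arguments"]),
            }
        )
    # Earlier messages are reused as they are. Any other fields are ignored.
    return [*messages, {"role": "assistant", "content": content}]


history = [{"role": "user", "content": "What is the weather in Paris?"}]
external = {
    "text": "Let me check.",
    "calls": [{"id": "call_1", "name": "get_weather", "arguments": '{"city": "Paris"}'}],
}
updated = append_external_turn(history, external)
```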

### What counts as your account on each platform

| Where you call Claude | Your account |
| ----- | ----- |
| Claude API, Claude Platform on AWS, Claude Models on Google Cloud (Anthropic managed), or Microsoft Foundry | Your organization |
| Amazon Bedrock | Your AWS account |
| Claude Models on Google Cloud (Google managed) | Your Google Cloud project |

### A 403 error for a conversation from another organization

In Claude Code and the Claude Agent SDK, continuing a conversation from another organization can cause a 403 error on any model. To continue it, use a credential from the organization it came from.

First, unset any key or token from another organization, because it can override your other credentials (see [Authentication precedence](https://code.claude.com/docs/en/authentication#authentication-precedence)). Then use one of these:

* **On your own machine:** [Sign in](https://code.claude.com/docs/en/authentication#log-in-to-claude-code) to that organization.
* **In a workload, such as a CI job or a server:** Use that organization’s [Workload Identity Federation](https://code.claude.com/docs/en/authentication#anthropic-profiles-and-federation-credentials) settings.
* **With no sign-in or federation settings for that organization:** Use one of its [Developer API keys](https://platform.claude.com/docs/en/manage-claude/api-keys).

If you can’t access the organization the conversation came from, start a new conversation.
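
When a script launches Claude Code, it can do the first step by passing an environment without the other organization’s key or token. This sketch assumes the credential is in `ANTHROPIC_API_KEY` or `ANTHROPIC_AUTH_TOKEN`. Check the authentication precedence list for other sources. The helper name is hypothetical.

```python
import os

# Assumption: these variables hold the other organization's key or token.
CREDENTIAL_VARS = ("ANTHROPIC_API_KEY", "ANTHROPIC_AUTH_TOKEN")


def env_without_credentials(env):
    """Hypothetical helper: copy `env`, leaving out the credential variables."""
    return {name: value for name, value in env.items() if name not in CREDENTIAL_VARS}


# The current process keeps its own environment unchanged.
child_env = env_without_credentials(os.environ)
```

Pass `child_env` as the `env` argument of `subprocess.run` when you start the process.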

### Blocks from an account that isn’t in good standing

The API can drop a thinking block that another account produced if that account is no longer in good standing. The drop doesn’t fail the request, and the model answers without that block’s reasoning.

This rule applies to requests to the following models:

* Claude Fable and Claude Mythos models
* Claude Opus 5.6
* Claude Opus 5.5
* Claude Opus 5
* Claude Sonnet 5.6
* Claude Sonnet 5.5
* Claude Haiku 5.5

## Availability

Preserved thinking is available on select models.

### API support

The models with preserved thinking are in [What each model does when the prefix check fails](https://platform.claude.com/docs/en/build-with-claude/preserved-thinking/prefix-checks#outcomes).

* **[Messages API](https://platform.claude.com/docs/en/build-with-claude/working-with-messages)**: Always on.
* **[Managed Agents](https://platform.claude.com/docs/en/managed-agents/overview)**: Always on.

#### Claude API, [Claude Models on Google Cloud (Anthropic managed)](https://platform.claude.com/docs/en/build-with-claude/claude-models-on-google-cloud/anthropic-managed)

| API | Status | Models |
| ----- | ----- | ----- |
| [Messages API](https://platform.claude.com/docs/en/build-with-claude/working-with-messages) | Available | [Claude Fable 5.2](https://platform.claude.com/docs/en/models/fable-5-2/overview), [Claude Mythos 5.2](https://platform.claude.com/docs/en/models/mythos-5-2/overview), [Claude Fable 5.1](https://platform.claude.com/docs/en/models/fable-5-1/overview), [Claude Mythos 5.1](https://platform.claude.com/docs/en/models/mythos-5-1/overview), [Claude Opus 5.6](https://platform.claude.com/docs/en/models/opus-5-6/overview), [Claude Opus 5.5](https://platform.claude.com/docs/en/models/opus-5-5/overview), [Claude Sonnet 5.6](https://platform.claude.com/docs/en/models/sonnet-5-6/overview), [Claude Sonnet 5.5](https://platform.claude.com/docs/en/models/sonnet-5-5/overview), [Claude Haiku 5.5](https://platform.claude.com/docs/en/models/haiku-5-5/overview) |
| [Managed Agents](https://platform.claude.com/docs/en/managed-agents/overview) | Available | Claude Fable 5.2, Claude Mythos 5.2, Claude Fable 5.1, Claude Mythos 5.1, Claude Opus 5.6, Claude Opus 5.5, Claude Sonnet 5.6, Claude Sonnet 5.5, Claude Haiku 5.5 |

#### [Amazon Bedrock](https://platform.claude.com/docs/en/build-with-claude/claude-in-amazon-bedrock)

| API | Status | Models |
| ----- | ----- | ----- |
| [Messages API](https://platform.claude.com/docs/en/build-with-claude/working-with-messages) | Available | Claude Fable 5.1, Claude Opus 5.5, Claude Sonnet 5.5, Claude Haiku 5.5 |

#### [Amazon Bedrock (bedrock-runtime)](https://platform.claude.com/docs/en/build-with-claude/claude-on-amazon-bedrock-legacy), [Claude Models on Google Cloud (Google managed)](https://platform.claude.com/docs/en/build-with-claude/claude-models-on-google-cloud/google-managed), [Microsoft Foundry (hosted on Anthropic)](https://platform.claude.com/docs/en/build-with-claude/claude-in-microsoft-foundry)

| API | Status | Models |
| ----- | ----- | ----- |
| [Messages API](https://platform.claude.com/docs/en/build-with-claude/working-with-messages) | Available | Claude Fable 5.2, Claude Mythos 5.2, Claude Fable 5.1, Claude Mythos 5.1, Claude Opus 5.6, Claude Opus 5.5, Claude Sonnet 5.6, Claude Sonnet 5.5, Claude Haiku 5.5 |

#### [Claude Platform on AWS](https://platform.claude.com/docs/en/build-with-claude/claude-platform-on-aws)

| API | Status | Models |
| ----- | ----- | ----- |
| [Messages API](https://platform.claude.com/docs/en/build-with-claude/working-with-messages) | Available | Claude Fable 5.2, Claude Fable 5.1, Claude Opus 5.6, Claude Opus 5.5, Claude Sonnet 5.6, Claude Sonnet 5.5, Claude Haiku 5.5 |
| [Managed Agents](https://platform.claude.com/docs/en/managed-agents/overview) | Available | Claude Fable 5.2, Claude Fable 5.1, Claude Opus 5.6, Claude Opus 5.5, Claude Sonnet 5.6, Claude Sonnet 5.5, Claude Haiku 5.5 |

#### [Microsoft Foundry (hosted on Azure)](https://platform.claude.com/docs/en/build-with-claude/claude-in-microsoft-foundry)

| API | Status | Models |
| ----- | ----- | ----- |
| [Messages API](https://platform.claude.com/docs/en/build-with-claude/working-with-messages) | Available | Claude Opus 5.5, Claude Sonnet 5.6, Claude Sonnet 5.5, Claude Haiku 5.5 |

## Next steps

<CardGroup cols={2}>
  <Card title="Prefix checks on thinking blocks" icon="shield" href="https://platform.claude.com/docs/en/build-with-claude/preserved-thinking/prefix-checks">
    What the prefix check compares, what happens when a request fails it, and how to handle both cases.
  </Card>

  <Card title="Change tools or instructions without failing the prefix check" icon="edit" href="https://platform.claude.com/docs/en/build-with-claude/preserved-thinking/change-tools-or-instructions">
    What to send instead of each change your code makes to a conversation.
  </Card>

  <Card title="Fix a thinking block bound to a different conversation" icon="wrench" href="https://platform.claude.com/docs/en/build-with-claude/preserved-thinking/fix-bound-to-a-different-conversation">
    Recover a failing conversation, and see what dropping thinking costs.
  </Card>
</CardGroup>
