---
title: Build an orchestration mode
url: https://platform.claude.com/docs/en/build-with-claude/mid-conversation-effort-example
description: Build a session-level mode that grants standing consent for multiagent fan-out, switched on and off with mid-conversation system messages.
---

An orchestration mode is a session-level switch. When it is on, the model puts maximum thoroughness behind every substantive request: by default, it scouts the task itself and then fans work out to parallel subagents. When it is off, the same orchestration tool goes back to per-request opt-in.

The mode is not an API parameter. It is built entirely from documented pieces:

1. **An effort level:** requests run at a documented [Effort](https://platform.claude.com/docs/en/build-with-claude/effort) value such as `xhigh`. There is no hidden level above the ones on that page. This example sets effort at the top level of each request, which needs no beta header.
2. **A mode reminder:** a [mid-conversation system message](https://platform.claude.com/docs/en/build-with-claude/mid-conversation-system-messages) tells the model the mode is active. A one-line refresher follows at a fixed turn interval, and an exit notice is sent when the mode is turned off. The top-level `system` field never changes, so the cached prefix stays intact.
3. **Standing consent in the tool description:** the orchestration tool's description states that while the mode is on, the model should author and run a workflow for every substantive task without asking first.
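
The following minimal sketch shows where each of the three pieces could live in a request body. It builds plain dictionaries and makes no API call. The `build_request` helper, the shortened tool description, and the sample messages are hypothetical.

```python
SYSTEM_PROMPT = "You are a helpful general-purpose agent. Answer the user's request directly."

# Piece 3: a hypothetical, shortened tool description that carries the standing consent.
WORKFLOW_TOOL = {
    "name": "Workflow",
    "description": "While orchestration mode is on, run a workflow for every substantive task.",
    "input_schema": {
        "type": "object",
        "properties": {"subtasks": {"type": "array", "items": {"type": "string"}}},
        "required": ["subtasks"],
    },
}


def build_request(messages):
    """Hypothetical helper: assemble a request body from the conversation so far."""
    return {
        "model": "claude-opus-5-6",
        "max_tokens": 64000,
        "system": SYSTEM_PROMPT,  # Identical on every request.
        "output_config": {"effort": "xhigh"},  # Piece 1.
        "tools": [WORKFLOW_TOOL],
        "messages": list(messages),  # Copy so later appends do not alter this request.
    }


history = [
    {"role": "user", "content": "Hi."},
    {"role": "assistant", "content": "Hello. What can I help with?"},
]
before = build_request(history)

# Piece 2: the mode turns on by appending to the history.
history.append({"role": "user", "content": "Audit this repository."})
history.append({"role": "system", "content": "Orchestration mode is on."})
after = build_request(history)
```

Switching the mode on only appends to `messages`. The system prompt, the tools, and the earlier turns are the same in both requests.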

<Note>
  This example uses mid-conversation system messages; for the models and platforms that support them, see [Mid-conversation system messages](https://platform.claude.com/docs/en/build-with-claude/mid-conversation-system-messages). The fan-out itself multiplies token usage: a single request can spawn many subagent conversations, so reserve the mode for work that justifies the cost.
</Note>
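
To get a feel for that multiplier, the rough sketch below bounds the number of subagent requests one Workflow call could trigger, using the default caps of 200 subtasks and 15 turns per subagent from the setup constants. The `max_subagent_requests` helper is hypothetical, and it assumes one API request per subagent turn with no retries.

```python
MAX_TOTAL_SUBTASKS = 200
MAX_SUBAGENT_TURNS = 15


def max_subagent_requests(requested_subtasks):
    """Hypothetical helper: upper bound on subagent requests for one Workflow call."""
    # Subtasks beyond the cap are dropped, and each result goes through a second verification wave.
    subtasks = min(requested_subtasks, MAX_TOTAL_SUBTASKS)
    return subtasks * 2 * MAX_SUBAGENT_TURNS


print(max_subagent_requests(10))   # 300
print(max_subagent_requests(500))  # 6000
```

This is a ceiling, since a subagent stops as soon as it reports its findings. It includes the verification wave, which runs inside the same Workflow call.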

## Set up the loop

The example is a single file. The constants control the effort level, the fan-out shape, and how often the mode refresher is re-sent. `MAX_CONCURRENT` caps how many subagents run at the same time (the PHP port is sequential and ignores it); `MAX_TOTAL_SUBTASKS` caps how many the model may queue in a single Workflow call. Keeping the two limits separate lets the model plan a large backlog without launching it all at once.

When the `DOC_TEST_MODE` environment variable is set, the main and subagent loops are capped at a single turn and the fan-out at two subtasks. This lets the automated docs harness check that the file compiles and finishes quickly without running the full orchestration. Leave it unset when you run the example yourself.

<CodeGroup exclude="shell:cURL, shell:CLI">
  <CodeGroupItem language="cURL">
    Set the constants in code.
  </CodeGroupItem>

  <CodeGroupItem language="CLI">
    Set the constants in code.
  </CodeGroupItem>

  ```python Python
  import atexit
  import concurrent.futures
  import hashlib
  import json
  import os
  import shutil
  import subprocess
  import sys
  import tempfile
  import threading

  import anthropic

  client = anthropic.Anthropic()

  MODEL = "claude-opus-5-6"
  EFFORT = "xhigh"

  SYSTEM_PROMPT = (
      "You are a helpful general-purpose agent. Answer the user's request directly."
  )

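  REQUEST_TIMEOUT_SECONDS = 600
  BASH_TIMEOUT_SECONDS = 60
  TOOL_RESULT_MAX_CHARS = 8000
  # Subagents running at the same time.
  MAX_CONCURRENT = 10
  # Set by the docs harness only; shrinks the limits below so the file finishes quickly.
  DOC_TEST_MODE = bool(os.environ.get("DOC_TEST_MODE"))
  # Subtasks the model may queue in a single Workflow call.
  MAX_TOTAL_SUBTASKS = 2 if DOC_TEST_MODE else 200
  MAX_SUBAGENT_TURNS = 1 if DOC_TEST_MODE else 15
  MAX_MAIN_TURNS = 1 if DOC_TEST_MODE else 30
  # User turns between mode refreshers.
  TURNS_BETWEEN_REFRESHERS = 10
  # An unset or empty ORCH_JOURNAL falls back to the default path.
  JOURNAL_PATH = os.environ.get("ORCH_JOURNAL") or "orchestration_journal.json"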
  ```

  ```typescript TypeScript
  import { execFile } from "node:child_process";
  import { createHash } from "node:crypto";
  import { mkdtempDisposable, readFile, rename, writeFile } from "node:fs/promises";
  import { tmpdir } from "node:os";
  import { join } from "node:path";

  import Anthropic from "@anthropic-ai/sdk";

  const client = new Anthropic();

  const MODEL = "claude-opus-5-6";
  const EFFORT = "xhigh";

  const SYSTEM_PROMPT =
    "You are a helpful general-purpose agent. Answer the user's request directly.";

  const REQUEST_TIMEOUT_SECONDS = 600;
  const BASH_TIMEOUT_SECONDS = 60;
  const TOOL_RESULT_MAX_CHARS = 8000;
  const MAX_CONCURRENT = 10;
  const DOC_TEST_MODE = Boolean(process.env.DOC_TEST_MODE);
  const MAX_TOTAL_SUBTASKS = DOC_TEST_MODE ? 2 : 200;
  const MAX_SUBAGENT_TURNS = DOC_TEST_MODE ? 1 : 15;
  const MAX_MAIN_TURNS = DOC_TEST_MODE ? 1 : 30;
  const TURNS_BETWEEN_REFRESHERS = 10;
  const JOURNAL_PATH = process.env.ORCH_JOURNAL || "orchestration_journal.json";
  ```

  ```csharp C#
  using System.Diagnostics;
  using System.Security.Cryptography;
  using System.Text;
  using System.Text.Json;
  using Anthropic;
  using Anthropic.Models.Messages;

  AnthropicClient client = new();

  const Model model = Model.ClaudeOpus5_6;
  var effort = Effort.Xhigh;

  const string systemPrompt = "You are a helpful general-purpose agent. Answer the user's request directly.";

  const int requestTimeoutSeconds = 600;
  const int bashTimeoutSeconds = 60;
  const int toolResultMaxChars = 8000;
  const int maxConcurrent = 10;
  var docTestMode = Environment.GetEnvironmentVariable("DOC_TEST_MODE") is { Length: > 0 };
  var maxTotalSubtasks = docTestMode ? 2 : 200;
  var maxSubagentTurns = docTestMode ? 1 : 15;
  var maxMainTurns = docTestMode ? 1 : 30;
  const int turnsBetweenRefreshers = 10;
  var journalPath = Environment.GetEnvironmentVariable("ORCH_JOURNAL") is { Length: > 0 } configuredPath
      ? configuredPath
      : "orchestration_journal.json";
  ```

  ```go Go
  package main

  import (
  	"bytes"
  	"cmp"
  	"context"
  	"crypto/sha256"
  	"encoding/hex"
  	"encoding/json"
  	"errors"
  	"fmt"
  	"log"
  	"os"
  	"os/exec"
  	"path/filepath"
  	"strings"
  	"sync"
  	"time"

  	"github.com/anthropics/anthropic-sdk-go/v2"
  )

  var client = anthropic.NewClient()

  const (
  	modelID = anthropic.ModelClaudeOpus5_6
  	effort  = anthropic.OutputConfigEffortXhigh

  	systemPrompt = "You are a helpful general-purpose agent. Answer the user's request directly."

  	requestTimeoutSeconds  = 600
  	bashTimeoutSeconds     = 60
  	toolResultMaxChars     = 8000
  	maxConcurrent          = 10
  	turnsBetweenRefreshers = 10
  )

  var (
  	docTestMode      = os.Getenv("DOC_TEST_MODE") != ""
  	maxTotalSubtasks = ifTest(2, 200)
  	maxSubagentTurns = ifTest(1, 15)
  	maxMainTurns     = ifTest(1, 30)
  	journalPath      = cmp.Or(os.Getenv("ORCH_JOURNAL"), "orchestration_journal.json")
  )

  // ifTest returns test when DOC_TEST_MODE is set and normal otherwise.
  func ifTest(test, normal int) int {
  	if docTestMode {
  		return test
  	}
  	return normal
  }
  ```

  ```java Java
  // java.base (java.util, java.nio.file, java.util.concurrent, ...) is imported
  // implicitly in a compact source file, so only the SDK and Jackson need imports.
  import com.anthropic.client.AnthropicClient;
  import com.anthropic.client.okhttp.AnthropicOkHttpClient;
  import com.anthropic.core.JsonArray;
  import com.anthropic.core.JsonBoolean;
  import com.anthropic.core.JsonObject;
  import com.anthropic.core.JsonString;
  import com.anthropic.core.JsonValue;
  import com.anthropic.core.RequestOptions;
  import com.anthropic.helpers.MessageAccumulator;
  import com.anthropic.models.messages.ContentBlockParam;
  import com.anthropic.models.messages.Message;
  import com.anthropic.models.messages.MessageCreateParams;
  import com.anthropic.models.messages.MessageParam;
  import com.anthropic.models.messages.Model;
  import com.anthropic.models.messages.OutputConfig;
  import com.anthropic.models.messages.StopReason;
  import com.anthropic.models.messages.TextBlock;
  import com.anthropic.models.messages.Tool;
  import com.anthropic.models.messages.ToolBash20250124;
  import com.anthropic.models.messages.ToolResultBlockParam;
  import com.anthropic.models.messages.ToolUseBlock;
  import com.fasterxml.jackson.core.JsonProcessingException;
  import com.fasterxml.jackson.core.type.TypeReference;
  import com.fasterxml.jackson.databind.JsonNode;
  import com.fasterxml.jackson.databind.ObjectMapper;

  AnthropicClient client = AnthropicOkHttpClient.fromEnv();

  static final Model MODEL = Model.CLAUDE_OPUS_5_6;
  static final boolean DOC_TEST_MODE =
      !Objects.requireNonNullElse(System.getenv("DOC_TEST_MODE"), "").isEmpty();
  static final OutputConfig.Effort EFFORT = OutputConfig.Effort.XHIGH;

  static final String SYSTEM_PROMPT =
      "You are a helpful general-purpose agent. Answer the user's request directly.";

  static final int REQUEST_TIMEOUT_SECONDS = 600;
  static final RequestOptions REQUEST_OPTIONS =
      RequestOptions.builder()
          .timeout(Duration.ofSeconds(REQUEST_TIMEOUT_SECONDS))
          .build();
  static final int BASH_TIMEOUT_SECONDS = 60;
  static final int TOOL_RESULT_MAX_CHARS = 8000;
  static final int MAX_CONCURRENT = 10;
  static final int MAX_TOTAL_SUBTASKS = DOC_TEST_MODE ? 2 : 200;
  static final int MAX_SUBAGENT_TURNS = DOC_TEST_MODE ? 1 : 15;
  static final int MAX_MAIN_TURNS = DOC_TEST_MODE ? 1 : 30;
  static final int TURNS_BETWEEN_REFRESHERS = 10;
  static final Path JOURNAL_PATH = Path.of(Optional.ofNullable(System.getenv("ORCH_JOURNAL"))
      .filter(path -> !path.isEmpty())
      .orElse("orchestration_journal.json"));
  ```

  ```php PHP
  use Anthropic\Client;
  use Anthropic\Messages\ToolUseBlock;

  $client = new Client();

  const MODEL = 'claude-opus-5-6';
  define('DOC_TEST_MODE', (string) getenv('DOC_TEST_MODE') !== '');
  const EFFORT = 'xhigh';

  const SYSTEM_PROMPT = 'You are a helpful general-purpose agent. Answer the user\'s request directly.';

  const REQUEST_TIMEOUT_SECONDS = 600;
  const BASH_TIMEOUT_SECONDS = 60;
  const TOOL_RESULT_MAX_CHARS = 8000;
  // Ignored in this port, which runs subagents sequentially.
  const MAX_CONCURRENT = 10;
  define('MAX_TOTAL_SUBTASKS', DOC_TEST_MODE ? 2 : 200);
  define('MAX_SUBAGENT_TURNS', DOC_TEST_MODE ? 1 : 15);
  define('MAX_MAIN_TURNS', DOC_TEST_MODE ? 1 : 30);
  const TURNS_BETWEEN_REFRESHERS = 10;
  define('JOURNAL_PATH', getenv('ORCH_JOURNAL') ?: 'orchestration_journal.json');
  ```

  ```ruby Ruby
  require "anthropic"
  require "digest"
  require "fileutils"
  require "json"
  require "open3"
  require "tmpdir"

  CLIENT = Anthropic::Client.new

  MODEL = "claude-opus-5-6"
  EFFORT = :xhigh

  SYSTEM_PROMPT = "You are a helpful general-purpose agent. Answer the user's request directly."

  REQUEST_TIMEOUT_SECONDS = 600
  BASH_TIMEOUT_SECONDS = 60
  TOOL_RESULT_MAX_CHARS = 8000
  MAX_CONCURRENT = 10
  DOC_TEST_MODE = !ENV["DOC_TEST_MODE"].to_s.empty?
  MAX_TOTAL_SUBTASKS = DOC_TEST_MODE ? 2 : 200
  MAX_SUBAGENT_TURNS = DOC_TEST_MODE ? 1 : 15
  MAX_MAIN_TURNS = DOC_TEST_MODE ? 1 : 30
  TURNS_BETWEEN_REFRESHERS = 10
  JOURNAL_PATH = ENV["ORCH_JOURNAL"].to_s.empty? ? "orchestration_journal.json" : ENV["ORCH_JOURNAL"]
  ```

  ```rust Rust
  // cargo add anthropic serde tokio --features anthropic/schemars,serde/derive,tokio/full
  // cargo add anyhow futures schemars serde_json sha2 tempfile
  use std::{collections::HashMap, env, fs, io, process::Stdio, sync::LazyLock, time::Duration};

  use anthropic::{
      Client,
      types::messages::{
          EffortLevel, MessageCreateParams, MessageParam, Model, OutputConfig, StopReason, Tool,
          ToolBash20250124, ToolResultBlockParam, ToolUseBlock,
      },
  };
  use anyhow::{bail, ensure};
  use futures::{StreamExt, stream};
  use schemars::JsonSchema;
  use serde_json::Value;
  use sha2::{Digest, Sha256};
  use tempfile::TempDir;
  use tokio::{process::Command, time::timeout};

  const MODEL: Model = Model::ClaudeOpus5_6;
  const EFFORT: EffortLevel = EffortLevel::XHigh;

  const SYSTEM_PROMPT: &str =
      "You are a helpful general-purpose agent. Answer the user's request directly.";

  const REQUEST_TIMEOUT: Duration = Duration::from_mins(10);
  const BASH_TIMEOUT: Duration = Duration::from_mins(1);
  const TOOL_RESULT_MAX_CHARS: usize = 8000;
  const MAX_CONCURRENT: usize = 10;
  const TURNS_BETWEEN_REFRESHERS: u32 = 10;

  static DOC_TEST_MODE: LazyLock<bool> = LazyLock::new(|| env::var("DOC_TEST_MODE").is_ok());
  static MAX_TOTAL_SUBTASKS: LazyLock<usize> = LazyLock::new(|| if *DOC_TEST_MODE { 2 } else { 200 });
  static MAX_SUBAGENT_TURNS: LazyLock<u32> = LazyLock::new(|| if *DOC_TEST_MODE { 1 } else { 15 });
  static MAX_MAIN_TURNS: LazyLock<u32> = LazyLock::new(|| if *DOC_TEST_MODE { 1 } else { 30 });
  static JOURNAL_PATH: LazyLock<String> =
      LazyLock::new(|| env::var("ORCH_JOURNAL").unwrap_or("orchestration_journal.json".into()));
  ```
</CodeGroup>
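
The following minimal sketch shows one way the two fan-out limits could interact: the total cap trims the queue, and a bounded thread pool limits how much of it runs at once. The `run_subagent` stub and `run_workflow` helper are hypothetical, and dropping the excess subtasks (rather than rejecting the call) is an assumption.

```python
import concurrent.futures

MAX_CONCURRENT = 10
MAX_TOTAL_SUBTASKS = 200


def run_subagent(prompt):
    """Hypothetical stub standing in for a full subagent conversation."""
    return f"done: {prompt}"


def run_workflow(subtasks):
    """Hypothetical helper: return (results, number of subtasks dropped by the cap)."""
    # Assumption: subtasks past the total cap are dropped.
    accepted = subtasks[:MAX_TOTAL_SUBTASKS]
    dropped = len(subtasks) - len(accepted)
    # At most MAX_CONCURRENT workers run; the remaining subtasks wait in the pool's queue.
    with concurrent.futures.ThreadPoolExecutor(max_workers=MAX_CONCURRENT) as pool:
        # map() yields results in input order, regardless of completion order.
        results = list(pool.map(run_subagent, accepted))
    return results, dropped


results, dropped = run_workflow([f"subtask {i}" for i in range(250)])
print(len(results), dropped)  # 200 50
```

Returning the dropped count gives the caller something to report back to the model, so it can queue the remainder in a later Workflow call.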

## Define the mode reminders

The reminders are short on purpose. They switch the mode and point to the tool description, which holds the detailed instructions. The full text is sent once when the mode turns on, the refresher is re-sent every `TURNS_BETWEEN_REFRESHERS` user turns, and the exit notice is sent once when the mode turns off.

<CodeGroup exclude="shell:cURL, shell:CLI">
  <CodeGroupItem language="cURL">
    Define the reminders in code.
  </CodeGroupItem>

  <CodeGroupItem language="CLI">
    Define the reminders in code.
  </CodeGroupItem>

  ```python Python
  MODE_ENTER = (
      "Orchestration mode is on: optimize for the most exhaustive, correct answer rather than "
      "the fastest one. Use the Workflow tool on every substantive task, sized to the problem's "
      "natural decomposition rather than the maximum the tool allows. See the Workflow tool's "
      "description for standing consent, granularity guidance, and quality patterns. Work solo "
      "only on conversational or trivial turns."
  )
  MODE_REFRESH = "Orchestration mode is still on. Use the Workflow tool; see its standing consent section."
  MODE_EXIT = (
      "Orchestration mode is off. The Workflow tool's standard opt-in rule applies again."
  )
  ```

  ```typescript TypeScript
  const MODE_ENTER =
    "Orchestration mode is on: optimize for the most exhaustive, correct answer rather than " +
    "the fastest one. Use the Workflow tool on every substantive task, sized to the problem's " +
    "natural decomposition rather than the maximum the tool allows. See the Workflow tool's " +
    "description for standing consent, granularity guidance, and quality patterns. Work solo " +
    "only on conversational or trivial turns.";
  const MODE_REFRESH =
    "Orchestration mode is still on. Use the Workflow tool; see its standing consent section.";
  const MODE_EXIT =
    "Orchestration mode is off. The Workflow tool's standard opt-in rule applies again.";
  ```

  ```csharp C#
  const string modeEnter =
      "Orchestration mode is on: optimize for the most exhaustive, correct answer rather than "
      + "the fastest one. Use the Workflow tool on every substantive task, sized to the problem's "
      + "natural decomposition rather than the maximum the tool allows. See the Workflow tool's "
      + "description for standing consent, granularity guidance, and quality patterns. Work solo "
      + "only on conversational or trivial turns.";
  const string modeRefresh =
      "Orchestration mode is still on. Use the Workflow tool; see its standing consent section.";
  const string modeExit =
      "Orchestration mode is off. The Workflow tool's standard opt-in rule applies again.";
  ```

  ```go Go
  const (
  	modeEnter = "Orchestration mode is on: optimize for the most exhaustive, correct answer rather than " +
  		"the fastest one. Use the Workflow tool on every substantive task, sized to the problem's " +
  		"natural decomposition rather than the maximum the tool allows. See the Workflow tool's " +
  		"description for standing consent, granularity guidance, and quality patterns. Work solo " +
  		"only on conversational or trivial turns."
  	modeRefresh = "Orchestration mode is still on. Use the Workflow tool; see its standing consent section."
  	modeExit    = "Orchestration mode is off. The Workflow tool's standard opt-in rule applies again."
  )
  ```

  ```java Java
  static final String MODE_ENTER = """
      Orchestration mode is on: optimize for the most exhaustive, correct answer rather than \
      the fastest one. Use the Workflow tool on every substantive task, sized to the problem's \
      natural decomposition rather than the maximum the tool allows. See the Workflow tool's \
      description for standing consent, granularity guidance, and quality patterns. Work solo \
      only on conversational or trivial turns.""";
  static final String MODE_REFRESH =
      "Orchestration mode is still on. Use the Workflow tool; see its standing consent section.";
  static final String MODE_EXIT =
      "Orchestration mode is off. The Workflow tool's standard opt-in rule applies again.";
  ```

  ```php PHP
  const MODE_ENTER =
      'Orchestration mode is on: optimize for the most exhaustive, correct answer rather than '
      . 'the fastest one. Use the Workflow tool on every substantive task, sized to the problem\'s '
      . 'natural decomposition rather than the maximum the tool allows. See the Workflow tool\'s '
      . 'description for standing consent, granularity guidance, and quality patterns. Work solo '
      . 'only on conversational or trivial turns.';
  const MODE_REFRESH =
      'Orchestration mode is still on. Use the Workflow tool; see its standing consent section.';
  const MODE_EXIT =
      'Orchestration mode is off. The Workflow tool\'s standard opt-in rule applies again.';
  ```

  ```ruby Ruby
  MODE_ENTER =
    "Orchestration mode is on: optimize for the most exhaustive, correct answer rather than " \
    "the fastest one. Use the Workflow tool on every substantive task, sized to the problem's " \
    "natural decomposition rather than the maximum the tool allows. See the Workflow tool's " \
    "description for standing consent, granularity guidance, and quality patterns. Work solo " \
    "only on conversational or trivial turns."
  MODE_REFRESH =
    "Orchestration mode is still on. Use the Workflow tool; see its standing consent section."
  MODE_EXIT =
    "Orchestration mode is off. The Workflow tool's standard opt-in rule applies again."
  ```

  ```rust Rust
  const MODE_ENTER: &str = "\
      Orchestration mode is on: optimize for the most exhaustive, correct answer rather than \
      the fastest one. Use the Workflow tool on every substantive task, sized to the problem's \
      natural decomposition rather than the maximum the tool allows. See the Workflow tool's \
      description for standing consent, granularity guidance, and quality patterns. Work solo \
      only on conversational or trivial turns.";
  const MODE_REFRESH: &str =
      "Orchestration mode is still on. Use the Workflow tool; see its standing consent section.";
  const MODE_EXIT: &str =
      "Orchestration mode is off. The Workflow tool's standard opt-in rule applies again.";
  ```
</CodeGroup>
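
That schedule can be sketched as a small state machine that is asked once per user turn which reminder, if any, is due. The `ReminderSchedule` class is hypothetical, the reminder strings are shortened, and counting turns from the most recent reminder is an assumption.

```python
TURNS_BETWEEN_REFRESHERS = 10

# Shortened stand-ins for the full reminder text.
MODE_ENTER = "Orchestration mode is on."
MODE_REFRESH = "Orchestration mode is still on."
MODE_EXIT = "Orchestration mode is off."


class ReminderSchedule:
    """Hypothetical helper that picks the reminder due on each user turn."""

    def __init__(self):
        self.announced = False  # True once the model has been told the mode is on.
        self.turns_since_reminder = 0

    def next_reminder(self, mode_on):
        if mode_on and not self.announced:
            self.announced = True
            self.turns_since_reminder = 0
            return MODE_ENTER
        if mode_on:
            # Assumption: the interval is counted from the last reminder sent.
            self.turns_since_reminder += 1
            if self.turns_since_reminder >= TURNS_BETWEEN_REFRESHERS:
                self.turns_since_reminder = 0
                return MODE_REFRESH
            return None
        if self.announced:
            self.announced = False
            return MODE_EXIT
        return None


schedule = ReminderSchedule()
# Eleven turns with the mode on, then two with it off.
sent = [schedule.next_reminder(on) for on in [True] * 11 + [False] * 2]
```

Tracking whether the mode was announced, separately from whether it is on, means the exit notice is sent only if the model was told about the mode in the first place.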

## Grant standing consent in the tool description

The Workflow tool's description carries the real behavioral contract: the opt-in rule, the standing consent that applies while the mode is on, granularity guidance for sizing the fan-out, and the quality patterns the model can reach for (a verification wave, a completeness critic, multiphase sequencing). Subagents also get a `report_findings` tool so their results come back as structured JSON instead of prose. The bash tool is the Anthropic-defined `bash_20250124` tool, and its commands run locally.
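
To illustrate why structured results help, this minimal sketch pulls the `report_findings` input out of a subagent's response content and ranks findings by the schema's `severity` values. It uses plain dictionaries in place of SDK objects. The `extract_report` and `rank_findings` helpers and all sample values are hypothetical.

```python
# Lower rank sorts first; the keys match the severity enum in the tool schema.
SEVERITY_RANK = {"high": 0, "medium": 1, "low": 2, "info": 3}


def extract_report(content):
    """Hypothetical helper: return the report_findings input, or None if absent."""
    for block in content:
        if block["type"] == "tool_use" and block["name"] == "report_findings":
            return block["input"]
    return None


def rank_findings(reports):
    """Hypothetical helper: merge findings from several reports, most severe first."""
    findings = [finding for report in reports for finding in report["findings"]]
    return sorted(findings, key=lambda finding: SEVERITY_RANK[finding["severity"]])


# Hypothetical response content from one subagent.
content = [
    {"type": "text", "text": "Investigation finished."},
    {
        "type": "tool_use",
        "id": "example-id",
        "name": "report_findings",
        "input": {
            "summary": "Two issues found.",
            "findings": [
                {"claim": "Unused import.", "evidence": "linter output", "severity": "low"},
                {"claim": "Unchecked input.", "evidence": "failing test", "severity": "high"},
            ],
        },
    },
]

report = extract_report(content)
ranked = rank_findings([report])
print([finding["severity"] for finding in ranked])  # ['high', 'low']
```

A `None` result means the subagent has not reported yet, so the caller can continue its loop or fall back once the turn limit is reached.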

<CodeGroup exclude="shell:cURL, shell:CLI">
  <CodeGroupItem language="cURL">
    Define the tools in code.
  </CodeGroupItem>

  <CodeGroupItem language="CLI">
    Define the tools in code.
  </CodeGroupItem>

  ```python Python
  WORKFLOW_TOOL = {
      "name": "Workflow",
      "description": (
          "Orchestrate a multiagent workflow: split a large task into independent subtasks "
          "and run them as parallel agents, then collect their results.\n\n"
          "Opt-in: only use this tool when the user explicitly asks for a workflow, or when a "
          "system message confirms that orchestration mode is on.\n\n"
          "Quality patterns: adversarial verification (a second wave of agents checks the first "
          "wave's findings against the source), a completeness critic (one agent hunts for what "
          "the others missed), and multiphase sequencing (understand, design, implement, and "
          "review as separate workflow calls, reading results between phases). A useful default "
          "is hybrid: scout inline first to discover the work-list, then fan out over it.\n\n"
          "Granularity: scope each subtask to a distinct concern, component, or question rather "
          "than per line or per file section. Scale the count to what the user asked for: a "
          "focused review of a module of a few hundred lines rarely needs more than about ten "
          "subtasks; a broad audit of a large codebase can justify more.\n\n"
          "Standing consent: while a system message confirms orchestration mode is on, that "
          "opt-in is standing. Author and run a workflow for every substantive task by default, "
          "and lean toward verifying findings adversarially. Work solo only on conversational "
          "turns or trivial mechanical edits. When a system message says the mode is off, "
          "revert to the opt-in rule above."
      ),
      "input_schema": {
          "type": "object",
          "properties": {
              "subtasks": {
                  "type": "array",
                  "items": {"type": "string"},
                  "description": "Independent subtask prompts to run as parallel agents",
              }
          },
          "required": ["subtasks"],
      },
  }

  BASH_TOOL = {"type": "bash_20250124", "name": "bash"}

  REPORT_TOOL = {
      "name": "report_findings",
      "description": (
          "Report the final findings for your subtask. Call this exactly once, when you are "
          "done investigating; it ends your task."
      ),
      "input_schema": {
          "type": "object",
          "properties": {
              "summary": {
                  "type": "string",
                  "description": "Two or three sentences of synthesis",
              },
              "findings": {
                  "type": "array",
                  "items": {
                      "type": "object",
                      "properties": {
                          "claim": {
                              "type": "string",
                              "description": "The finding, one sentence",
                          },
                          "evidence": {
                              "type": "string",
                              "description": "How it was verified (file, line, or command output)",
                          },
                          "severity": {
                              "type": "string",
                              "enum": ["high", "medium", "low", "info"],
                          },
                      },
                      "required": ["claim", "evidence", "severity"],
                  },
              },
          },
          "required": ["summary", "findings"],
      },
  }
  ```

  ```typescript TypeScript
  const WORKFLOW_TOOL: Anthropic.Tool = {
    name: "Workflow",
    description: [
      "Orchestrate a multiagent workflow: split a large task into independent subtasks " +
        "and run them as parallel agents, then collect their results.",
      "Opt-in: only use this tool when the user explicitly asks for a workflow, or when a " +
        "system message confirms that orchestration mode is on.",
      "Quality patterns: adversarial verification (a second wave of agents checks the first " +
        "wave's findings against the source), a completeness critic (one agent hunts for what " +
        "the others missed), and multiphase sequencing (understand, design, implement, and " +
        "review as separate workflow calls, reading results between phases). A useful default " +
        "is hybrid: scout inline first to discover the work-list, then fan out over it.",
      "Granularity: scope each subtask to a distinct concern, component, or question rather " +
        "than per line or per file section. Scale the count to what the user asked for: a " +
        "focused review of a module of a few hundred lines rarely needs more than about ten " +
        "subtasks; a broad audit of a large codebase can justify more.",
      "Standing consent: while a system message confirms orchestration mode is on, that " +
        "opt-in is standing. Author and run a workflow for every substantive task by default, " +
        "and lean toward verifying findings adversarially. Work solo only on conversational " +
        "turns or trivial mechanical edits. When a system message says the mode is off, " +
        "revert to the opt-in rule above."
    ].join("\n\n"),
    input_schema: {
      type: "object",
      properties: {
        subtasks: {
          type: "array",
          items: { type: "string" },
          description: "Independent subtask prompts to run as parallel agents"
        }
      },
      required: ["subtasks"]
    }
  };

  const BASH_TOOL: Anthropic.ToolBash20250124 = { type: "bash_20250124", name: "bash" };

  const REPORT_TOOL: Anthropic.Tool = {
    name: "report_findings",
    description:
      "Report the final findings for your subtask. Call this exactly once, when you are " +
      "done investigating; it ends your task.",
    input_schema: {
      type: "object",
      properties: {
        summary: { type: "string", description: "Two or three sentences of synthesis" },
        findings: {
          type: "array",
          items: {
            type: "object",
            properties: {
              claim: { type: "string", description: "The finding, one sentence" },
              evidence: {
                type: "string",
                description: "How it was verified (file, line, or command output)"
              },
              severity: { type: "string", enum: ["high", "medium", "low", "info"] }
            },
            required: ["claim", "evidence", "severity"]
          }
        }
      },
      required: ["summary", "findings"]
    }
  };
  ```

  ```csharp C#
  Tool workflowTool = new()
  {
      Name = "Workflow",
      Description = """
          Orchestrate a multiagent workflow: split a large task into independent subtasks and run them as parallel agents, then collect their results.

          Opt-in: only use this tool when the user explicitly asks for a workflow, or when a system message confirms that orchestration mode is on.

          Quality patterns: adversarial verification (a second wave of agents checks the first wave's findings against the source), a completeness critic (one agent hunts for what the others missed), and multiphase sequencing (understand, design, implement, and review as separate workflow calls, reading results between phases). A useful default is hybrid: scout inline first to discover the work-list, then fan out over it.

          Granularity: scope each subtask to a distinct concern, component, or question rather than per line or per file section. Scale the count to what the user asked for: a focused review of a module of a few hundred lines rarely needs more than about ten subtasks; a broad audit of a large codebase can justify more.

          Standing consent: while a system message confirms orchestration mode is on, that opt-in is standing. Author and run a workflow for every substantive task by default, and lean toward verifying findings adversarially. Work solo only on conversational turns or trivial mechanical edits. When a system message says the mode is off, revert to the opt-in rule above.
          """,
      InputSchema = new()
      {
          Properties = new Dictionary<string, JsonElement>
          {
              ["subtasks"] = JsonSerializer.SerializeToElement(new
              {
                  type = "array",
                  items = new { type = "string" },
                  description = "Independent subtask prompts to run as parallel agents",
              }),
          },
          Required = ["subtasks"],
      },
  };

  ToolBash20250124 bashTool = new();

  Tool reportTool = new()
  {
      Name = "report_findings",
      Description =
          "Report the final findings for your subtask. Call this exactly once, when you are "
          + "done investigating; it ends your task.",
      InputSchema = new()
      {
          Properties = new Dictionary<string, JsonElement>
          {
              ["summary"] = JsonSerializer.SerializeToElement(new
              {
                  type = "string",
                  description = "Two or three sentences of synthesis",
              }),
              ["findings"] = JsonSerializer.SerializeToElement(new
              {
                  type = "array",
                  items = new
                  {
                      type = "object",
                      properties = new
                      {
                          claim = new { type = "string", description = "The finding, one sentence" },
                          evidence = new
                          {
                              type = "string",
                              description = "How it was verified (file, line, or command output)",
                          },
                          severity = new { type = "string", @enum = new[] { "high", "medium", "low", "info" } },
                      },
                      required = new[] { "claim", "evidence", "severity" },
                  },
              }),
          },
          Required = ["summary", "findings"],
      },
  };
  ```

  ```go Go
  var workflowTool = anthropic.ToolUnionParam{
  	OfTool: &anthropic.ToolParam{
  		Name: "Workflow",
  		Description: anthropic.String("Orchestrate a multiagent workflow: split a large task into independent subtasks " +
  			"and run them as parallel agents, then collect their results.\n\n" +
  			"Opt-in: only use this tool when the user explicitly asks for a workflow, or when a " +
  			"system message confirms that orchestration mode is on.\n\n" +
  			"Quality patterns: adversarial verification (a second wave of agents checks the first " +
  			"wave's findings against the source), a completeness critic (one agent hunts for what " +
  			"the others missed), and multiphase sequencing (understand, design, implement, and " +
  			"review as separate workflow calls, reading results between phases). A useful default " +
  			"is hybrid: scout inline first to discover the work-list, then fan out over it.\n\n" +
  			"Granularity: scope each subtask to a distinct concern, component, or question rather " +
  			"than per line or per file section. Scale the count to what the user asked for: a " +
  			"focused review of a module of a few hundred lines rarely needs more than about ten " +
  			"subtasks; a broad audit of a large codebase can justify more.\n\n" +
  			"Standing consent: while a system message confirms orchestration mode is on, that " +
  			"opt-in is standing. Author and run a workflow for every substantive task by default, " +
  			"and lean toward verifying findings adversarially. Work solo only on conversational " +
  			"turns or trivial mechanical edits. When a system message says the mode is off, " +
  			"revert to the opt-in rule above."),
  		InputSchema: anthropic.ToolInputSchemaParam{
  			Properties: map[string]any{
  				"subtasks": map[string]any{
  					"type":        "array",
  					"items":       map[string]any{"type": "string"},
  					"description": "Independent subtask prompts to run as parallel agents",
  				},
  			},
  			Required: []string{"subtasks"},
  		},
  	},
  }

  var bashTool = anthropic.ToolUnionParam{
  	OfBashTool20250124: &anthropic.ToolBash20250124Param{},
  }

  var reportTool = anthropic.ToolUnionParam{
  	OfTool: &anthropic.ToolParam{
  		Name: "report_findings",
  		Description: anthropic.String("Report the final findings for your subtask. Call this exactly once, when you are " +
  			"done investigating; it ends your task."),
  		InputSchema: anthropic.ToolInputSchemaParam{
  			Properties: map[string]any{
  				"summary": map[string]any{"type": "string", "description": "Two or three sentences of synthesis"},
  				"findings": map[string]any{
  					"type": "array",
  					"items": map[string]any{
  						"type": "object",
  						"properties": map[string]any{
  							"claim": map[string]any{"type": "string", "description": "The finding, one sentence"},
  							"evidence": map[string]any{
  								"type":        "string",
  								"description": "How it was verified (file, line, or command output)",
  							},
  							"severity": map[string]any{"type": "string", "enum": []string{"high", "medium", "low", "info"}},
  						},
  						"required": []string{"claim", "evidence", "severity"},
  					},
  				},
  			},
  			Required: []string{"summary", "findings"},
  		},
  	},
  }
  ```

  ```java Java
  static final Tool WORKFLOW_TOOL = Tool.builder()
      .name("Workflow")
      .description("""
          Orchestrate a multiagent workflow: split a large task into independent subtasks \
          and run them as parallel agents, then collect their results.

          Opt-in: only use this tool when the user explicitly asks for a workflow, or when a \
          system message confirms that orchestration mode is on.

          Quality patterns: adversarial verification (a second wave of agents checks the first \
          wave's findings against the source), a completeness critic (one agent hunts for what \
          the others missed), and multiphase sequencing (understand, design, implement, and \
          review as separate workflow calls, reading results between phases). A useful default \
          is hybrid: scout inline first to discover the work-list, then fan out over it.

          Granularity: scope each subtask to a distinct concern, component, or question rather \
          than per line or per file section. Scale the count to what the user asked for: a \
          focused review of a module of a few hundred lines rarely needs more than about ten \
          subtasks; a broad audit of a large codebase can justify more.

          Standing consent: while a system message confirms orchestration mode is on, that \
          opt-in is standing. Author and run a workflow for every substantive task by default, \
          and lean toward verifying findings adversarially. Work solo only on conversational \
          turns or trivial mechanical edits. When a system message says the mode is off, \
          revert to the opt-in rule above.""")
      .inputSchema(Tool.InputSchema.builder()
          .properties(Tool.InputSchema.Properties.builder()
              .putAdditionalProperty("subtasks", JsonValue.from(Map.of(
                  "type", "array",
                  "items", Map.of("type", "string"),
                  "description", "Independent subtask prompts to run as parallel agents")))
              .build())
          .putAdditionalProperty("required", JsonValue.from(List.of("subtasks")))
          .build())
      .build();

  static final ToolBash20250124 BASH_TOOL = ToolBash20250124.builder().build();

  static final Tool REPORT_TOOL = Tool.builder()
      .name("report_findings")
      .description("""
          Report the final findings for your subtask. Call this exactly once, when you are \
          done investigating; it ends your task.""")
      .inputSchema(Tool.InputSchema.builder()
          .properties(Tool.InputSchema.Properties.builder()
              .putAdditionalProperty("summary", JsonValue.from(Map.of(
                  "type", "string",
                  "description", "Two or three sentences of synthesis")))
              .putAdditionalProperty("findings", JsonValue.from(Map.of(
                  "type", "array",
                  "items", Map.of(
                      "type", "object",
                      "properties", Map.of(
                          "claim", Map.of(
                              "type", "string",
                              "description", "The finding, one sentence"),
                          "evidence", Map.of(
                              "type", "string",
                              "description", "How it was verified (file, line, or command output)"),
                          "severity", Map.of(
                              "type", "string",
                              "enum", List.of("high", "medium", "low", "info"))),
                      "required", List.of("claim", "evidence", "severity")))))
              .build())
          .putAdditionalProperty("required", JsonValue.from(List.of("summary", "findings")))
          .build())
      .build();
  ```

  ```php PHP
  const WORKFLOW_TOOL = [
      'name' => 'Workflow',
      'description' =>
          'Orchestrate a multiagent workflow: split a large task into independent subtasks '
          . "and run them as parallel agents, then collect their results.\n\n"
          . 'Opt-in: only use this tool when the user explicitly asks for a workflow, or when a '
          . "system message confirms that orchestration mode is on.\n\n"
          . 'Quality patterns: adversarial verification (a second wave of agents checks the first '
          . 'wave\'s findings against the source), a completeness critic (one agent hunts for what '
          . 'the others missed), and multiphase sequencing (understand, design, implement, and '
          . 'review as separate workflow calls, reading results between phases). A useful default '
          . "is hybrid: scout inline first to discover the work-list, then fan out over it.\n\n"
          . 'Granularity: scope each subtask to a distinct concern, component, or question rather '
          . 'than per line or per file section. Scale the count to what the user asked for: a '
          . 'focused review of a module of a few hundred lines rarely needs more than about ten '
          . "subtasks; a broad audit of a large codebase can justify more.\n\n"
          . 'Standing consent: while a system message confirms orchestration mode is on, that '
          . 'opt-in is standing. Author and run a workflow for every substantive task by default, '
          . 'and lean toward verifying findings adversarially. Work solo only on conversational '
          . 'turns or trivial mechanical edits. When a system message says the mode is off, '
          . 'revert to the opt-in rule above.',
      'input_schema' => [
          'type' => 'object',
          'properties' => [
              'subtasks' => [
                  'type' => 'array',
                  'items' => ['type' => 'string'],
                  'description' => 'Independent subtask prompts to run as parallel agents',
              ],
          ],
          'required' => ['subtasks'],
      ],
  ];

  const BASH_TOOL = ['type' => 'bash_20250124', 'name' => 'bash'];

  const REPORT_TOOL = [
      'name' => 'report_findings',
      'description' =>
          'Report the final findings for your subtask. Call this exactly once, when you are '
          . 'done investigating; it ends your task.',
      'input_schema' => [
          'type' => 'object',
          'properties' => [
              'summary' => ['type' => 'string', 'description' => 'Two or three sentences of synthesis'],
              'findings' => [
                  'type' => 'array',
                  'items' => [
                      'type' => 'object',
                      'properties' => [
                          'claim' => ['type' => 'string', 'description' => 'The finding, one sentence'],
                          'evidence' => [
                              'type' => 'string',
                              'description' => 'How it was verified (file, line, or command output)',
                          ],
                          'severity' => ['type' => 'string', 'enum' => ['high', 'medium', 'low', 'info']],
                      ],
                      'required' => ['claim', 'evidence', 'severity'],
                  ],
              ],
          ],
          'required' => ['summary', 'findings'],
      ],
  ];
  ```

  ```ruby Ruby
  WORKFLOW_TOOL = {
    name: "Workflow",
    description:
      "Orchestrate a multiagent workflow: split a large task into independent subtasks " \
      "and run them as parallel agents, then collect their results.\n\n" \
      "Opt-in: only use this tool when the user explicitly asks for a workflow, or when a " \
      "system message confirms that orchestration mode is on.\n\n" \
      "Quality patterns: adversarial verification (a second wave of agents checks the first " \
      "wave's findings against the source), a completeness critic (one agent hunts for what " \
      "the others missed), and multiphase sequencing (understand, design, implement, and " \
      "review as separate workflow calls, reading results between phases). A useful default " \
      "is hybrid: scout inline first to discover the work-list, then fan out over it.\n\n" \
      "Granularity: scope each subtask to a distinct concern, component, or question rather " \
      "than per line or per file section. Scale the count to what the user asked for: a " \
      "focused review of a module of a few hundred lines rarely needs more than about ten " \
      "subtasks; a broad audit of a large codebase can justify more.\n\n" \
      "Standing consent: while a system message confirms orchestration mode is on, that " \
      "opt-in is standing. Author and run a workflow for every substantive task by default, " \
      "and lean toward verifying findings adversarially. Work solo only on conversational " \
      "turns or trivial mechanical edits. When a system message says the mode is off, " \
      "revert to the opt-in rule above.",
    input_schema: {
      type: "object",
      properties: {
        subtasks: {
          type: "array",
          items: {type: "string"},
          description: "Independent subtask prompts to run as parallel agents"
        }
      },
      required: ["subtasks"]
    }
  }.freeze

  BASH_TOOL = {type: "bash_20250124", name: "bash"}.freeze

  REPORT_TOOL = {
    name: "report_findings",
    description:
      "Report the final findings for your subtask. Call this exactly once, when you are " \
      "done investigating; it ends your task.",
    input_schema: {
      type: "object",
      properties: {
        summary: {type: "string", description: "Two or three sentences of synthesis"},
        findings: {
          type: "array",
          items: {
            type: "object",
            properties: {
              claim: {type: "string", description: "The finding, one sentence"},
              evidence: {
                type: "string",
                description: "How it was verified (file, line, or command output)"
              },
              severity: {type: "string", enum: ["high", "medium", "low", "info"]}
            },
            required: ["claim", "evidence", "severity"]
          }
        }
      },
      required: ["summary", "findings"]
    }
  }.freeze
  ```

  ```rust Rust
  const WORKFLOW_DESCRIPTION: &str = "\
  Orchestrate a multiagent workflow: split a large task into independent subtasks \
  and run them as parallel agents, then collect their results.

  Opt-in: only use this tool when the user explicitly asks for a workflow, or when a \
  system message confirms that orchestration mode is on.

  Quality patterns: adversarial verification (a second wave of agents checks the first \
  wave's findings against the source), a completeness critic (one agent hunts for what \
  the others missed), and multiphase sequencing (understand, design, implement, and \
  review as separate workflow calls, reading results between phases). A useful default \
  is hybrid: scout inline first to discover the work-list, then fan out over it.

  Granularity: scope each subtask to a distinct concern, component, or question rather \
  than per line or per file section. Scale the count to what the user asked for: a \
  focused review of a module of a few hundred lines rarely needs more than about ten \
  subtasks; a broad audit of a large codebase can justify more.

  Standing consent: while a system message confirms orchestration mode is on, that \
  opt-in is standing. Author and run a workflow for every substantive task by default, \
  and lean toward verifying findings adversarially. Work solo only on conversational \
  turns or trivial mechanical edits. When a system message says the mode is off, \
  revert to the opt-in rule above.";

  #[derive(JsonSchema)]
  struct Workflow {
      /// Independent subtask prompts to run as parallel agents
      subtasks: Vec<String>,
  }

  fn workflow_tool() -> Tool {
      Tool::for_type::<Workflow>("Workflow").description(WORKFLOW_DESCRIPTION)
  }

  #[derive(JsonSchema)]
  struct Report {
      /// Two or three sentences of synthesis
      summary: String,
      findings: Vec<Finding>,
  }

  #[derive(JsonSchema)]
  struct Finding {
      /// The finding, one sentence
      claim: String,
      /// How it was verified (file, line, or command output)
      evidence: String,
      severity: Severity,
  }

  #[derive(JsonSchema)]
  #[schemars(rename_all = "lowercase")]
  enum Severity {
      High,
      Medium,
      Low,
      Info,
  }

  fn report_tool() -> Tool {
      Tool::for_type::<Report>("report_findings").description(
          "Report the final findings for your subtask. Call this exactly once, when you are \
           done investigating; it ends your task.",
      )
  }
  ```
</CodeGroup>
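
The schemas above describe the input the model is asked to send, and it is still worth checking that input before acting on it. The following is a minimal sketch of such checks for the `Workflow` and `report_findings` tools. The helper names `parse_subtasks` and `report_errors` are hypothetical.

```python
# Hypothetical helpers for illustration; they are not part of the SDK.
MAX_TOTAL_SUBTASKS = 200  # Matches the setup constant.
SEVERITIES = ("high", "medium", "low", "info")  # Mirrors the enum in the schema.


def parse_subtasks(tool_input: object) -> list[str]:
    """Return the non-empty subtask prompts from a Workflow call, up to the cap."""
    raw = tool_input.get("subtasks") if isinstance(tool_input, dict) else None
    if not isinstance(raw, list):
        return []
    prompts = [item.strip() for item in raw if isinstance(item, str) and item.strip()]
    return prompts[:MAX_TOTAL_SUBTASKS]


def report_errors(tool_input: object) -> list[str]:
    """List the ways a report_findings call departs from the schema (empty if none)."""
    if not isinstance(tool_input, dict):
        return ["input must be an object"]
    errors = []
    if not isinstance(tool_input.get("summary"), str):
        errors.append("summary must be a string")
    findings = tool_input.get("findings")
    if not isinstance(findings, list):
        return errors + ["findings must be an array"]
    for index, finding in enumerate(findings):
        if not isinstance(finding, dict):
            errors.append(f"findings[{index}] must be an object")
            continue
        for field in ("claim", "evidence"):
            if not isinstance(finding.get(field), str):
                errors.append(f"findings[{index}].{field} must be a string")
        if finding.get("severity") not in SEVERITIES:
            errors.append(f"findings[{index}].severity must be one of {', '.join(SEVERITIES)}")
    return errors


if __name__ == "__main__":
    # The blank string and the non-string entry are dropped.
    print(parse_subtasks({"subtasks": ["Review error handling", "  ", 7]}))
    # The finding is missing both evidence and severity.
    print(report_errors({"summary": "One issue.", "findings": [{"claim": "Unchecked input"}]}))
```

Returning a list of problems rather than raising an exception makes it easy to send them back as an error tool result, so the model can correct the call and retry.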

## Run the bash tool locally

The bash handler runs the requested command with a timeout, captures stdout and stderr together, and truncates the result so a runaway command can’t flood the context window. Commands run in the directory you launch the example from, so to point it at a project, start it there. When `DOC_TEST_MODE` is set, bash instead runs in a small throwaway fixture directory that is removed on exit.

There is no sandbox here: the command runs with the permissions of the process that launched the example. The handler removes `ANTHROPIC_API_KEY` and `ANTHROPIC_AUTH_TOKEN` from the command’s environment, but the command can still read and write any file that process can.

For clarity, this example starts a fresh shell for each call rather than maintaining the persistent session that the `bash_20250124` contract describes. A production agent should back the tool with a long-lived shell so that the working directory, environment variables, and the `restart` action behave as documented.
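
One way to build such a long-lived shell is to keep a single `bash` process open, write each command to its stdin, and read output until a unique end marker appears. The following is a minimal sketch, assuming a POSIX system with `bash` on the `PATH`. The `PersistentShell` class, the marker technique, and the 30-second default timeout are illustrative choices, not part of the SDK or of the example file.

```python
import os
import re
import select
import shlex
import signal
import subprocess
import time
import uuid

HIDDEN_VARS = ("ANTHROPIC_API_KEY", "ANTHROPIC_AUTH_TOKEN")


class PersistentShell:
    """Hypothetical long-lived bash session. No sandbox: example code only."""

    def __init__(self, cwd: str, timeout: float = 30.0):  # The default timeout is an assumption.
        self.cwd = cwd
        self.timeout = timeout
        self._start()

    def _start(self) -> None:
        env = {key: value for key, value in os.environ.items() if key not in HIDDEN_VARS}
        self.proc = subprocess.Popen(
            ["bash", "--norc"],
            cwd=self.cwd,
            env=env,
            stdin=subprocess.PIPE,
            stdout=subprocess.PIPE,
            stderr=subprocess.STDOUT,
            start_new_session=True,  # Own process group, so close() can end child processes too.
        )

    def close(self) -> None:
        try:
            os.killpg(self.proc.pid, signal.SIGKILL)
        except (ProcessLookupError, PermissionError):
            pass  # The group has already exited.
        self.proc.wait()
        self.proc.stdin.close()
        self.proc.stdout.close()

    def restart(self) -> None:
        """Discard the session's directory and variables and start a new shell."""
        self.close()
        self._start()

    def run(self, command: str) -> tuple[str, bool]:
        """Run a command in the session and return (output, is_error)."""
        marker = uuid.uuid4().hex
        # eval runs in the current shell, so cd and export persist. Redirecting stdin
        # stops the command from consuming the marker line that follows it.
        script = f"eval {shlex.quote(command)} < /dev/null\nprintf '\\n{marker} %d\\n' $?\n"
        self.proc.stdin.write(script.encode())
        self.proc.stdin.flush()

        done = re.compile(rb"\n" + marker.encode() + rb" (\d+)\n")
        fd = self.proc.stdout.fileno()
        deadline = time.monotonic() + self.timeout
        buffer = b""
        while (match := done.search(buffer)) is None:
            remaining = deadline - time.monotonic()
            if remaining <= 0 or not select.select([fd], [], [], remaining)[0]:
                self.restart()
                return f"command timed out after {self.timeout}s; shell restarted", True
            chunk = os.read(fd, 65536)
            if not chunk:  # End of output: the command exited the shell itself.
                self.restart()
                return "the shell exited; shell restarted", True
            buffer += chunk

        output = buffer[: match.start()].decode(errors="replace").strip() or "(no output)"
        exit_code = int(match.group(1))
        if exit_code != 0:
            output = f"(exit code {exit_code})\n{output}"
        return output, exit_code != 0


if __name__ == "__main__":
    shell = PersistentShell(os.getcwd())
    try:
        shell.run("export DEMO_GREETING=hello")
        print(shell.run("echo $DEMO_GREETING"))  # The variable survives between calls.
        shell.restart()
        print(shell.run("echo ${DEMO_GREETING:-unset}"))  # The restart cleared it.
    finally:
        shell.close()
```

The sketch leaves out output truncation, which a real handler still needs. Because subagents run in parallel, each one would likely need its own session; sharing a single shell would interleave their commands and state.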

<CodeGroup exclude="shell:cURL, shell:CLI">
  <CodeGroupItem language="cURL">
    Run the requested command in code.
  </CodeGroupItem>

  <CodeGroupItem language="CLI">
    Run the requested command in code.
  </CodeGroupItem>

  ```python Python
  # Run bash where the example was launched. In DOC_TEST_MODE the docs harness
  # points it at a throwaway fixture directory instead, removed on exit.
  if DOC_TEST_MODE:
      WORK_DIR = tempfile.mkdtemp(prefix="orchestration-")
      atexit.register(shutil.rmtree, WORK_DIR, ignore_errors=True)
      with open(os.path.join(WORK_DIR, "sample.py"), "w") as fixture:
          fixture.write(
              "def fib(n):\n"
              "    return n if n < 2 else fib(n - 1) + fib(n - 2)\n\n"
              "print(fib(10))\n"
          )
  else:
      WORK_DIR = os.getcwd()


  def run_bash(command: str) -> tuple[str, bool]:
      """Run a shell command and return (output, is_error). No sandbox: example code only."""
      print(f"[bash] {command}", file=sys.stderr)
      # Unset the API credentials and skip ~/.bashrc, which could export them again.
      without_keys = ["env", "-u", "ANTHROPIC_API_KEY", "-u", "ANTHROPIC_AUTH_TOKEN"]
      try:
          proc = subprocess.run(
              [*without_keys, "bash", "--norc", "-c", command],
              cwd=WORK_DIR,
              stdin=subprocess.DEVNULL,  # Keep commands from reading the terminal's input.
              capture_output=True,
              text=True,
              errors="replace",
              timeout=BASH_TIMEOUT_SECONDS,
          )
      except subprocess.TimeoutExpired:
          return f"command timed out after {BASH_TIMEOUT_SECONDS}s", True
      output = (proc.stdout + proc.stderr).strip() or "(no output)"
      if len(output) > TOOL_RESULT_MAX_CHARS:
          output = (
              output[:TOOL_RESULT_MAX_CHARS]
              + f"\n(truncated at {TOOL_RESULT_MAX_CHARS} chars)"
          )
      if proc.returncode != 0:
          output = f"(exit code {proc.returncode})\n{output}"
      return output, proc.returncode != 0


  def handle_bash_block(block) -> tuple[str, bool]:
      """Run one bash tool call requested by the model."""
      if block.input.get("restart") is True:
          return "Shell restarted.", False
      command = block.input.get("command")
      if not isinstance(command, str) or not command:
          return "bash error: no command was provided.", True
      return run_bash(command)
  ```

  ```typescript TypeScript
  type ToolOutcome = { output: string; isError: boolean };

  // Run bash where the example was launched. In DOC_TEST_MODE the docs harness
  // points it at a throwaway fixture directory instead, removed when the program ends.
  await using fixtureDir = DOC_TEST_MODE
    ? await mkdtempDisposable(join(tmpdir(), "orchestration-"))
    : null;
  const WORK_DIR = fixtureDir?.path ?? process.cwd();
  if (fixtureDir) {
    await writeFile(
      join(WORK_DIR, "sample.py"),
      `def fib(n):
      return n if n < 2 else fib(n - 1) + fib(n - 2)

  print(fib(10))
  `
    );
  }

  // Run a shell command and return its output. No sandbox: example code only.
  function runBash(command: string): Promise<ToolOutcome> {
    console.error(`[bash] ${command}`);
    // Unset the API credentials and skip ~/.bashrc, which could export them again.
    const withoutKeys = ["-u", "ANTHROPIC_API_KEY", "-u", "ANTHROPIC_AUTH_TOKEN"];
    const args = [...withoutKeys, "bash", "--norc", "-c", command];
    const options = {
      cwd: WORK_DIR,
      timeout: BASH_TIMEOUT_SECONDS * 1000,
      maxBuffer: 16 * 1024 * 1024
    };
    return new Promise((resolve) => {
      execFile("env", args, options, (error, stdout, stderr) => {
        if (error?.killed) {
          resolve({ output: `command timed out after ${BASH_TIMEOUT_SECONDS}s`, isError: true });
          return;
        }
        const exitCode = error === null ? 0 : typeof error.code === "number" ? error.code : 1;
        let output = (stdout + stderr).trim() || "(no output)";
        const codePoints = [...output];
        if (codePoints.length > TOOL_RESULT_MAX_CHARS) {
          const kept = codePoints.slice(0, TOOL_RESULT_MAX_CHARS).join("");
          output = `${kept}\n(truncated at ${TOOL_RESULT_MAX_CHARS} chars)`;
        }
        if (exitCode !== 0) {
          output = `(exit code ${exitCode})\n${output}`;
        }
        resolve({ output, isError: exitCode !== 0 });
      });
    });
  }

  async function handleBashBlock(block: Anthropic.ToolUseBlock): Promise<ToolOutcome> {
    const { command, restart } = block.input as { command?: string; restart?: boolean };
    if (restart === true) {
      return { output: "Shell restarted.", isError: false };
    }
    if (!command) {
      return { output: "bash error: no command was provided.", isError: true };
    }
    return runBash(command);
  }
  ```

  ```csharp C#
  // Run bash where the example was launched. In DOC_TEST_MODE the docs harness
  // points it at a throwaway fixture directory instead, removed on exit.
  var workDir = Environment.CurrentDirectory;
  if (docTestMode)
  {
      workDir = Directory.CreateTempSubdirectory("orchestration-").FullName;
      await File.WriteAllTextAsync(Path.Combine(workDir, "sample.py"), """
          def fib(n):
              return n if n < 2 else fib(n - 1) + fib(n - 2)

          print(fib(10))

          """);
      var fixtureDir = workDir;
      AppDomain.CurrentDomain.ProcessExit += (_, _) =>
      {
          try { Directory.Delete(fixtureDir, recursive: true); }
          catch { /* Best-effort cleanup; the OS tmp sweeper handles leftovers. */ }
      };
  }

  // Run a shell command and return its output plus an error flag. No sandbox: example code only.
  async Task<(string Output, bool IsError)> RunBash(string command)
  {
      Console.Error.WriteLine($"[bash] {command}");
      // Unset the API credentials and skip ~/.bashrc, which could export them again.
      using var process = Process.Start(new ProcessStartInfo("/usr/bin/env")
      {
          ArgumentList = { "-u", "ANTHROPIC_API_KEY", "-u", "ANTHROPIC_AUTH_TOKEN", "bash", "--norc", "-c", command },
          WorkingDirectory = workDir,
          RedirectStandardOutput = true,
          RedirectStandardError = true,
      });
      if (process is null)
      {
          return ("bash error: the shell process failed to start.", true);
      }
      var stdoutTask = process.StandardOutput.ReadToEndAsync();
      var stderrTask = process.StandardError.ReadToEndAsync();
      using var timeout = new CancellationTokenSource(TimeSpan.FromSeconds(bashTimeoutSeconds));
      try
      {
          await process.WaitForExitAsync(timeout.Token);
      }
      catch (OperationCanceledException)
      {
          process.Kill(entireProcessTree: true);
          // Let the reader tasks finish before the process is disposed.
          try
          {
              await Task.WhenAll(stdoutTask, stderrTask);
          }
          catch
          {
              // The output is discarded on timeout, so reader failures are ignored too.
          }
          return ($"command timed out after {bashTimeoutSeconds}s", true);
      }
      var output = (await stdoutTask + await stderrTask).Trim();
      if (output.Length == 0)
      {
          output = "(no output)";
      }
      if (output.Length > toolResultMaxChars)
      {
          output = output[..toolResultMaxChars] + $"\n(truncated at {toolResultMaxChars} chars)";
      }
      if (process.ExitCode != 0)
      {
          output = $"(exit code {process.ExitCode})\n{output}";
      }
      return (output, process.ExitCode != 0);
  }

  // Run one bash tool call requested by the model.
  async Task<(string Output, bool IsError)> HandleBashBlock(ToolUseBlock block)
  {
      if (block.Input.GetValueOrDefault("restart").ValueKind is JsonValueKind.True)
      {
          return ("Shell restarted.", false);
      }
      return block.Input.GetValueOrDefault("command") is { ValueKind: JsonValueKind.String } command
          && command.GetString() is { Length: > 0 } commandText
          ? await RunBash(commandText)
          : ("bash error: no command was provided.", true);
  }
  ```

  ```go Go
  // Run bash where the example was launched. In DOC_TEST_MODE the docs harness
  // points it at a throwaway fixture directory instead, removed on exit.
  var workDir = func() string {
  	if !docTestMode {
  		dir, err := os.Getwd()
  		if err != nil {
  			log.Fatal(err)
  		}
  		return dir
  	}
  	dir, err := os.MkdirTemp("", "orchestration-")
  	if err != nil {
  		log.Fatal(err)
  	}
  	const fixture = `def fib(n):
      return n if n < 2 else fib(n - 1) + fib(n - 2)

  print(fib(10))
  `
  	if err := os.WriteFile(filepath.Join(dir, "sample.py"), []byte(fixture), 0o644); err != nil {
  		log.Fatal(err)
  	}
  	return dir
  }()

  // runBash runs a shell command and returns its output plus an error flag.
  // No sandbox: example code only.
  func runBash(ctx context.Context, command string) (string, bool) {
  	fmt.Fprintf(os.Stderr, "[bash] %s\n", command)
  	ctx, cancel := context.WithTimeout(ctx, bashTimeoutSeconds*time.Second)
  	defer cancel()
  	// Unset the API credentials and skip ~/.bashrc, which could export them again.
  	cmd := exec.CommandContext(ctx, "env", "-u", "ANTHROPIC_API_KEY", "-u", "ANTHROPIC_AUTH_TOKEN",
  		"bash", "--norc", "-c", command)
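  	cmd.Dir = workDir
  	// Stop waiting for output shortly after bash ends, so a child process that still
  	// holds the pipe open cannot block past the timeout.
  	cmd.WaitDelay = 2 * time.Second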
  	combined, err := cmd.CombinedOutput()
  	if errors.Is(ctx.Err(), context.DeadlineExceeded) {
  		return fmt.Sprintf("command timed out after %ds", bashTimeoutSeconds), true
  	}
  	output := strings.TrimSpace(string(combined))
  	if output == "" {
  		output = "(no output)"
  	}
  	if runes := []rune(output); len(runes) > toolResultMaxChars {
  		output = string(runes[:toolResultMaxChars]) + fmt.Sprintf("\n(truncated at %d chars)", toolResultMaxChars)
  	}
  	if err == nil {
  		return output, false
  	}
  	if exitErr, ok := errors.AsType[*exec.ExitError](err); ok {
  		return fmt.Sprintf("(exit code %d)\n%s", exitErr.ExitCode(), output), true
  	}
  	return fmt.Sprintf("(%s)\n%s", err, output), true
  }

  // handleBashBlock runs one bash tool call requested by the model.
  func handleBashBlock(ctx context.Context, block anthropic.ToolUseBlock) (string, bool) {
  	var input struct {
  		Command string `json:"command"`
  		Restart bool   `json:"restart"`
  	}
  	if err := json.Unmarshal(block.Input, &input); err != nil {
  		return fmt.Sprintf("bash error: could not parse input: %s", err), true
  	}
  	if input.Restart {
  		return "Shell restarted.", false
  	}
  	if input.Command == "" {
  		return "bash error: no command was provided.", true
  	}
  	return runBash(ctx, input.Command)
  }
  ```

  ```java Java
  record ToolOutput(String output, boolean isError) {}

  // Run bash where the example was launched. In DOC_TEST_MODE the docs harness
  // points it at a throwaway fixture directory instead, removed on exit.
  static final Path WORK_DIR = createWorkDir();

  static Path createWorkDir() {
      if (!DOC_TEST_MODE) {
          return Path.of(System.getProperty("user.dir"));
      }
      try {
          var dir = Files.createTempDirectory("orchestration-");
          Files.writeString(dir.resolve("sample.py"), """
              def fib(n):
                  return n if n < 2 else fib(n - 1) + fib(n - 2)

              print(fib(10))
              """);
          Runtime.getRuntime().addShutdownHook(new Thread(() -> {
              // Best-effort cleanup; the OS tmp sweeper handles leftovers.
              try (var paths = Files.walk(dir)) {
                  paths.sorted(Comparator.reverseOrder()).forEach(path -> {
                      try { Files.deleteIfExists(path); } catch (IOException _) {}
                  });
              } catch (IOException _) {}
          }));
          return dir;
      } catch (IOException error) {
          throw new UncheckedIOException(error);
      }
  }

  // Run a shell command and return its output plus an error flag. No sandbox: example code only.
  ToolOutput runBash(String command) throws InterruptedException {
      System.err.println("[bash] " + command);
      Process process;
      try {
          // Unset the API credentials and skip ~/.bashrc, which could export them again.
          process = new ProcessBuilder("env", "-u", "ANTHROPIC_API_KEY", "-u", "ANTHROPIC_AUTH_TOKEN",
                  "bash", "--norc", "-c", command)
              .directory(WORK_DIR.toFile())
              .redirectErrorStream(true)
              .start();
      } catch (IOException error) {
          return new ToolOutput("(" + error + ")", true);
      }
      // Drain stdout on another thread so a filled pipe cannot stall the timeout wait that follows.
      CompletableFuture<String> outputReader = CompletableFuture.supplyAsync(() -> {
          try (var stdout = process.getInputStream()) {
              return new String(stdout.readAllBytes(), StandardCharsets.UTF_8);
          } catch (IOException _) {
              return "";
          }
      });
      if (!process.waitFor(BASH_TIMEOUT_SECONDS, TimeUnit.SECONDS)) {
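          // End child processes first so they are not left running after bash is killed.
          process.descendants().forEach(ProcessHandle::destroyForcibly);
          process.destroyForcibly();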
          outputReader.cancel(true);
          return new ToolOutput("command timed out after " + BASH_TIMEOUT_SECONDS + "s", true);
      }
      String output = outputReader.join().strip();
      if (output.isEmpty()) {
          output = "(no output)";
      } else if (output.length() > TOOL_RESULT_MAX_CHARS) {
          output = output.substring(0, TOOL_RESULT_MAX_CHARS)
              + "\n(truncated at " + TOOL_RESULT_MAX_CHARS + " chars)";
      }
      int exitCode = process.exitValue();
      return exitCode == 0
          ? new ToolOutput(output, false)
          : new ToolOutput("(exit code " + exitCode + ")\n" + output, true);
  }

  // A tool call's input fields, or an empty map if the model sent something other than an object.
  Map<String, JsonValue> toolInput(ToolUseBlock toolUse) {
      return toolUse._input() instanceof JsonObject object ? object.values() : Map.of();
  }

  // Run one bash tool call requested by the model.
  ToolOutput handleBashBlock(ToolUseBlock toolUse) throws InterruptedException {
      Map<String, JsonValue> input = toolInput(toolUse);
      if (input.get("restart") instanceof JsonBoolean restart && restart.value()) {
          return new ToolOutput("Shell restarted.", false);
      }
      String command = input.get("command") instanceof JsonString text ? text.value() : "";
      if (command.isEmpty()) {
          return new ToolOutput("bash error: no command was provided.", true);
      }
      return runBash(command);
  }
  ```

  ```php PHP
  // Run bash where the example was launched. In DOC_TEST_MODE the docs harness
  // points it at a throwaway fixture directory instead, removed on exit.
  if (DOC_TEST_MODE) {
      $workDir = sys_get_temp_dir() . '/orchestration-' . bin2hex(random_bytes(8));
      if (!mkdir($workDir, 0700)) {
          throw new \RuntimeException("could not create working directory {$workDir}");
      }
      file_put_contents(
          $workDir . '/sample.py',
          "def fib(n):\n"
          . "    return n if n < 2 else fib(n - 1) + fib(n - 2)\n\n"
          . "print(fib(10))\n",
      );
      register_shutdown_function(function () use ($workDir): void {
          // Best-effort cleanup: subdirectories and dotfiles are left for the OS tmp sweeper.
          foreach (glob($workDir . '/*') ?: [] as $entry) {
              @unlink($entry);
          }
          @rmdir($workDir);
      });
  } else {
      $workDir = getcwd() ?: '.';
  }
  define('WORK_DIR', $workDir);

  /**
   * Run a shell command and return [output, isError]. The coreutils timeout command
   * enforces the time limit. No sandbox: example code only.
   */
  function runBash(string $command): array
  {
      fwrite(STDERR, "[bash] {$command}\n");
      // Requires GNU coreutils 'timeout'. On macOS, run brew install coreutils; if the command
      // is on your PATH only as gtimeout, use that name instead.
      // Unset the API credentials and skip ~/.bashrc, which could export them again.
      exec(
          'cd ' . escapeshellarg(WORK_DIR) . ' && timeout ' . BASH_TIMEOUT_SECONDS
              . ' env -u ANTHROPIC_API_KEY -u ANTHROPIC_AUTH_TOKEN'
              . ' bash --norc -c ' . escapeshellarg($command) . ' 2>&1',
          $outputLines,
          $exitCode,
      );
      // timeout exits with status 124 when the time limit is reached.
      if ($exitCode === 124) {
          return ['command timed out after ' . BASH_TIMEOUT_SECONDS . 's', true];
      }
      $output = trim(implode("\n", $outputLines));
      if ($output === '') {
          $output = '(no output)';
      }
      if (mb_strlen($output) > TOOL_RESULT_MAX_CHARS) {
          $output = mb_substr($output, 0, TOOL_RESULT_MAX_CHARS)
              . "\n(truncated at " . TOOL_RESULT_MAX_CHARS . ' chars)';
      }
      if ($exitCode !== 0) {
          $output = "(exit code {$exitCode})\n{$output}";
      }
      return [$output, $exitCode !== 0];
  }

  /** Run one bash tool call requested by the model. */
  function handleBashBlock(ToolUseBlock $block): array
  {
      if (($block->input['restart'] ?? null) === true) {
          return ['Shell restarted.', false];
      }
      $command = $block->input['command'] ?? '';
      if (!is_string($command) || $command === '') {
          return ['bash error: no command was provided.', true];
      }
      return runBash($command);
  }
  ```

  ```ruby Ruby
  # Run bash where the example was launched. In DOC_TEST_MODE the docs harness
  # points it at a throwaway fixture directory instead, removed on exit.
  WORK_DIR =
    if DOC_TEST_MODE
      Dir.mktmpdir("orchestration-").tap do |dir|
        File.write(File.join(dir, "sample.py"), <<~PYTHON)
          def fib(n):
              return n if n < 2 else fib(n - 1) + fib(n - 2)

          print(fib(10))
        PYTHON
        at_exit { FileUtils.remove_entry(dir, true) }
      end
    else
      Dir.pwd
    end

  # Tool input arrives as a Hash or as a raw JSON string from the streaming
  # accumulator; normalize either shape to a string-keyed Hash.
  def parse_tool_input(raw)
    return raw.transform_keys(&:to_s) if raw.is_a?(Hash)
    parsed = JSON.parse(raw.to_s) rescue nil
    parsed.is_a?(Hash) ? parsed : {}
  end

  # Run a shell command and return [output, is_error]. No sandbox: example code only.
  def run_bash(command)
    warn "[bash] #{command}"
    begin
      # Unset the API credentials and skip ~/.bashrc, which could export them again.
      stdin, stdout_and_stderr, wait_thr = Open3.popen2e(
        "env", "-u", "ANTHROPIC_API_KEY", "-u", "ANTHROPIC_AUTH_TOKEN",
        "bash", "--norc", "-c", command, pgroup: true, chdir: WORK_DIR
      )
      stdin.close
      reader = Thread.new { stdout_and_stderr.read.scrub }
      # Enforce the time limit with a monotonic-clock deadline so a timed-out command is
      # ended rather than left running in the background.
      deadline = Process.clock_gettime(Process::CLOCK_MONOTONIC) + BASH_TIMEOUT_SECONDS
      until wait_thr.join(0.1)
        next if Process.clock_gettime(Process::CLOCK_MONOTONIC) < deadline

        begin
          # The leading "-" sends the signal to the whole process group, not just bash.
          Process.kill("-TERM", wait_thr.pid)
        rescue Errno::ESRCH
        end
        unless wait_thr.join(2)
          begin
            Process.kill("-KILL", wait_thr.pid)
          rescue Errno::ESRCH
          end
        end
        wait_thr.join(5)
        reader.join(1) || reader.kill
        stdout_and_stderr.close rescue nil
        return ["command timed out after #{BASH_TIMEOUT_SECONDS}s", true]
      end
      status = wait_thr.value
      output = reader.value.strip
      stdout_and_stderr.close
      output = "(no output)" if output.empty?
      if output.length > TOOL_RESULT_MAX_CHARS
        output = "#{output[0, TOOL_RESULT_MAX_CHARS]}\n(truncated at #{TOOL_RESULT_MAX_CHARS} chars)"
      end
      output = "(exit code #{status.exitstatus})\n#{output}" unless status.success?
      [output, !status.success?]
    rescue Errno::ENOENT => e
      return ["bash error: #{e.message}", true]
    end
  end

  # Run one bash tool call requested by the model.
  def handle_bash_block(block)
    input = parse_tool_input(block.input)
    return ["Shell restarted.", false] if input["restart"] == true

    command = input["command"]
    return ["bash error: no command was provided.", true] unless command.is_a?(String) && !command.empty?

    run_bash(command)
  end

  # Convert response content to request-shaped params. The streaming accumulator
  # returns tool_use input as a raw JSON string and includes response-only fields,
  # so reshape each block to the request schema before echoing it back.
  def assistant_content_param(content)
    content.map do |block|
      case block
      when Anthropic::Models::ToolUseBlock
        input = parse_tool_input(block.input)
        {type: "tool_use", id: block.id, name: block.name, input: input}
      when Anthropic::Models::TextBlock
        {type: "text", text: block.text}
      when Anthropic::Models::ThinkingBlock
        {type: "thinking", thinking: block.thinking, signature: block.signature}
      when Anthropic::Models::RedactedThinkingBlock then {type: "redacted_thinking", data: block.data}
      else
        block.to_h
      end
    end
  end
  ```

  ```rust Rust
  /// Bash runs where the example was launched. In DOC_TEST_MODE, the docs harness
  /// points it at a throwaway fixture directory instead, removed on exit.
  fn enter_fixture_dir() -> io::Result<TempDir> {
      let dir = TempDir::new()?;
      let sample = "\
  def fib(n):
      return n if n < 2 else fib(n - 1) + fib(n - 2)

  print(fib(10))
  ";
      fs::write(dir.path().join("sample.py"), sample)?;
      env::set_current_dir(&dir)?;
      Ok(dir)
  }

  /// Runs a shell command and returns its output. No sandbox: example code only.
  async fn run_bash(command: &str) -> anyhow::Result<String> {
      eprintln!("[bash] {command}");
      // Unset the API credentials and skip ~/.bashrc, which could export them again.
      let process = Command::new("bash")
          .args(["--norc", "-c", command])
          .env_remove("ANTHROPIC_API_KEY")
          .env_remove("ANTHROPIC_AUTH_TOKEN")
          .stdin(Stdio::null())
          // A timeout drops this future, which kills bash itself but not processes it spawned.
          .kill_on_drop(true)
          .output();
      let finished = match timeout(BASH_TIMEOUT, process).await {
          Ok(finished) => finished?,
          Err(_) => bail!("command timed out after {BASH_TIMEOUT:?}"),
      };

      let bytes = [finished.stdout, finished.stderr].concat();
      let mut output = String::from_utf8_lossy(&bytes).trim().to_owned();
      if output.is_empty() {
          output.push_str("(no output)");
      }
      if let Some((end, _)) = output.char_indices().nth(TOOL_RESULT_MAX_CHARS) {
          output.truncate(end);
          output += &format!("\n(truncated at {TOOL_RESULT_MAX_CHARS} chars)");
      }
      ensure!(finished.status.success(), "({})\n{output}", finished.status);
      Ok(output)
  }

  #[derive(Default, serde::Deserialize)]
  #[serde(default)]
  struct BashInput {
      command: String,
      restart: bool,
  }

  /// Runs one bash tool call requested by the model.
  async fn handle_bash_block(call: &ToolUseBlock) -> ToolResultBlockParam {
      let BashInput { command, restart } = match call.parse_input() {
          Ok(input) => input,
          Err(error) => return call.error_result(format!("bash error: {error}")),
      };
      if restart {
          return call.result("Shell restarted.");
      }
      if command.is_empty() {
          return call.error_result("bash error: no command was provided.");
      }
      match run_bash(&command).await {
          Ok(output) => call.result(output),
          Err(error) => call.error_result(error.to_string()),
      }
  }
  ```
</CodeGroup>
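
The PHP and Ruby handlers above shape command output in the same order before returning it to the model: trim it, substitute a placeholder if it is empty, truncate it, then prefix a failure notice. The following minimal sketch isolates that step so you can check it without running a shell. The `shape_result` name and the small `limit` values are hypothetical; the full example uses `TOOL_RESULT_MAX_CHARS`.

```python
def shape_result(raw: str, exit_code: int, limit: int) -> tuple[str, bool]:
    """Hypothetical helper: turn raw command output into (content, is_error)."""
    # Substitute a placeholder so the tool result is never an empty string.
    output = raw.strip() or "(no output)"
    # Truncate long output and tell the model that it was cut.
    if len(output) > limit:
        output = f"{output[:limit]}\n(truncated at {limit} chars)"
    # Add the exit code after truncating so it does not count against the limit.
    if exit_code != 0:
        output = f"(exit code {exit_code})\n{output}"
    return output, exit_code != 0


# The limit of 20 is an assumed value, kept small for illustration.
print(shape_result("55\n", 0, limit=20))  # ('55', False)
print(shape_result("", 1, limit=20))  # ('(exit code 1)\n(no output)', True)
```

Returning the failure as content with an error flag, rather than raising, lets the model read the output and decide what to try next.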

## Run one subagent

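Each workflow subtask runs as its own small agent loop, with the bash tool and a `report_findings` tool, at the same effort level as the main loop. The loop ends when the subagent calls `report_findings`, stops for any reason other than `tool_use` or `pause_turn`, or reaches the turn limit. A per-request timeout bounds each API call, so a dropped connection fails one subagent instead of stalling the whole run.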
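
The subagent function lets request errors propagate, so containing a timeout to one subtask is up to the caller. Here is a minimal sketch of that pattern, assuming a thread pool for the fan-out. The names `run_isolated`, `fan_out`, and `fake_subagent` are hypothetical, and the built-in `TimeoutError` stands in for whichever exception your SDK raises on a timeout.

```python
from collections.abc import Callable
from concurrent.futures import ThreadPoolExecutor


def run_isolated(run: Callable[[str], str], prompt: str) -> str:
    """Hypothetical wrapper: report a timeout as text instead of raising it."""
    try:
        return run(prompt)
    except TimeoutError as error:  # stand-in for the SDK's timeout exception
        return f"(subagent failed: {error})"


def fan_out(prompts: list[str], run: Callable[[str], str], max_workers: int = 2) -> list[str]:
    """Hypothetical fan-out: run prompts in parallel and return results in prompt order."""
    with ThreadPoolExecutor(max_workers=max_workers) as pool:
        return list(pool.map(lambda prompt: run_isolated(run, prompt), prompts))


def fake_subagent(prompt: str) -> str:
    """Hypothetical stand-in for a subagent; the "slow" prompt simulates a timeout."""
    if prompt == "slow":
        raise TimeoutError("request timed out")
    return f"findings for {prompt}"


results = fan_out(["a", "slow", "b"], fake_subagent)
print(results)
```

The timed-out subtask becomes one failure message in the result list, and the other two subtasks still return their findings.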

<CodeGroup exclude="shell:cURL, shell:CLI">
  <CodeGroupItem language="cURL">
    The full example needs more logic than a single shell command. Use the [Anthropic SDK](https://platform.claude.com/docs/en/cli-sdks-libraries/overview) to run it.
  </CodeGroupItem>

  <CodeGroupItem language="CLI">
    The full example needs more logic than a single shell command. Use the [Anthropic SDK](https://platform.claude.com/docs/en/cli-sdks-libraries/overview) to run it.
  </CodeGroupItem>

  ```python Python
  def run_subagent(model: str, prompt: str) -> str:
      """One subagent: a small nested agent loop with the bash tool plus report_findings.
      Subagents inherit the main loop's effort level."""
      subagent_system = (
          "You are one agent in a larger parallel fan-out, assigned a single subtask. "
          "Investigate it directly, using bash to check facts rather than guessing, and finish "
          "by calling report_findings exactly once. Return findings, not narration."
      )
      messages = [{"role": "user", "content": prompt}]
      for _ in range(MAX_SUBAGENT_TURNS):
          with client.messages.stream(
              model=model,
              max_tokens=64000,
              system=subagent_system,
              output_config={"effort": EFFORT},
              tools=[BASH_TOOL, REPORT_TOOL],
              messages=messages,
              timeout=REQUEST_TIMEOUT_SECONDS,
          ) as stream:
              response = stream.get_final_message()
          messages.append({"role": "assistant", "content": response.content})
          if response.stop_reason == "pause_turn":
              continue
          if response.stop_reason != "tool_use":
              text = "".join(
                  block.text for block in response.content if block.type == "text"
              )
              if response.stop_reason == "max_tokens":
                  text += "\n\n(warning: subagent response was truncated at max_tokens)"
              return text
          tool_results = []
          report = None
          for block in response.content:
              if block.type != "tool_use":
                  continue
              match block.name:
                  case "report_findings":
                      report = json.dumps(block.input, indent=2)
                      output, is_error = "Findings recorded.", False
                  case "bash":
                      output, is_error = handle_bash_block(block)
                  case _:
                      output, is_error = f"unknown tool: {block.name}", True
              tool_results.append(
                  {
                      "type": "tool_result",
                      "tool_use_id": block.id,
                      "content": output,
                      "is_error": is_error,
                  }
              )
          if report is not None:
              return report
          messages.append({"role": "user", "content": tool_results})
      return "(subagent hit the turn limit before finishing)"
  ```

  ```typescript TypeScript
  // One subagent: a small nested agent loop with the bash tool plus report_findings.
  // Subagents inherit the main loop's effort level.
  async function runSubagent(model: string, prompt: string): Promise<string> {
    const subagentSystem =
      "You are one agent in a larger parallel fan-out, assigned a single subtask. " +
      "Investigate it directly, using bash to check facts rather than guessing, and finish " +
      "by calling report_findings exactly once. Return findings, not narration.";
    const messages: Anthropic.MessageParam[] = [{ role: "user", content: prompt }];
    for (let turn = 0; turn < MAX_SUBAGENT_TURNS; turn++) {
      const response = await client.messages
        .stream(
          {
            model,
            max_tokens: 64000,
            system: subagentSystem,
            output_config: { effort: EFFORT },
            tools: [BASH_TOOL, REPORT_TOOL],
            messages
          },
          { signal: AbortSignal.timeout(REQUEST_TIMEOUT_SECONDS * 1000) }
        )
        .finalMessage();
      messages.push({ role: "assistant", content: response.content });
      if (response.stop_reason === "pause_turn") {
        continue;
      }
      if (response.stop_reason !== "tool_use") {
        let text = response.content
          .flatMap((block) => (block.type === "text" ? [block.text] : []))
          .join("");
        if (response.stop_reason === "max_tokens") {
          text += "\n\n(warning: subagent response was truncated at max_tokens)";
        }
        return text;
      }
      const toolResults: Anthropic.ToolResultBlockParam[] = [];
      let report: string | null = null;
      for (const block of response.content) {
        if (block.type !== "tool_use") {
          continue;
        }
        let outcome: ToolOutcome;
        switch (block.name) {
          case "report_findings":
            report = JSON.stringify(block.input, null, 2);
            outcome = { output: "Findings recorded.", isError: false };
            break;
          case "bash":
            outcome = await handleBashBlock(block);
            break;
          default:
            outcome = { output: `unknown tool: ${block.name}`, isError: true };
        }
        toolResults.push({
          type: "tool_result",
          tool_use_id: block.id,
          content: outcome.output,
          is_error: outcome.isError
        });
      }
      if (report !== null) {
        return report;
      }
      messages.push({ role: "user", content: toolResults });
    }
    return "(subagent hit the turn limit before finishing)";
  }
  ```

  ```csharp C#
  JsonSerializerOptions indented = new() { WriteIndented = true };

  // One subagent: a small nested agent loop with the bash tool plus report_findings.
  // Subagents inherit the main loop's effort level.
  async Task<string> RunSubagent(string prompt)
  {
      const string subagentSystem =
          "You are one agent in a larger parallel fan-out, assigned a single subtask. "
          + "Investigate it directly, using bash to check facts rather than guessing, and finish "
          + "by calling report_findings exactly once. Return findings, not narration.";
      List<MessageParam> messages = [new UserMessageParam { Content = prompt }];
      for (var turn = 0; turn < maxSubagentTurns; turn++)
      {
          using var deadline = new CancellationTokenSource(TimeSpan.FromSeconds(requestTimeoutSeconds));
          var response = await client.Messages.CreateStreaming(new MessageCreateParams
          {
              Model = model,
              MaxTokens = 64000,
              System = subagentSystem,
              OutputConfig = new OutputConfig { Effort = effort },
              Tools = [bashTool, reportTool],
              Messages = messages,
          }, cancellationToken: deadline.Token).Aggregate();
          messages.Add(new AssistantMessageParam
          {
              Content = response.Content.Select(block => new ContentBlockParam(block.Json)).ToList(),
          });
          if (response.StopReason == StopReason.PauseTurn)
          {
              continue;
          }
          if (response.StopReason != StopReason.ToolUse)
          {
              var text = string.Concat(
                  response.Content.Select(block => block.TryPickText(out var textBlock) ? textBlock.Text : ""));
              if (response.StopReason == StopReason.MaxTokens)
              {
                  text += "\n\n(warning: subagent response was truncated at max_tokens)";
              }
              return text;
          }
          List<ContentBlockParam> toolResults = [];
          string? report = null;
          foreach (var block in response.Content)
          {
              if (!block.TryPickToolUse(out var toolUse))
              {
                  continue;
              }
              if (toolUse.Name == "report_findings")
              {
                  report = JsonSerializer.Serialize(toolUse.Input, indented);
              }
              var (output, isError) = toolUse.Name switch
              {
                  "report_findings" => ("Findings recorded.", false),
                  "bash" => await HandleBashBlock(toolUse),
                  _ => ($"unknown tool: {toolUse.Name}", true),
              };
              toolResults.Add(new ToolResultBlockParam(toolUse.ID) { Content = output, IsError = isError });
          }
          if (report is not null)
          {
              return report;
          }
          messages.Add(new UserMessageParam { Content = toolResults });
      }
      return "(subagent hit the turn limit before finishing)";
  }
  ```

  ```go Go
  // streamMessage sends one request and accumulates the streamed events into the
  // final message.
  func streamMessage(ctx context.Context, params anthropic.MessageNewParams) (anthropic.Message, error) {
  	ctx, cancel := context.WithTimeout(ctx, requestTimeoutSeconds*time.Second)
  	defer cancel()
  	stream := client.Messages.NewStreaming(ctx, params)
  	defer stream.Close()
  	var message anthropic.Message
  	for stream.Next() {
  		if err := message.Accumulate(stream.Current()); err != nil {
  			return message, err
  		}
  	}
  	return message, stream.Err()
  }

  // textOf joins the text blocks of a response.
  func textOf(message anthropic.Message) string {
  	var text strings.Builder
  	for _, block := range message.Content {
  		if textBlock, ok := block.AsAny().(anthropic.TextBlock); ok {
  			text.WriteString(textBlock.Text)
  		}
  	}
  	return text.String()
  }

  // runSubagent runs one subagent: a small nested agent loop with the bash tool plus
  // report_findings. Subagents inherit the main loop's effort level.
  func runSubagent(ctx context.Context, model string, prompt string) (string, error) {
  	const subagentSystem = "You are one agent in a larger parallel fan-out, assigned a single subtask. " +
  		"Investigate it directly, using bash to check facts rather than guessing, and finish " +
  		"by calling report_findings exactly once. Return findings, not narration."
  	messages := []anthropic.MessageParam{anthropic.NewUserMessage(anthropic.NewTextBlock(prompt))}
  	for range maxSubagentTurns {
  		response, err := streamMessage(ctx, anthropic.MessageNewParams{
  			Model:        model,
  			MaxTokens:    64000,
  			System:       []anthropic.TextBlockParam{{Text: subagentSystem}},
  			OutputConfig: anthropic.OutputConfigParam{Effort: effort},
  			Tools:        []anthropic.ToolUnionParam{bashTool, reportTool},
  			Messages:     messages,
  		})
  		if err != nil {
  			return "", err
  		}
  		messages = append(messages, response.ToParam())

  		switch response.StopReason {
  		case anthropic.StopReasonPauseTurn:
  			continue
  		case anthropic.StopReasonMaxTokens:
  			return textOf(response) + "\n\n(warning: subagent response was truncated at max_tokens)", nil
  		case anthropic.StopReasonToolUse:
  			// Leave the switch and run the requested tools.
  		default:
  			return textOf(response), nil
  		}

  		var toolResults []anthropic.ContentBlockParamUnion
  		var report string
  		var reportRecorded bool
  		for _, block := range response.Content {
  			toolUse, ok := block.AsAny().(anthropic.ToolUseBlock)
  			if !ok {
  				continue
  			}
  			var output string
  			var isError bool
  			switch toolUse.Name {
  			case "report_findings":
  				report = string(toolUse.Input)
  				var pretty bytes.Buffer
  				if err := json.Indent(&pretty, toolUse.Input, "", "  "); err == nil {
  					report = pretty.String()
  				}
  				reportRecorded = true
  				output = "Findings recorded."
  			case "bash":
  				output, isError = handleBashBlock(ctx, toolUse)
  			default:
  				output, isError = "unknown tool: "+toolUse.Name, true
  			}
  			toolResults = append(toolResults, anthropic.NewToolResultBlock(toolUse.ID, output, isError))
  		}
  		if reportRecorded {
  			return report, nil
  		}
  		messages = append(messages, anthropic.NewUserMessage(toolResults...))
  	}
  	return "(subagent hit the turn limit before finishing)", nil
  }
  ```

  ```java Java
  static final String SUBAGENT_SYSTEM = """
      You are one agent in a larger parallel fan-out, assigned a single subtask. \
      Investigate it directly, using bash to check facts rather than guessing, and finish \
      by calling report_findings exactly once. Return findings, not narration.""";

  // One subagent: a small nested agent loop with the bash tool plus report_findings.
  // Subagents inherit the main loop's effort level.
  String runSubagent(Model model, String prompt) throws InterruptedException {
      List<MessageParam> messages = new ArrayList<>();
      messages.add(MessageParam.ofUser(prompt));
      for (int turn = 0; turn < MAX_SUBAGENT_TURNS; turn++) {
          MessageCreateParams params = MessageCreateParams.builder()
              .model(model)
              .maxTokens(64000L)
              .system(SUBAGENT_SYSTEM)
              .outputConfig(OutputConfig.builder()
                  .effort(EFFORT)
                  .build())
              .addTool(BASH_TOOL)
              .addTool(REPORT_TOOL)
              .messages(messages)
              .build();
          MessageAccumulator accumulator = MessageAccumulator.create();
          try (var stream = client.messages().createStreaming(params, REQUEST_OPTIONS)) {
              stream.stream().forEach(accumulator::accumulate);
          }
          Message response = accumulator.message();
          messages.add(response.toParam());
          StopReason stopReason = response.stopReason().orElse(null);
          if (StopReason.PAUSE_TURN.equals(stopReason)) {
              continue;
          }
          if (!StopReason.TOOL_USE.equals(stopReason)) {
              String text = response.content().stream()
                  .flatMap(block -> block.text().stream())
                  .map(TextBlock::text)
                  .collect(Collectors.joining());
              if (StopReason.MAX_TOKENS.equals(stopReason)) {
                  text += "\n\n(warning: subagent response was truncated at max_tokens)";
              }
              return text;
          }
          List<ToolUseBlock> toolUses = response.content().stream()
              .flatMap(block -> block.toolUse().stream())
              .toList();
          List<ContentBlockParam> toolResults = new ArrayList<>();
          String report = null;
          for (ToolUseBlock toolUse : toolUses) {
              ToolOutput result = switch (toolUse.name()) {
                  case "report_findings" -> {
                      report = toolUse._input().convert(JsonNode.class).toPrettyString();
                      yield new ToolOutput("Findings recorded.", false);
                  }
                  case "bash" -> handleBashBlock(toolUse);
                  default -> new ToolOutput("unknown tool: " + toolUse.name(), true);
              };
              toolResults.add(ContentBlockParam.ofToolResult(ToolResultBlockParam.builder()
                  .toolUseId(toolUse.id())
                  .content(result.output())
                  .isError(result.isError())
                  .build()));
          }
          if (report != null) {
              return report;
          }
          messages.add(MessageParam.ofUserOfContentBlockParams(toolResults));
      }
      return "(subagent hit the turn limit before finishing)";
  }
  ```

  ```php PHP
  /**
   * Consume a message stream and assemble the final assistant turn from its events:
   * the full content-block list plus the stop reason, equivalent to what a
   * non-streaming create call returns.
   */
  function drainMessageStream(iterable $events): array
  {
      $stringValue = fn ($value) => $value instanceof \BackedEnum ? $value->value : $value;
      $blocks = [];
      $jsonBuffers = [];
      $stopReason = null;
      foreach ($events as $event) {
          $type = $stringValue($event->type);
          if ($type === 'content_block_start') {
              $blocks[$event->index] = $event->contentBlock;
              $jsonBuffers[$event->index] = '';
          } elseif ($type === 'content_block_delta') {
              $block = $blocks[$event->index];
              $delta = $event->delta;
              $deltaType = $stringValue($delta->type);
              if ($deltaType === 'text_delta') {
                  $blocks[$event->index] = $block->withText($block->text . $delta->text);
              } elseif ($deltaType === 'input_json_delta') {
                  $jsonBuffers[$event->index] .= $delta->partialJSON;
              } elseif ($deltaType === 'thinking_delta') {
                  $blocks[$event->index] = $block->withThinking($block->thinking . $delta->thinking);
              } elseif ($deltaType === 'signature_delta') {
                  $blocks[$event->index] = $block->withSignature($delta->signature);
              }
          } elseif ($type === 'message_delta') {
              $stopReason = $stringValue($event->delta->stopReason);
          }
      }
      foreach ($jsonBuffers as $index => $buffer) {
          if ($buffer !== '' && $blocks[$index] instanceof \Anthropic\Messages\ToolUseBlock) {
              $decoded = json_decode($buffer, true);
              $blocks[$index] = $blocks[$index]->withInput(is_array($decoded) ? $decoded : []);
          }
      }
      return [array_values($blocks), $stopReason];
  }

  /**
   * One subagent: a small nested agent loop with the bash tool plus report_findings.
   * Subagents inherit the main loop's effort level.
   */
  function runSubagent(Client $client, string $model, string $prompt): string
  {
      $subagentSystem =
          'You are one agent in a larger parallel fan-out, assigned a single subtask. '
          . 'Investigate it directly, using bash to check facts rather than guessing, and finish '
          . 'by calling report_findings exactly once. Return findings, not narration.';
      $messages = [['role' => 'user', 'content' => $prompt]];
      for ($turn = 0; $turn < MAX_SUBAGENT_TURNS; $turn++) {
          $stream = $client->messages->createStream(
              model: $model,
              maxTokens: 64000,
              system: $subagentSystem,
              outputConfig: ['effort' => EFFORT],
              tools: [BASH_TOOL, REPORT_TOOL],
              messages: $messages,
              requestOptions: ['timeout' => REQUEST_TIMEOUT_SECONDS],
          );
          [$content, $stopReason] = drainMessageStream($stream);
          $messages[] = ['role' => 'assistant', 'content' => $content];
          if ($stopReason === 'pause_turn') {
              continue;
          }
          if ($stopReason !== 'tool_use') {
              $text = '';
              foreach ($content as $block) {
                  if ($block instanceof \Anthropic\Messages\TextBlock) {
                      $text .= $block->text;
                  }
              }
              if ($stopReason === 'max_tokens') {
                  $text .= "\n\n(warning: subagent response was truncated at max_tokens)";
              }
              return $text;
          }
          $report = null;
          $toolResults = [];
          foreach ($content as $block) {
              if (!$block instanceof \Anthropic\Messages\ToolUseBlock) {
                  continue;
              }
              if ($block->name === 'report_findings') {
                  $report = json_encode($block->input, JSON_PRETTY_PRINT);
                  $output = 'Findings recorded.';
                  $isError = false;
              } elseif ($block->name === 'bash') {
                  [$output, $isError] = handleBashBlock($block);
              } else {
                  $output = "unknown tool: {$block->name}";
                  $isError = true;
              }
              $toolResults[] = [
                  'type' => 'tool_result',
                  'tool_use_id' => $block->id,
                  'content' => $output,
                  'is_error' => $isError,
              ];
          }
          if ($report !== null) {
              return $report;
          }
          $messages[] = ['role' => 'user', 'content' => $toolResults];
      }
      return '(subagent hit the turn limit before finishing)';
  }
  ```

  ```ruby Ruby
  # One subagent: a small nested agent loop with the bash tool plus report_findings.
  # Subagents inherit the main loop's effort level.
  def run_subagent(model, prompt)
    subagent_system =
      "You are one agent in a larger parallel fan-out, assigned a single subtask. " \
      "Investigate it directly, using bash to check facts rather than guessing, and finish " \
      "by calling report_findings exactly once. Return findings, not narration."
    messages = [{role: "user", content: prompt}]
    MAX_SUBAGENT_TURNS.times do
      stream = CLIENT.messages.stream(
        model: model,
        max_tokens: 64_000,
        system_: subagent_system,
        output_config: {effort: EFFORT},
        tools: [BASH_TOOL, REPORT_TOOL],
        messages: messages,
        request_options: {timeout: REQUEST_TIMEOUT_SECONDS}
      )
      response = stream.accumulated_message
      messages << {role: "assistant", content: assistant_content_param(response.content)}
      next if response.stop_reason == :pause_turn

      unless response.stop_reason == :tool_use
        text = response.content.select { |block| block.type == :text }.map(&:text).join
        text += "\n\n(warning: subagent response was truncated at max_tokens)" if response.stop_reason == :max_tokens
        return text
      end

      report = nil
      tool_results = []
      response.content.each do |block|
        next unless block.type == :tool_use

        input = parse_tool_input(block.input)
        case block.name
        when "report_findings"
          report = JSON.pretty_generate(input)
          output, is_error = "Findings recorded.", false
        when "bash"
          output, is_error = handle_bash_block(block)
        else
          output, is_error = "unknown tool: #{block.name}", true
        end
        tool_results << {
          type: "tool_result",
          tool_use_id: block.id,
          content: output,
          is_error: is_error
        }
      end
      return report unless report.nil?

      messages << {role: "user", content: tool_results}
    end
    "(subagent hit the turn limit before finishing)"
  end
  ```

  ```rust Rust
  /// One subagent: a small nested agent loop with the bash tool plus report_findings.
  /// Subagents inherit the main loop's effort level.
  async fn run_subagent(client: &Client, prompt: &str) -> anthropic::Result<String> {
      let subagent_system = "\
          You are one agent in a larger parallel fan-out, assigned a single subtask. \
          Investigate it directly, using bash to check facts rather than guessing, and finish \
          by calling report_findings exactly once. Return findings, not narration.";
      let mut params = MessageCreateParams::builder()
          .model(MODEL)
          .max_tokens(64_000)
          .messages([MessageParam::user(prompt)])
          .system(subagent_system)
          .output_config(OutputConfig::new().effort(EFFORT))
          .add_tool(ToolBash20250124::new())
          .add_tool(report_tool())
          .build();

      for _ in 0..*MAX_SUBAGENT_TURNS {
          let request = client.messages().create_stream(&params);
          let stream = request.timeout(REQUEST_TIMEOUT).accumulate().await?;
          let response = stream.final_message().await?;
          params.messages.push(response.clone().into());

          match response.stop_reason {
              Some(StopReason::ToolUse) => {}
              Some(StopReason::PauseTurn) => continue,
              Some(StopReason::MaxTokens) => {
                  let warning = "(warning: subagent response was truncated at max_tokens)";
                  return Ok(format!("{}\n\n{warning}", response.text()));
              }
              _ => return Ok(response.text()),
          }

          let mut tool_results = Vec::new();
          // report_findings returns immediately, skipping any later tool calls in this turn.
          for call in response.tool_uses() {
              tool_results.push(match call.name.as_str() {
                  "report_findings" => return Ok(format!("{:#}", call.input)),
                  "bash" => handle_bash_block(call).await,
                  name => call.error_result(format!("unknown tool: {name}")),
              });
          }
          params.messages.push(MessageParam::user(tool_results));
      }
      Ok("(subagent hit the turn limit before finishing)".into())
  }
  ```
</CodeGroup>
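
The ports above branch on the stop reason in the same way. That control flow can be sketched without any API calls by replaying a scripted list of turns. The `next_step` and `simulate` helpers and the action names they return are hypothetical; the stop reasons and tool names come from the example.

```python
def next_step(stop_reason: str, tool_names: list[str]) -> str:
    """Hypothetical helper: choose what the subagent loop does after one response."""
    if stop_reason == "pause_turn":
        return "resend"
    if stop_reason == "max_tokens":
        return "return_text_with_warning"
    if stop_reason != "tool_use":
        return "return_text"
    if "report_findings" in tool_names:
        return "return_report"
    return "send_tool_results"


def simulate(script: list[tuple[str, list[str]]], max_turns: int) -> str:
    """Replay scripted (stop_reason, tool_names) turns until one ends the loop."""
    for stop_reason, tool_names in script[:max_turns]:
        action = next_step(stop_reason, tool_names)
        if action.startswith("return"):
            return action
    # No turn within the cap ended the loop.
    return "turn_limit"


script = [
    ("tool_use", ["bash"]),
    ("pause_turn", []),
    ("tool_use", ["report_findings"]),
]
print(simulate(script, max_turns=3))  # return_report
print(simulate(script, max_turns=2))  # turn_limit
```

A `pause_turn` response still uses up one iteration, so it counts against `MAX_SUBAGENT_TURNS` like any other turn.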

## Journal results so reruns resume

A fan-out that spawns dozens of subagents is expensive to restart from the beginning. A small content-addressed journal makes it resumable: before dispatching a subagent, look up the SHA-256 hash of its prompt in a local JSON file and return the recorded result if one exists. If you interrupt the run and rerun it, only the subtasks that never completed are recomputed. Because the key is the exact prompt text, a reworded prompt counts as a new subtask. The journal deduplicates across runs, not within a single fan-out wave. Delete the journal file to start fresh.
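
Identical prompts running concurrently can both miss the journal, because neither result has been written yet. If that matters for your workload, one option (not part of this example) is to collapse duplicates by key before dispatching. The minimal sketch below assumes an in-memory dictionary in place of the JSON file and runs subtasks sequentially; `journal_key`, `run_wave`, and `fake_compute` are hypothetical names.

```python
import hashlib
from collections.abc import Callable


def journal_key(prompt: str) -> str:
    """Hypothetical helper: the SHA-256 hex digest of the exact prompt text."""
    return hashlib.sha256(prompt.encode()).hexdigest()


def run_wave(prompts: list[str], journal: dict[str, str], compute: Callable[[str], str]) -> list[str]:
    """Hypothetical helper: compute each unrecorded prompt once, then answer every prompt."""
    # Keying the pending work by hash collapses duplicates within this wave.
    pending = {
        journal_key(prompt): prompt
        for prompt in prompts
        if journal_key(prompt) not in journal
    }
    for key, prompt in pending.items():
        journal[key] = compute(prompt)
    return [journal[journal_key(prompt)] for prompt in prompts]


calls: list[str] = []


def fake_compute(prompt: str) -> str:
    """Hypothetical stand-in for a subagent that records each invocation."""
    calls.append(prompt)
    return prompt.upper()


journal: dict[str, str] = {}  # assumed in-memory stand-in for the JSON file
first = run_wave(["audit a", "audit b", "audit a"], journal, fake_compute)
second = run_wave(["audit a", "audit c"], journal, fake_compute)
print(calls)  # ['audit a', 'audit b', 'audit c']
```

The duplicate in the first wave runs once, and the second wave computes only the prompt the journal has not seen.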

<CodeGroup exclude="shell:cURL, shell:CLI">
  <CodeGroupItem language="cURL">
    Read and write the journal in code.
  </CodeGroupItem>

  <CodeGroupItem language="CLI">
    Read and write the journal in code.
  </CodeGroupItem>

  ```python Python
  _journal_lock = threading.Lock()


  def _load_journal() -> dict:
      try:
          with open(JOURNAL_PATH) as file:
              return json.load(file) or {}
      except (OSError, json.JSONDecodeError):
          return {}


  def journaled(prompt: str, compute) -> str:
      """Return a cached result for this exact prompt, or compute and persist it. This
      makes the fan-out resumable: interrupt the run, rerun it, and only the subtasks
      that never finished are recomputed. Delete the journal file to start fresh."""
      key = hashlib.sha256(prompt.encode()).hexdigest()
      cached = _load_journal().get(key)
      if cached is not None:
          print(f"[journal] cache hit for {key[:12]}", file=sys.stderr)
          return cached
      result = compute()
      try:
          with _journal_lock:  # fan-out writes from many threads
              journal = _load_journal()
              journal[key] = result
              temp = f"{JOURNAL_PATH}.tmp"
              with open(temp, "w") as file:
                  json.dump(journal, file)
              os.replace(temp, JOURNAL_PATH)  # atomic on POSIX and Windows
      # A failed journal write must not lose the computed result
      except OSError as error:
          print(f"[journal] write failed: {error}", file=sys.stderr)
      return result
  ```

  ```typescript TypeScript
  let journalWriteChain = Promise.resolve();

  async function loadJournal(): Promise<Record<string, string>> {
    try {
      return JSON.parse(await readFile(JOURNAL_PATH, "utf8")) ?? {};
    } catch (error) {
      if ((error as NodeJS.ErrnoException).code !== "ENOENT") {
        console.error(`[journal] discarding unreadable journal: ${error}`);
      }
      return {};
    }
  }

  // Return a cached result for this exact prompt, or compute and persist it. This
  // makes the fan-out resumable: interrupt the run, rerun it, and only the subtasks
  // that never finished are recomputed. Delete the journal file to start fresh.
  async function journaled(prompt: string, compute: () => Promise<string>): Promise<string> {
    const key = createHash("sha256").update(prompt).digest("hex");
    const cached = (await loadJournal())[key];
    if (cached !== undefined) {
      console.error(`[journal] cache hit for ${key.slice(0, 12)}`);
      return cached;
    }
    const result = await compute();
    // Chain writes so concurrent subagents do not overwrite each other's entries.
    // The chain is kept settled so one failed write does not cause later ones to fail.
    await (journalWriteChain = journalWriteChain
      .then(async () => {
        const journal = await loadJournal();
        journal[key] = result;
        const temp = `${JOURNAL_PATH}.tmp`;
        await writeFile(temp, JSON.stringify(journal));
        await rename(temp, JOURNAL_PATH);
      })
      .catch((error) => console.error(`[journal] write failed: ${error}`)));
    return result;
  }
  ```

  ```csharp C#
  SemaphoreSlim journalLock = new(1, 1);

  async Task<Dictionary<string, string>> LoadJournal()
  {
      try
      {
          return JsonSerializer.Deserialize<Dictionary<string, string>>(await File.ReadAllTextAsync(journalPath)) ?? [];
      }
      catch (Exception error) when (error is IOException or UnauthorizedAccessException or JsonException)
      {
          return [];
      }
  }

  // Return a cached result for this exact prompt, or compute and persist it. This
  // makes the fan-out resumable: interrupt the run, rerun it, and only the subtasks
  // that never finished are recomputed. Delete the journal file to start fresh.
  async Task<string> Journaled(string prompt, Func<Task<string>> compute)
  {
      var key = Convert.ToHexStringLower(SHA256.HashData(Encoding.UTF8.GetBytes(prompt)));
      if ((await LoadJournal()).TryGetValue(key, out var cached))
      {
          Console.Error.WriteLine($"[journal] cache hit for {key[..12]}");
          return cached;
      }
      var result = await compute();
      await journalLock.WaitAsync(); // fan-out writes from many tasks
      try
      {
          var journal = await LoadJournal();
          journal[key] = result;
          var temp = journalPath + ".tmp";
          await File.WriteAllTextAsync(temp, JsonSerializer.Serialize(journal));
          File.Move(temp, journalPath, overwrite: true);
      }
      catch (Exception error) when (error is IOException or UnauthorizedAccessException or NotSupportedException)
      {
          // The journal is best-effort; never discard a computed result.
          Console.Error.WriteLine($"[journal] write failed: {error.Message}");
      }
      finally
      {
          journalLock.Release();
      }
      return result;
  }
  ```

  ```go Go
  var journalMutex sync.Mutex

  func loadJournal() map[string]string {
  	data, err := os.ReadFile(journalPath)
  	if err != nil {
  		return map[string]string{}
  	}
  	var journal map[string]string
  	if err := json.Unmarshal(data, &journal); err != nil || journal == nil {
  		return map[string]string{}
  	}
  	return journal
  }

  // journaled returns a cached result for this exact prompt, or computes and persists
  // it. This makes the fan-out resumable: interrupt the run, rerun it, and only the
  // subtasks that never finished are recomputed. Delete the journal file to start fresh.
  func journaled(prompt string, compute func() (string, error)) (string, error) {
  	sum := sha256.Sum256([]byte(prompt))
  	key := hex.EncodeToString(sum[:])
  	if cached, ok := loadJournal()[key]; ok {
  		fmt.Fprintf(os.Stderr, "[journal] cache hit for %s\n", key[:12])
  		return cached, nil
  	}
  	result, err := compute()
  	if err != nil {
  		return "", err
  	}
  	journalMutex.Lock() // fan-out writes from many goroutines
  	defer journalMutex.Unlock()
  	journal := loadJournal()
  	journal[key] = result
  	data, _ := json.Marshal(journal) // marshaling a map[string]string does not fail
  	temp := journalPath + ".tmp"
  	if err := os.WriteFile(temp, data, 0o644); err != nil {
  		fmt.Fprintf(os.Stderr, "[journal] write failed: %s\n", err)
  	} else if err := os.Rename(temp, journalPath); err != nil {
  		fmt.Fprintf(os.Stderr, "[journal] write failed: %s\n", err)
  		_ = os.Remove(temp)
  	}
  	return result, nil
  }
  ```

  ```java Java
  static final ObjectMapper JOURNAL_MAPPER = new ObjectMapper();
  static final ReentrantLock JOURNAL_LOCK = new ReentrantLock();

  Map<String, String> loadJournal() {
      try {
          return Objects.requireNonNullElseGet(
              JOURNAL_MAPPER.readValue(Files.readString(JOURNAL_PATH), new TypeReference<HashMap<String, String>>() {}),
              HashMap::new);
      } catch (IOException _) {
          return new HashMap<>();
      }
  }

  // Return a cached result for this exact prompt, or compute and persist it. This
  // makes the fan-out resumable: interrupt the run, rerun it, and only the subtasks
  // that never finished are recomputed. Delete the journal file to start fresh.
  String journaled(String prompt, Callable<String> compute) throws Exception {
      var digest = MessageDigest.getInstance("SHA-256").digest(prompt.getBytes(StandardCharsets.UTF_8));
      String key = HexFormat.of().formatHex(digest);
      String cached = loadJournal().get(key);
      if (cached != null) {
          System.err.println("[journal] cache hit for " + key.substring(0, 12));
          return cached;
      }
      String result = compute.call();
      JOURNAL_LOCK.lock(); // fan-out writes from many threads
      try {
          Map<String, String> journal = loadJournal();
          journal.put(key, result);
          Path temp = JOURNAL_PATH.resolveSibling(JOURNAL_PATH.getFileName() + ".tmp");
          Files.writeString(temp, JOURNAL_MAPPER.writeValueAsString(journal));
          Files.move(temp, JOURNAL_PATH, StandardCopyOption.REPLACE_EXISTING, StandardCopyOption.ATOMIC_MOVE);
      } catch (IOException error) {
          // The journal is best-effort; never discard a computed result.
          System.err.println("[journal] write failed: " + error);
      } finally {
          JOURNAL_LOCK.unlock();
      }
      return result;
  }
  ```

  ```php PHP
  function loadJournal(): array
  {
      $raw = @file_get_contents(JOURNAL_PATH);
      if ($raw === false) {
          return [];
      }
      $decoded = json_decode($raw, true);
      return is_array($decoded) ? $decoded : [];
  }

  /**
   * Return a cached result for this exact prompt, or compute and persist it. This
   * makes the fan-out resumable: interrupt the run, rerun it, and only the subtasks
   * that never finished are recomputed. Delete the journal file to start fresh.
   */
  function journaled(string $prompt, callable $compute): string
  {
      $key = hash('sha256', $prompt);
      $journal = loadJournal();
      if (array_key_exists($key, $journal)) {
          fwrite(STDERR, '[journal] cache hit for ' . substr($key, 0, 12) . "\n");
          return $journal[$key];
      }
      $result = $compute();
      $journal = loadJournal();
      $journal[$key] = $result;
      $temp = JOURNAL_PATH . '.tmp';
      $encoded = json_encode($journal, JSON_INVALID_UTF8_SUBSTITUTE);
      if ($encoded === false || @file_put_contents($temp, $encoded) === false || !@rename($temp, JOURNAL_PATH)) {
          fwrite(STDERR, '[journal] write failed: ' . (error_get_last()['message'] ?? json_last_error_msg()) . "\n");
          @unlink($temp);
      }
      return $result;
  }
  ```

  ```ruby Ruby
  JOURNAL_LOCK = Mutex.new

  def load_journal
    JSON.parse(File.read(JOURNAL_PATH)) || {}
  rescue SystemCallError, JSON::ParserError
    {}
  end

  # Return a cached result for this exact prompt, or compute and persist it. This
  # makes the fan-out resumable: interrupt the run, rerun it, and only the subtasks
  # that never finished are recomputed. Delete the journal file to start fresh.
  def journaled(prompt)
    key = Digest::SHA256.hexdigest(prompt)
    cached = load_journal[key]
    unless cached.nil?
      warn "[journal] cache hit for #{key[0, 12]}"
      return cached
    end
    result = yield
    begin
      JOURNAL_LOCK.synchronize do # fan-out writes from many threads
        journal = load_journal
        journal[key] = result
        temp = "#{JOURNAL_PATH}.tmp"
        File.write(temp, JSON.generate(journal))
        File.rename(temp, JOURNAL_PATH)
      end
    rescue SystemCallError => error # the journal is best-effort; never discard a computed result
      warn "[journal] write failed: #{error}"
    end
    result
  end
  ```

  ```rust Rust
  static JOURNAL_LOCK: tokio::sync::Mutex<()> = tokio::sync::Mutex::const_new(());

  async fn load_journal() -> HashMap<String, String> {
      let contents = tokio::fs::read(&*JOURNAL_PATH).await.unwrap_or_default();
      serde_json::from_slice(&contents).unwrap_or_default()
  }

  async fn record(key: String, result: &str) -> io::Result<()> {
      let _guard = JOURNAL_LOCK.lock().await;
      let mut journal = load_journal().await;
      journal.insert(key, result.to_owned());
      let temp = format!("{}.tmp", *JOURNAL_PATH);
      tokio::fs::write(&temp, serde_json::to_vec(&journal)?).await?;
      tokio::fs::rename(temp, &*JOURNAL_PATH).await
  }

  /// Returns a cached result for this exact prompt, or computes and persists it. This
  /// makes the fan-out resumable: interrupt the run, rerun it, and only the subtasks
  /// that never finished are recomputed. Delete the journal file to start fresh.
  async fn journaled(
      prompt: &str,
      compute: impl Future<Output = anthropic::Result<String>>,
  ) -> anthropic::Result<String> {
      let digest = Sha256::digest(prompt);
      let key: String = digest.iter().map(|byte| format!("{byte:02x}")).collect();
      if let Some(cached) = load_journal().await.remove(&key) {
          eprintln!("[journal] cache hit for {}", &key[..12]);
          return Ok(cached);
      }
      let result = compute.await?;
      // A failed journal write must not lose the computed result
      if let Err(error) = record(key, &result).await {
          eprintln!("[journal] write failed: {error}");
      }
      Ok(result)
  }
  ```
</CodeGroup>
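
The implementations above hash only the prompt, so a rerun with a different model or effort level reuses the old results, and two identical prompts in one wave can both miss the journal and both run. One possible way to close both gaps is sketched here; `journal_key`, `run_deduplicated`, `fake_subagent`, and the model name are hypothetical and are not part of the example file.

```python
import hashlib
import json
from concurrent.futures import ThreadPoolExecutor


def journal_key(prompt: str, model: str, effort: str) -> str:
    """Hypothetical helper: hash the settings that shape the result, not just the prompt."""
    # sort_keys keeps the serialized form, and therefore the hash, stable.
    payload = json.dumps(
        {"prompt": prompt, "model": model, "effort": effort}, sort_keys=True
    )
    return hashlib.sha256(payload.encode()).hexdigest()


def run_deduplicated(prompts: list, run_one, max_workers: int) -> list:
    """Hypothetical helper: run each distinct prompt once, keeping the input order."""
    unique = list(dict.fromkeys(prompts))  # drops repeats, keeps first-seen order
    with ThreadPoolExecutor(max_workers=max_workers) as pool:
        by_prompt = dict(zip(unique, pool.map(run_one, unique)))
    return [by_prompt[prompt] for prompt in prompts]


calls = []


def fake_subagent(prompt: str) -> str:
    """Hypothetical stand-in for a journaled subagent call."""
    calls.append(prompt)
    return prompt.upper()


results = run_deduplicated(["scan a", "scan b", "scan a"], fake_subagent, 2)
print(results, len(calls))  # ['SCAN A', 'SCAN B', 'SCAN A'] 2

# Assumption: "example-model" is a placeholder, not a real model ID.
same_key = journal_key("scan a", "example-model", "xhigh") == journal_key(
    "scan a", "example-model", "high"
)
print(same_key)  # False
```

Neither change captures the state of the files a subagent reads, so a journal recorded before the source changed can still return stale results.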

## Fan out, then verify

The fan-out accepts up to `MAX_TOTAL_SUBTASKS` prompts and runs them through the journal with at most `MAX_CONCURRENT` in flight (sequentially in the PHP port). Prompts beyond the cap are not run, and the output reports how many were dropped. Failures are isolated, so one broken subagent degrades to an error string instead of ending the run. Once the first wave completes, a second wave reuses the same subagent path to try to refute each result: every verifier is told to re-derive the claims from the source and to default to refuted when uncertain. The orchestrator receives each original result alongside its verdict so it can weigh them together.
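
The two caps, the failure isolation, and the second wave can be traced offline with a minimal sketch. The constant values, the shortened verifier prompt, and `fake_subagent` are illustrative assumptions, and the journal is left out so every call is counted.

```python
import threading
import time
from concurrent.futures import ThreadPoolExecutor

MAX_TOTAL_SUBTASKS = 4  # assumption: small values chosen for illustration
MAX_CONCURRENT = 2

lock = threading.Lock()
stats = {"calls": 0, "in_flight": 0, "peak": 0}


def fake_subagent(prompt: str) -> str:
    """Hypothetical stand-in that tracks concurrency and fails on one prompt."""
    with lock:
        stats["calls"] += 1
        stats["in_flight"] += 1
        stats["peak"] = max(stats["peak"], stats["in_flight"])
    try:
        time.sleep(0.01)  # simulate work so calls can overlap
        if prompt == "broken":
            raise RuntimeError("simulated failure")
        return f"done: {prompt}"
    finally:
        with lock:
            stats["in_flight"] -= 1


def run_one(prompt: str) -> str:
    try:
        return fake_subagent(prompt)
    except Exception as error:  # isolation boundary: the failure becomes a string
        return f"(subagent failed: {type(error).__name__}: {error})"


queued = ["a", "broken", "c", "d", "e"]
subtasks = queued[:MAX_TOTAL_SUBTASKS]
dropped = len(queued) - len(subtasks)

with ThreadPoolExecutor(max_workers=MAX_CONCURRENT) as pool:
    results = list(pool.map(run_one, subtasks))  # first wave; list() waits for all
    verify_prompts = [
        f"verify {task}: {result}" for task, result in zip(subtasks, results)
    ]
    verdicts = list(pool.map(run_one, verify_prompts))  # second wave

print(results[1])  # (subagent failed: RuntimeError: simulated failure)
print(dropped, stats["calls"])  # 1 8
```

With no journal hits, each accepted subtask costs two subagent conversations, one to produce the result and one to verify it, even when the first one failed.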

<CodeGroup exclude="shell:cURL, shell:CLI">
  <CodeGroupItem language="cURL">
    The full example needs more logic than a single shell command. Use the [Anthropic SDK](https://platform.claude.com/docs/en/cli-sdks-libraries/overview) to run it.
  </CodeGroupItem>

  <CodeGroupItem language="CLI">
    The full example needs more logic than a single shell command. Use the [Anthropic SDK](https://platform.claude.com/docs/en/cli-sdks-libraries/overview) to run it.
  </CodeGroupItem>

  ```python Python
  def normalize_subtasks(raw) -> list[str]:
      """Accept the subtasks input in whatever shape the model emits: an array, the array
      JSON-encoded as a single string, or a newline-separated list."""
      if isinstance(raw, str):
          try:
              raw = json.loads(raw)
          except json.JSONDecodeError:
              raw = raw.splitlines() if "\n" in raw else [raw]
      if not isinstance(raw, list):
          return []
      return [task.strip() for task in raw if isinstance(task, str) and task.strip()]


  def verify_prompt_for(subtask: str, result: str) -> str:
      return (
          "Adversarially verify the subagent result below: try to REFUTE it. Re-derive the "
          "claims yourself with bash rather than trusting the result, and look for evidence "
          "that contradicts them. Default to refuted if uncertain. Call report_findings with "
          "summary 'refuted: <why>' or 'confirmed: <why>', citing the file:line or command "
          "output that decided it.\n\n"
          f"""Subtask: {subtask}

  Result to verify:
  {result}"""
      )


  def run_workflow(model: str, raw_subtasks) -> tuple[str, bool]:
      """Run subtasks as parallel subagents, then run a second verification wave over
      the results, and return both. MAX_TOTAL_SUBTASKS bounds how many the model can
      queue; MAX_CONCURRENT bounds how many run at once."""
      all_subtasks = normalize_subtasks(raw_subtasks)
      subtasks = all_subtasks[:MAX_TOTAL_SUBTASKS]
      dropped = len(all_subtasks) - len(subtasks)
      if not subtasks:
          return "Workflow error: no usable subtasks were provided.", True
      print(f"[workflow] fanning out {len(subtasks)} agents", file=sys.stderr)

      def run_one(prompt: str) -> str:
          try:
              return journaled(prompt, lambda: run_subagent(model, prompt))
          # One failed subagent must not end the run
          except Exception as error:
              return f"(subagent failed: {type(error).__name__}: {error})"

      with concurrent.futures.ThreadPoolExecutor(max_workers=MAX_CONCURRENT) as pool:
          results = list(pool.map(run_one, subtasks))
          print(f"[workflow] verifying {len(results)} results", file=sys.stderr)
          verify_prompts = [
              verify_prompt_for(task, result) for task, result in zip(subtasks, results)
          ]
          verdicts = list(pool.map(run_one, verify_prompts))

      joined = "\n\n".join(
          f"""[agent {index + 1}: {task}]
  {result}

  [verify {index + 1}]
  {verdict}"""
          for index, (task, result, verdict) in enumerate(
              zip(subtasks, results, verdicts)
          )
      )
      if dropped > 0:
          joined = (
              f"(note: {dropped} subtasks beyond MAX_TOTAL_SUBTASKS={MAX_TOTAL_SUBTASKS} were not "
              "run; rerun them in a follow-up Workflow call)\n\n" + joined
          )
      return joined, False
  ```

  ```typescript TypeScript
  // Accept the subtasks input in whatever shape the model emits: an array, the array
  // JSON-encoded as a single string, or a newline-separated list.
  function normalizeSubtasks(raw: unknown): string[] {
    let value = raw;
    if (typeof raw === "string") {
      try {
        value = JSON.parse(raw);
      } catch {
        value = raw.includes("\n") ? raw.split("\n") : [raw];
      }
    }
    if (!Array.isArray(value)) {
      return [];
    }
    return value
      .filter((task) => typeof task === "string")
      .map((task) => task.trim())
      .filter((task) => task.length > 0);
  }

  function verifyPromptFor(subtask: string, result: string): string {
    const instructions =
      "Adversarially verify the subagent result below: try to REFUTE it. Re-derive the " +
      "claims yourself with bash rather than trusting the result, and look for evidence " +
      "that contradicts them. Default to refuted if uncertain. Call report_findings with " +
      "summary 'refuted: <why>' or 'confirmed: <why>', citing the file:line or command " +
      "output that decided it.";
    return `${instructions}

  Subtask: ${subtask}

  Result to verify:
  ${result}`;
  }

  // Map with a concurrency limit: at most `limit` tasks are in flight at once.
  async function mapWithLimit<In, Out>(
    items: readonly In[],
    limit: number,
    task: (item: In) => Promise<Out>
  ): Promise<Out[]> {
    const results = new Array<Out>(items.length);
    let cursor = 0;
    const workers = Array.from({ length: Math.min(limit, items.length) }, async () => {
      while (cursor < items.length) {
        const index = cursor++;
        results[index] = await task(items[index]);
      }
    });
    await Promise.all(workers);
    return results;
  }

  // Run subtasks as parallel subagents, then run a second verification wave over
  // the results, and return both. MAX_TOTAL_SUBTASKS bounds how many the model can
  // queue; MAX_CONCURRENT bounds how many run at once.
  async function runWorkflow(model: string, rawSubtasks: unknown): Promise<ToolOutcome> {
    const allSubtasks = normalizeSubtasks(rawSubtasks);
    const subtasks = allSubtasks.slice(0, MAX_TOTAL_SUBTASKS);
    const dropped = allSubtasks.length - subtasks.length;
    if (subtasks.length === 0) {
      return { output: "Workflow error: no usable subtasks were provided.", isError: true };
    }
    console.error(`[workflow] fanning out ${subtasks.length} agents`);

    const runOne = async (prompt: string): Promise<string> => {
      try {
        return await journaled(prompt, () => runSubagent(model, prompt));
      } catch (error) {
        // Isolation boundary: one bad subagent should not end the run.
        const reason =
          error instanceof Error ? `${error.name}: ${error.message}` : String(error);
        return `(subagent failed: ${reason})`;
      }
    };

    const results = await mapWithLimit(subtasks, MAX_CONCURRENT, runOne);
    console.error(`[workflow] verifying ${results.length} results`);
    const verifyPrompts = subtasks.map((task, index) => verifyPromptFor(task, results[index]));
    const verdicts = await mapWithLimit(verifyPrompts, MAX_CONCURRENT, runOne);

    const report = subtasks
      .map(
        (task, index) => `[agent ${index + 1}: ${task}]
  ${results[index]}

  [verify ${index + 1}]
  ${verdicts[index]}`
      )
      .join("\n\n");
    const droppedNote =
      dropped > 0
        ? `(note: ${dropped} subtasks beyond MAX_TOTAL_SUBTASKS=${MAX_TOTAL_SUBTASKS} were ` +
          "not run; rerun them in a follow-up Workflow call)\n\n"
        : "";
    return { output: droppedNote + report, isError: false };
  }
  ```

  ```csharp C#
  // Accept the subtasks input in whatever shape the model emits: an array, the array
  // JSON-encoded as a single string, or a newline-separated list.
  List<string> NormalizeSubtasks(JsonElement raw)
  {
      IEnumerable<string?> tasks = raw.ValueKind switch
      {
          JsonValueKind.Array => raw.EnumerateArray()
              .Where(item => item.ValueKind == JsonValueKind.String)
              .Select(item => item.GetString()),
          JsonValueKind.String => ParseSubtaskString(raw.GetString()!),
          _ => [],
      };
      return [.. tasks.OfType<string>().Select(task => task.Trim()).Where(task => task.Length > 0)];
  }

  IEnumerable<string?> ParseSubtaskString(string single)
  {
      try
      {
          return JsonSerializer.Deserialize<List<string?>>(single) ?? [];
      }
      catch (JsonException)
      {
          return single.Split('\n');
      }
  }

  string VerifyPromptFor(string subtask, string result) => $"""
      Adversarially verify the subagent result below: try to REFUTE it. Re-derive the claims yourself with bash rather than trusting the result, and look for evidence that contradicts them. Default to refuted if uncertain. Call report_findings with summary 'refuted: <why>' or 'confirmed: <why>', citing the file:line or command output that decided it.

      Subtask: {subtask}

      Result to verify:
      {result}
      """;

  // Run subtasks as parallel subagents, then run a second verification wave over
  // the results, and return both. maxTotalSubtasks bounds how many the model can
  // queue; maxConcurrent bounds how many run at once.
  async Task<(string Output, bool IsError)> RunWorkflow(JsonElement rawSubtasks)
  {
      var allSubtasks = NormalizeSubtasks(rawSubtasks);
      List<string> subtasks = [.. allSubtasks.Take(maxTotalSubtasks)];
      var dropped = allSubtasks.Count - subtasks.Count;
      if (subtasks.Count == 0)
      {
          return ("Workflow error: no usable subtasks were provided.", true);
      }
      Console.Error.WriteLine($"[workflow] fanning out {subtasks.Count} agents");

      using SemaphoreSlim gate = new(maxConcurrent);
      async Task<string> RunOne(string prompt)
      {
          await gate.WaitAsync();
          try
          {
              return await Journaled(prompt, () => RunSubagent(prompt));
          }
          catch (Exception error)
          {
              // Isolation boundary: one bad subagent should not end the run.
              return $"(subagent failed: {error.GetType().Name}: {error.Message})";
          }
          finally
          {
              gate.Release();
          }
      }

      var results = await Task.WhenAll(subtasks.Select(RunOne));
      Console.Error.WriteLine($"[workflow] verifying {results.Length} results");
      var verdicts = await Task.WhenAll(subtasks.Zip(results, VerifyPromptFor).Select(RunOne));

      var joined = string.Join("\n\n", subtasks.Select((task, index) => $"""
          [agent {index + 1}: {task}]
          {results[index]}

          [verify {index + 1}]
          {verdicts[index]}
          """));
      if (dropped > 0)
      {
          joined = $"""
              (note: {dropped} subtasks beyond maxTotalSubtasks={maxTotalSubtasks} were not run; rerun them in a follow-up Workflow call)

              {joined}
              """;
      }
      return (joined, false);
  }
  ```

  ```go Go
  // normalizeSubtasks accepts the subtasks input in whatever shape the model emits: an
  // array, the array JSON-encoded as a single string, or a newline-separated list.
  func normalizeSubtasks(raw json.RawMessage) []string {
  	var tasks []string
  	if err := json.Unmarshal(raw, &tasks); err != nil {
  		var single string
  		if err := json.Unmarshal(raw, &single); err != nil {
  			return nil
  		}
  		if err := json.Unmarshal([]byte(single), &tasks); err != nil {
  			tasks = strings.Split(single, "\n")
  		}
  	}
  	cleaned := make([]string, 0, len(tasks))
  	for _, task := range tasks {
  		if trimmed := strings.TrimSpace(task); trimmed != "" {
  			cleaned = append(cleaned, trimmed)
  		}
  	}
  	return cleaned
  }

  func verifyPromptFor(subtask, result string) string {
  	return "Adversarially verify the subagent result below: try to REFUTE it. Re-derive the " +
  		"claims yourself with bash rather than trusting the result, and look for evidence " +
  		"that contradicts them. Default to refuted if uncertain. Call report_findings with " +
  		"summary 'refuted: <why>' or 'confirmed: <why>', citing the file:line or command " +
  		"output that decided it.\n\n" +
  		fmt.Sprintf(`Subtask: %s

  Result to verify:
  %s`, subtask, result)
  }

  // mapWithLimit runs task over items with at most limit goroutines in flight.
  func mapWithLimit(items []string, limit int, task func(string) string) []string {
  	results := make([]string, len(items))
  	semaphore := make(chan struct{}, limit)
  	var waitGroup sync.WaitGroup
  	for index, item := range items {
  		semaphore <- struct{}{}
  		waitGroup.Go(func() {
  			defer func() { <-semaphore }()
  			results[index] = task(item)
  		})
  	}
  	waitGroup.Wait()
  	return results
  }

  // runWorkflow runs subtasks as parallel subagents, then runs a second verification wave
  // over the results, and returns both. maxTotalSubtasks bounds how many the model can
  // queue; maxConcurrent bounds how many run at once.
  func runWorkflow(ctx context.Context, model string, rawSubtasks json.RawMessage) (string, bool) {
  	allSubtasks := normalizeSubtasks(rawSubtasks)
  	subtasks := allSubtasks[:min(len(allSubtasks), maxTotalSubtasks)]
  	dropped := len(allSubtasks) - len(subtasks)
  	if len(subtasks) == 0 {
  		return "Workflow error: no usable subtasks were provided.", true
  	}
  	fmt.Fprintf(os.Stderr, "[workflow] fanning out %d agents\n", len(subtasks))

  	runOne := func(prompt string) string {
  		report, err := journaled(prompt, func() (string, error) { return runSubagent(ctx, model, prompt) })
  		if err != nil {
  			// Isolation boundary: one bad subagent should not end the run.
  			return fmt.Sprintf("(subagent failed: %s)", err)
  		}
  		return report
  	}

  	results := mapWithLimit(subtasks, maxConcurrent, runOne)
  	fmt.Fprintf(os.Stderr, "[workflow] verifying %d results\n", len(results))
  	verifyPrompts := make([]string, len(subtasks))
  	for index, task := range subtasks {
  		verifyPrompts[index] = verifyPromptFor(task, results[index])
  	}
  	verdicts := mapWithLimit(verifyPrompts, maxConcurrent, runOne)

  	sections := make([]string, len(subtasks))
  	for index, task := range subtasks {
  		sections[index] = fmt.Sprintf(`[agent %d: %s]
  %s

  [verify %d]
  %s`,
  			index+1, task, results[index], index+1, verdicts[index])
  	}
  	joined := strings.Join(sections, "\n\n")
  	if dropped > 0 {
  		joined = fmt.Sprintf("(note: %d subtasks beyond maxTotalSubtasks=%d were not run; "+
  			"rerun them in a follow-up Workflow call)\n\n", dropped, maxTotalSubtasks) + joined
  	}
  	return joined, false
  }
  ```

  ```java Java
  // Accept the subtasks input in whatever shape the model emits: an array, the array
  // JSON-encoded as a single string, or a newline-separated list.
  List<String> normalizeSubtasks(JsonValue rawSubtasks) {
      List<String> tasks = switch (rawSubtasks) {
          case JsonArray array -> array.values().stream()
              .map(item -> item instanceof JsonString text ? text.value() : item.toString())
              .toList();
          case JsonString string -> parseSubtaskString(string.value());
          default -> List.of();
      };
      return tasks.stream()
          .filter(Objects::nonNull)
          .map(String::strip)
          .filter(task -> !task.isEmpty())
          .toList();
  }

  List<String> parseSubtaskString(String encoded) {
      try {
          String[] parsed = new ObjectMapper().readValue(encoded, String[].class);
          return parsed == null ? List.of() : Arrays.asList(parsed);
      } catch (JsonProcessingException _) {
          return encoded.lines().toList();
      }
  }

  String verifyPromptFor(String subtask, String result) {
      return """
          Adversarially verify the subagent result below: try to REFUTE it. Re-derive the \
          claims yourself with bash rather than trusting the result, and look for evidence \
          that contradicts them. Default to refuted if uncertain. Call report_findings with \
          summary 'refuted: <why>' or 'confirmed: <why>', citing the file:line or command \
          output that decided it.

          Subtask: %s

          Result to verify:
          %s""".formatted(subtask, result);
  }

  // invokeAll waits for every job, so each future is finished when it is read here.
  List<String> runAll(ExecutorService pool, List<String> prompts, Model model) throws InterruptedException {
      List<Callable<String>> jobs = prompts.stream()
          .<Callable<String>>map(prompt -> () -> journaled(prompt, () -> runSubagent(model, prompt)))
          .toList();
      return pool.invokeAll(jobs).stream()
          .map(future -> switch (future.state()) {
              case SUCCESS -> future.resultNow();
              // Isolation boundary: one bad subagent should not end the run.
              case FAILED -> "(subagent failed: " + future.exceptionNow() + ")";
              case CANCELLED, RUNNING -> "(subagent failed: cancelled)";
          })
          .toList();
  }

  // Run subtasks as parallel subagents, then run a second verification wave over
  // the results, and return both. MAX_TOTAL_SUBTASKS bounds how many the model can
  // queue; MAX_CONCURRENT bounds how many run at once.
  ToolOutput runWorkflow(Model model, JsonValue rawSubtasks) throws InterruptedException {
      List<String> allSubtasks = normalizeSubtasks(rawSubtasks);
      List<String> subtasks = allSubtasks.stream().limit(MAX_TOTAL_SUBTASKS).toList();
      int dropped = allSubtasks.size() - subtasks.size();
      if (subtasks.isEmpty()) {
          return new ToolOutput("Workflow error: no usable subtasks were provided.", true);
      }
      System.err.println("[workflow] fanning out " + subtasks.size() + " agents");

      List<String> results;
      List<String> verdicts;
      try (ExecutorService pool = Executors.newFixedThreadPool(MAX_CONCURRENT, Thread.ofVirtual().factory())) {
          results = runAll(pool, subtasks, model);
          System.err.println("[workflow] verifying " + results.size() + " results");
          List<String> verifyPrompts = IntStream.range(0, subtasks.size())
              .mapToObj(index -> verifyPromptFor(subtasks.get(index), results.get(index)))
              .toList();
          verdicts = runAll(pool, verifyPrompts, model);
      }
      String joined = IntStream.range(0, subtasks.size())
          .mapToObj(index -> """
              [agent %d: %s]
              %s

              [verify %d]
              %s""".formatted(index + 1, subtasks.get(index), results.get(index), index + 1, verdicts.get(index)))
          .collect(Collectors.joining("\n\n"));
      if (dropped > 0) {
          joined = """
              (note: %d subtasks beyond MAX_TOTAL_SUBTASKS=%d were not run; rerun them in a follow-up Workflow call)

              %s""".formatted(dropped, MAX_TOTAL_SUBTASKS, joined);
      }
      return new ToolOutput(joined, false);
  }
  ```

  ```php PHP
  /**
   * Accept the subtasks input in whatever shape the model emits: an array, the array
   * JSON-encoded as a single string, or a newline-separated list.
   */
  function normalizeSubtasks(mixed $raw): array
  {
      if (is_string($raw)) {
          try {
              $raw = json_decode($raw, true, flags: JSON_THROW_ON_ERROR);
          } catch (\JsonException) {
              $raw = str_contains($raw, "\n") ? explode("\n", $raw) : [$raw];
          }
      }
      if (!is_array($raw)) {
          return [];
      }
      $tasks = array_map('trim', array_filter($raw, 'is_string'));
      return array_values(array_filter($tasks, fn ($task) => $task !== ''));
  }

  function verifyPromptFor(string $subtask, string $result): string
  {
      return 'Adversarially verify the subagent result below: try to REFUTE it. Re-derive the '
          . 'claims yourself with bash rather than trusting the result, and look for evidence '
          . 'that contradicts them. Default to refuted if uncertain. Call report_findings with '
          . "summary 'refuted: <why>' or 'confirmed: <why>', citing the file:line or command "
          . "output that decided it.\n\n"
          . <<<PROMPT
              Subtask: {$subtask}

              Result to verify:
              {$result}
              PROMPT;
  }

  /**
   * Run subtasks through the journal, then run a second verification wave over the
   * results, and return both. PHP's standard runtime has no lightweight thread pool,
   * so both waves run sequentially here (MAX_CONCURRENT is unused); the SDK examples
   * in other languages fan them out in parallel.
   */
  function runWorkflow(Client $client, string $model, mixed $rawSubtasks): array
  {
      $allSubtasks = normalizeSubtasks($rawSubtasks);
      $subtasks = array_slice($allSubtasks, 0, MAX_TOTAL_SUBTASKS);
      $dropped = count($allSubtasks) - count($subtasks);
      if ($subtasks === []) {
          return ['Workflow error: no usable subtasks were provided.', true];
      }
      fwrite(STDERR, '[workflow] running ' . count($subtasks) . " agents\n");

      $runOne = function (string $prompt) use ($client, $model): string {
          try {
              return journaled($prompt, fn () => runSubagent($client, $model, $prompt));
          } catch (\Throwable $error) {
              // Isolation boundary: one bad subagent should not end the run.
              return '(subagent failed: ' . $error::class . ': ' . $error->getMessage() . ')';
          }
      };

      $results = array_map($runOne, $subtasks);
      fwrite(STDERR, '[workflow] verifying ' . count($results) . " results\n");
      $verifyPrompts = array_map(verifyPromptFor(...), $subtasks, $results);
      $verdicts = array_map($runOne, $verifyPrompts);

      $sections = [];
      foreach ($subtasks as $index => $task) {
          $sections[] = '[agent ' . ($index + 1) . ": {$task}]\n{$results[$index]}"
              . "\n\n[verify " . ($index + 1) . "]\n{$verdicts[$index]}";
      }
      $joined = implode("\n\n", $sections);
      if ($dropped > 0) {
          $joined = '(note: ' . $dropped . ' subtasks beyond MAX_TOTAL_SUBTASKS=' . MAX_TOTAL_SUBTASKS
              . " were not run; rerun them in a follow-up Workflow call)\n\n" . $joined;
      }
      return [$joined, false];
  }
  ```

  ```ruby Ruby
  # Accept the subtasks input in whatever shape the model emits: an array, the array
  # JSON-encoded as a single string, or a newline-separated list.
  def normalize_subtasks(raw)
    if raw.is_a?(String)
      begin
        raw = JSON.parse(raw)
      rescue JSON::ParserError
        raw = raw.include?("\n") ? raw.split("\n") : [raw]
      end
    end
    return [] unless raw.is_a?(Array)
    raw.select { |task| task.is_a?(String) }.map(&:strip).reject(&:empty?)
  end

  # Build the second-wave prompt that asks a fresh subagent to refute a first-wave result.
  def verify_prompt_for(subtask, result)
    "Adversarially verify the subagent result below: try to REFUTE it. Re-derive the " \
      "claims yourself with bash rather than trusting the result, and look for evidence " \
      "that contradicts them. Default to refuted if uncertain. Call report_findings with " \
      "summary 'refuted: <why>' or 'confirmed: <why>', citing the file:line or command " \
      "output that decided it.\n\n" +
      <<~PROMPT.chomp
        Subtask: #{subtask}

        Result to verify:
        #{result}
      PROMPT
  end

  # Map with a concurrency limit: at most `limit` threads are in flight at once.
  # Results are stored by index, so they come back in input order.
  def map_with_limit(items, limit)
    results = Array.new(items.length)
    queue = Queue.new
    items.each_with_index { |item, index| queue << [index, item] }
    workers = Array.new([limit, items.length].min) do
      Thread.new do
        until queue.empty?
          # The non-blocking pop raises if another worker took the last item first.
          index, item = queue.pop(true) rescue break
          results[index] = yield item
        end
      end
    end
    workers.each(&:join)
    results
  end

  # Run subtasks as parallel subagents, then run a second verification wave over
  # the results, and return both. MAX_TOTAL_SUBTASKS bounds how many the model can
  # queue; MAX_CONCURRENT bounds how many run at once.
  def run_workflow(model, raw_subtasks)
    all_subtasks = normalize_subtasks(raw_subtasks)
    subtasks = all_subtasks.first(MAX_TOTAL_SUBTASKS)
    dropped = all_subtasks.length - subtasks.length
    return ["Workflow error: no usable subtasks were provided.", true] if subtasks.empty?

    warn "[workflow] fanning out #{subtasks.length} agents"
    run_one = lambda do |prompt|
      journaled(prompt) { run_subagent(model, prompt) }
    rescue => error # isolation boundary: one bad subagent should not end the run
      "(subagent failed: #{error.class}: #{error.message})"
    end

    results = map_with_limit(subtasks, MAX_CONCURRENT, &run_one)
    warn "[workflow] verifying #{results.length} results"
    verify_prompts = subtasks.zip(results).map { |task, result| verify_prompt_for(task, result) }
    verdicts = map_with_limit(verify_prompts, MAX_CONCURRENT, &run_one)

    joined = subtasks.each_with_index.map do |task, index|
      <<~ENTRY.chomp
        [agent #{index + 1}: #{task}]
        #{results[index]}

        [verify #{index + 1}]
        #{verdicts[index]}
      ENTRY
    end.join("\n\n")
    if dropped > 0
      joined =
        "(note: #{dropped} subtasks beyond MAX_TOTAL_SUBTASKS=#{MAX_TOTAL_SUBTASKS} were not " \
        "run; rerun them in a follow-up Workflow call)\n\n#{joined}"
    end
    [joined, false]
  end
  ```

  ```rust Rust
  /// Accepts the subtasks input in whatever shape the model emits: an array, the array
  /// JSON-encoded as a single string, or a newline-separated list.
  fn normalize_subtasks(raw: &Value) -> Vec<String> {
      let tasks: Vec<&str> = match raw {
          Value::Array(items) => items.iter().filter_map(Value::as_str).collect(),
          Value::String(text) => match serde_json::from_str(text) {
              Ok(decoded) => return normalize_subtasks(&decoded),
              Err(_) => text.lines().collect(),
          },
          _ => Vec::new(),
      };
      tasks
          .into_iter()
          .map(|task| task.trim().to_owned())
          .filter(|task| !task.is_empty())
          .collect()
  }

  /// Builds the second-wave prompt that asks a fresh subagent to refute a first-wave result.
  fn verify_prompt_for(subtask: &str, result: &str) -> String {
      format!(
          "Adversarially verify the subagent result below: try to REFUTE it. Re-derive the \
           claims yourself with bash rather than trusting the result, and look for evidence \
           that contradicts them. Default to refuted if uncertain. Call report_findings with \
           summary 'refuted: <why>' or 'confirmed: <why>', citing the file:line or command \
           output that decided it.

  Subtask: {subtask}

  Result to verify:
  {result}"
      )
  }

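  /// Runs one subagent per prompt, at most MAX_CONCURRENT at a time, and returns the
  /// results in prompt order.
  async fn run_wave(client: &Client, prompts: &[String]) -> Vec<String> {
      stream::iter(prompts)
          .map(|prompt| journaled(prompt, run_subagent(client, prompt)))
          .buffered(MAX_CONCURRENT)
          // Isolation boundary: one failed subagent should not end the run.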
          .map(|result| result.unwrap_or_else(|error| format!("(subagent failed: {error})")))
          .collect()
          .await
  }

  /// Runs subtasks as parallel subagents, then runs a second verification wave over
  /// the results, and returns both. MAX_TOTAL_SUBTASKS bounds how many the model can
  /// queue; MAX_CONCURRENT bounds how many run at once.
  async fn run_workflow(client: &Client, call: &ToolUseBlock) -> ToolResultBlockParam {
      let mut subtasks = normalize_subtasks(&call.input["subtasks"]);
      let limit = *MAX_TOTAL_SUBTASKS;
      let dropped = subtasks.len().saturating_sub(limit);
      subtasks.truncate(limit);
      if subtasks.is_empty() {
          return call.error_result("Workflow error: no usable subtasks were provided.");
      }
      eprintln!("[workflow] fanning out {} agents", subtasks.len());
      let results = run_wave(client, &subtasks).await;

      eprintln!("[workflow] verifying {} results", results.len());
      let verify_prompts: Vec<_> = subtasks
          .iter()
          .zip(&results)
          .map(|(task, result)| verify_prompt_for(task, result))
          .collect();
      let verdicts = run_wave(client, &verify_prompts).await;

      let mut sections = Vec::new();
      if dropped > 0 {
          sections.push(format!(
              "(note: {dropped} subtasks beyond MAX_TOTAL_SUBTASKS={limit} were not \
               run; rerun them in a follow-up Workflow call)"
          ));
      }
      for (index, task) in subtasks.iter().enumerate() {
          let number = index + 1;
          sections.push(format!("[agent {number}: {task}]\n{}", results[index]));
          sections.push(format!("[verify {number}]\n{}", verdicts[index]));
      }
      call.result(sections.join("\n\n"))
  }
  ```
</CodeGroup>
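
To see how the two caps, the failure isolation, and the verification wave interact without spending tokens, you can run a minimal offline sketch like this one. `fake_subagent` and `two_wave` are hypothetical names, the constant values are assumptions chosen to keep the output short, and the sketch leaves out the journal and the full verification prompt.

```python
from concurrent.futures import ThreadPoolExecutor

MAX_CONCURRENT = 2  # assumed value for illustration
MAX_TOTAL_SUBTASKS = 3  # assumed value for illustration


def fake_subagent(prompt: str) -> str:
    """Hypothetical stand-in for a real subagent conversation."""
    if prompt == "crash":
        raise RuntimeError("simulated failure")
    return f"done: {prompt}"


def run_one(prompt: str) -> str:
    try:
        return fake_subagent(prompt)
    except Exception as error:  # isolation boundary: report the failure as text
        return f"(subagent failed: {type(error).__name__}: {error})"


def two_wave(all_subtasks: list[str]) -> tuple[list[str], list[str], int]:
    """Hypothetical helper: run the capped subtasks, then verify each result."""
    subtasks = all_subtasks[:MAX_TOTAL_SUBTASKS]  # caps how many are queued
    dropped = len(all_subtasks) - len(subtasks)
    with ThreadPoolExecutor(max_workers=MAX_CONCURRENT) as pool:  # caps how many run at once
        # map() yields in input order, so results line up with subtasks by index.
        results = list(pool.map(run_one, subtasks))
        verdicts = list(pool.map(run_one, [f"verify {result}" for result in results]))
    return results, verdicts, dropped


results, verdicts, dropped = two_wave(["auth", "crash", "tests", "docs"])
print(results)
# ['done: auth', '(subagent failed: RuntimeError: simulated failure)', 'done: tests']
print(dropped)  # 1
```

Every result gets its own verifier, including a failed one, so a Workflow call that runs n subtasks can start up to 2n subagent conversations.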

## Toggle the mode with mid-conversation system messages

On each turn, the agent appends the user’s message first, then the system message that is due, if any: the exit notice, the full mode text on entry, or the periodic refresher. Appending the system message after the user turn leaves the cached prefix ahead of it unchanged and satisfies the placement rule that a system message must follow a user turn.
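
The reminder schedule is easier to follow on its own. This minimal sketch traces which system message each turn carries, with no API calls. `ReminderSchedule` and `send` are hypothetical names, the short strings stand in for the full mode texts, and the refresher interval of 3 is an assumed value.

```python
TURNS_BETWEEN_REFRESHERS = 3  # assumed value for illustration


class ReminderSchedule:
    """Hypothetical helper that isolates the mode-reminder bookkeeping."""

    def __init__(self) -> None:
        self.mode_on = True
        self.announced = False
        self.exit_pending = False
        self.turns_since_reminder = 0

    def set_mode(self, mode_on: bool) -> None:
        if mode_on != self.mode_on:
            # An exit notice is owed only if the model was told the mode was on.
            self.exit_pending = not mode_on and self.announced
            self.mode_on = mode_on

    def messages_for_turn(self, user_input: str) -> list[dict]:
        batch = [{"role": "user", "content": user_input}]  # the user turn comes first
        if self.exit_pending:
            self.exit_pending = self.announced = False
            batch.append({"role": "system", "content": "exit"})
        elif self.mode_on and not self.announced:
            self.announced, self.turns_since_reminder = True, 0
            batch.append({"role": "system", "content": "enter"})
        elif self.mode_on and self.turns_since_reminder >= TURNS_BETWEEN_REFRESHERS:
            self.turns_since_reminder = 0
            batch.append({"role": "system", "content": "refresh"})
        self.turns_since_reminder += 1
        return batch


schedule = ReminderSchedule()
history: list[dict] = []  # append-only; assistant replies are omitted here
trace = []


def send(text: str) -> None:
    """Hypothetical helper: record the system message (or None) sent with this turn."""
    batch = schedule.messages_for_turn(text)
    history.extend(batch)
    trace.append(batch[1]["content"] if len(batch) > 1 else None)


for number in range(4):
    send(f"question {number}")
schedule.set_mode(False)
send("mode is now off")
send("still off")
schedule.set_mode(True)
send("mode is back on")
schedule.set_mode(False)
schedule.set_mode(True)  # toggled off and on again before the next turn
send("no notice owed")
print(trace)
# ['enter', None, None, 'refresh', 'exit', None, 'enter', None]
```

The last turn carries no notice: the mode was switched off and back on before the exit notice was delivered, so from the model’s point of view it never changed.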

<CodeGroup>
  ```bash cURL
  # One turn with the mode on. The response stops at the first tool call. This request
  # shortens the Workflow description (the quality patterns the system message mentions
  # are omitted) and leaves out the agent loop that runs tool calls and fans out
  # subagents. To run the full example, use the Anthropic SDK.
  curl --fail-with-body -sS https://api.anthropic.com/v1/messages \
    -H "x-api-key: $ANTHROPIC_API_KEY" \
    -H "anthropic-version: 2026-10-21" \
    -H "content-type: application/json" \
    -d '{
      "model": "claude-opus-5-6",
      "max_tokens": 64000,
      "system": "You are a helpful general-purpose agent. Answer the request from the user directly.",
      "output_config": {"effort": "xhigh"},
      "tools": [
        {
          "name": "Workflow",
          "description": "Orchestrate a multiagent workflow: split a large task into independent subtasks and run them as parallel agents, then collect their results. Opt-in: only use this tool when the user explicitly asks for a workflow, or when a system message confirms that orchestration mode is on. Granularity: scope each subtask to a distinct concern rather than per line or file section; a review of a small module rarely needs more than about ten. Standing consent: while a system message confirms orchestration mode is on, author and run a workflow for every substantive task by default; work solo only on conversational turns or trivial mechanical edits.",
          "input_schema": {
            "type": "object",
            "properties": {
              "subtasks": {
                "type": "array",
                "items": {"type": "string"},
                "description": "Independent subtask prompts to run as parallel agents"
              }
            },
            "required": ["subtasks"]
          }
        },
        {"type": "bash_20250124", "name": "bash"}
      ],
      "messages": [
        {
          "role": "user",
          "content": "Explore the current directory, then give a thorough review: what it does, code-quality issues, and concrete improvements."
        },
        {
          "role": "system",
          "content": "Orchestration mode is on: optimize for the most exhaustive, correct answer rather than the fastest one. Use the Workflow tool on every substantive task, sized to the natural decomposition of the problem rather than the maximum the tool allows. See the description of the Workflow tool for standing consent, granularity guidance, and quality patterns. Work solo only on conversational or trivial turns."
        }
      ]
    }'
  ```

  ```bash CLI
  # One turn with the mode on. The response stops at the first tool call. This request
  # shortens the Workflow description (the quality patterns the system message mentions
  # are omitted) and leaves out the agent loop that runs tool calls and fans out
  # subagents. To run the full example, use the Anthropic SDK.
  ant messages create <<'YAML'
  model: claude-opus-5-6
  max_tokens: 64000
  system: You are a helpful general-purpose agent. Answer the user's request directly.
  output_config: {effort: xhigh}
  tools:
    - name: Workflow
      description: >-
        Orchestrate a multiagent workflow: split a large task into independent
        subtasks and run them as parallel agents, then collect their results.
        Opt-in: only use this tool when the user explicitly asks for a workflow,
        or when a system message confirms that orchestration mode is on.
        Granularity: scope each subtask to a distinct concern rather than per
        line or file section; a review of a small module rarely needs more than
        about ten. Standing consent: while a system message confirms
        orchestration mode is on, author and run a workflow for every
        substantive task by default; work solo only on conversational turns or
        trivial mechanical edits.
      input_schema:
        type: object
        properties:
          subtasks:
            type: array
            items: {type: string}
            description: Independent subtask prompts to run as parallel agents
        required: [subtasks]
    - {type: bash_20250124, name: bash}
  messages:
    - role: user
      content: >-
        Explore the current directory, then give a thorough review: what it
        does, code-quality issues, and concrete improvements.
    - role: system
      content: >-
        Orchestration mode is on: optimize for the most exhaustive, correct
        answer rather than the fastest one. Use the Workflow tool on every
        substantive task, sized to the problem's natural decomposition rather
        than the maximum the tool allows. See the Workflow tool's description
        for standing consent, granularity guidance, and quality patterns. Work
        solo only on conversational or trivial turns.
  YAML
  ```

  ```python Python
  class ModeAgent:
      """An agent loop whose orchestration mode is toggled with mid-conversation system messages."""

      def __init__(self, model: str, mode_on: bool = True):
          self.model = model
          self.mode_on = mode_on
          self.messages: list[dict] = []
          self._mode_announced = False
          self._exit_pending = False
          self._turns_since_reminder = 0

      def set_mode(self, mode_on: bool) -> None:
          """Turn the mode on or off. The notice is delivered with the next user turn."""
          if mode_on == self.mode_on:
              return
          # An exit notice is owed only if the model was told the mode was on.
          if not mode_on:
              if self._mode_announced:
                  self._exit_pending = True
          else:
              self._exit_pending = False
          self.mode_on = mode_on

      def _due_system_messages(self) -> list[dict]:
          """System messages owed on this turn: an exit notice, the full mode text on entry,
          or a one-line refresher every TURNS_BETWEEN_REFRESHERS user turns."""
          due = []
          if self._exit_pending:
              self._exit_pending = False
              self._mode_announced = False
              due.append({"role": "system", "content": MODE_EXIT})
          if self.mode_on:
              if not self._mode_announced:
                  self._mode_announced = True
                  self._turns_since_reminder = 0
                  due.append({"role": "system", "content": MODE_ENTER})
              elif self._turns_since_reminder >= TURNS_BETWEEN_REFRESHERS:
                  self._turns_since_reminder = 0
                  due.append({"role": "system", "content": MODE_REFRESH})
          return due

      def turn(self, user_input: str) -> str:
          """Send one user turn through the loop, running tool calls until the model stops."""
          # Mid-conversation system messages follow the user turn they apply to, which keeps
          # the cached prefix ahead of them untouched.
          self.messages.append({"role": "user", "content": user_input})
          self.messages.extend(self._due_system_messages())
          self._turns_since_reminder += 1

          for _ in range(MAX_MAIN_TURNS):
              with client.messages.stream(
                  model=self.model,
                  max_tokens=64000,
                  system=SYSTEM_PROMPT,  # static for the whole session
                  output_config={"effort": EFFORT},
                  tools=[WORKFLOW_TOOL, BASH_TOOL],
                  messages=self.messages,
                  timeout=REQUEST_TIMEOUT_SECONDS,
              ) as stream:
                  response = stream.get_final_message()
              self.messages.append({"role": "assistant", "content": response.content})

              if response.stop_reason == "pause_turn":
                  continue
              calls = any(block.type == "tool_use" for block in response.content)
              # No tool calls to answer: return the text, which is partial after max_tokens.
              if response.stop_reason not in ("tool_use", "max_tokens") or not calls:
                  text = "".join(
                      block.text for block in response.content if block.type == "text"
                  )
                  return text

              tool_results = []
              for block in response.content:
                  if block.type != "tool_use":
                      continue
                  match block.name:
                      # The input may be truncated, so report an error instead of running it.
                      case _ if response.stop_reason == "max_tokens":
                          output, is_error = "cut off at max_tokens, so not run", True
                      case "Workflow":
                          output, is_error = run_workflow(
                              self.model, block.input.get("subtasks", [])
                          )
                      case "bash":
                          output, is_error = handle_bash_block(block)
                      case _:
                          output, is_error = f"unknown tool: {block.name}", True
                  tool_results.append(
                      {
                          "type": "tool_result",
                          "tool_use_id": block.id,
                          "content": output,
                          "is_error": is_error,
                      }
                  )
              self.messages.append({"role": "user", "content": tool_results})
          return "(hit the main loop turn limit before finishing)"
  ```

  ```typescript TypeScript
  // An agent loop whose orchestration mode is toggled with mid-conversation system messages.
  class ModeAgent {
    readonly #model: string;
    readonly #messages: Anthropic.MessageParam[] = [];
    #modeOn: boolean;
    #modeAnnounced = false;
    #exitPending = false;
    #turnsSinceReminder = 0;

    constructor(model: string, modeOn = true) {
      this.#model = model;
      this.#modeOn = modeOn;
    }

    // Turn the mode on or off. The notice is delivered with the next user turn.
    setMode(modeOn: boolean): void {
      if (modeOn === this.#modeOn) {
        return;
      }
      // An exit notice is owed only if the model was told the mode was on.
      this.#exitPending = !modeOn && this.#modeAnnounced;
      this.#modeOn = modeOn;
    }

    // System messages owed on this turn: an exit notice, the full mode text on entry,
    // or a one-line refresher every TURNS_BETWEEN_REFRESHERS user turns.
    #dueSystemMessages(): Anthropic.MessageParam[] {
      const due: Anthropic.MessageParam[] = [];
      if (this.#exitPending) {
        this.#exitPending = false;
        this.#modeAnnounced = false;
        due.push({ role: "system", content: MODE_EXIT });
      }
      if (this.#modeOn) {
        if (!this.#modeAnnounced) {
          this.#modeAnnounced = true;
          this.#turnsSinceReminder = 0;
          due.push({ role: "system", content: MODE_ENTER });
        } else if (this.#turnsSinceReminder >= TURNS_BETWEEN_REFRESHERS) {
          this.#turnsSinceReminder = 0;
          due.push({ role: "system", content: MODE_REFRESH });
        }
      }
      return due;
    }

    // Send one user turn through the loop, running tool calls until the model stops.
    async turn(userInput: string): Promise<string> {
      // Mid-conversation system messages follow the user turn they apply to, which keeps
      // the cached prefix ahead of them untouched.
      this.#messages.push({ role: "user", content: userInput }, ...this.#dueSystemMessages());
      this.#turnsSinceReminder += 1;

      for (let turn = 0; turn < MAX_MAIN_TURNS; turn++) {
        const response = await client.messages
          .stream(
            {
              model: this.#model,
              max_tokens: 64000,
              system: SYSTEM_PROMPT, // static for the whole session
              output_config: { effort: EFFORT },
              tools: [WORKFLOW_TOOL, BASH_TOOL],
              messages: this.#messages
            },
            { signal: AbortSignal.timeout(REQUEST_TIMEOUT_SECONDS * 1000) }
          )
          .finalMessage();
        this.#messages.push({ role: "assistant", content: response.content });

        if (response.stop_reason === "pause_turn") {
          continue;
        }
        const calls = response.content.some((block) => block.type === "tool_use");
        if (
          (response.stop_reason !== "tool_use" && response.stop_reason !== "max_tokens") ||
          !calls
        ) {
          const text = response.content
            .flatMap((block) => (block.type === "text" ? [block.text] : []))
            .join("");
          return text;
        }

        const toolResults: Anthropic.ToolResultBlockParam[] = [];
        for (const block of response.content) {
          if (block.type !== "tool_use") {
            continue;
          }
          // The input may be truncated, so report an error instead of running it.
          if (response.stop_reason === "max_tokens") {
            toolResults.push({
              type: "tool_result",
              tool_use_id: block.id,
              content: "cut off at max_tokens, so not run",
              is_error: true
            });
            continue;
          }
          let outcome: ToolOutcome;
          switch (block.name) {
            case "Workflow": {
              const { subtasks } = block.input as { subtasks?: unknown };
              outcome = await runWorkflow(this.#model, subtasks);
              break;
            }
            case "bash":
              outcome = await handleBashBlock(block);
              break;
            default:
              outcome = { output: `unknown tool: ${block.name}`, isError: true };
          }
          toolResults.push({
            type: "tool_result",
            tool_use_id: block.id,
            content: outcome.output,
            is_error: outcome.isError
          });
        }
        this.#messages.push({ role: "user", content: toolResults });
      }
      return "(hit the main loop turn limit before finishing)";
    }
  }
  ```

  ```csharp C#
  // An agent loop whose orchestration mode is toggled with mid-conversation system messages.
  List<MessageParam> messages = [];
  var modeOn = true;
  var modeAnnounced = false;
  var exitPending = false;
  var turnsSinceReminder = 0;

  // Turn the mode on or off. The notice is delivered with the next user turn.
  void SetMode(bool nextModeOn)
  {
      if (nextModeOn == modeOn)
      {
          return;
      }
      // An exit notice is owed only if the model was told the mode was on.
      exitPending = !nextModeOn && modeAnnounced;
      modeOn = nextModeOn;
  }

  MessageParam SystemMessage(string content) => new SystemMessageParam { Content = content };

  // System messages owed on this turn: an exit notice, the full mode text on entry,
  // or a one-line refresher every turnsBetweenRefreshers user turns.
  List<MessageParam> DueSystemMessages()
  {
      List<MessageParam> due = [];
      if (exitPending)
      {
          exitPending = false;
          modeAnnounced = false;
          due.Add(SystemMessage(modeExit));
      }
      if (modeOn)
      {
          if (!modeAnnounced)
          {
              modeAnnounced = true;
              turnsSinceReminder = 0;
              due.Add(SystemMessage(modeEnter));
          }
          else if (turnsSinceReminder >= turnsBetweenRefreshers)
          {
              turnsSinceReminder = 0;
              due.Add(SystemMessage(modeRefresh));
          }
      }
      return due;
  }

  // Send one user turn through the loop, running tool calls until the model stops.
  async Task<string> Turn(string userInput)
  {
      // Mid-conversation system messages follow the user turn they apply to, which keeps
      // the cached prefix ahead of them untouched.
      messages.Add(new UserMessageParam { Content = userInput });
      messages.AddRange(DueSystemMessages());
      turnsSinceReminder++;

      for (var turn = 0; turn < maxMainTurns; turn++)
      {
          using var deadline = new CancellationTokenSource(TimeSpan.FromSeconds(requestTimeoutSeconds));
          var response = await client.Messages.CreateStreaming(new MessageCreateParams
          {
              Model = model,
              MaxTokens = 64000,
              System = systemPrompt, // static for the whole session
              OutputConfig = new OutputConfig { Effort = effort },
              Tools = [workflowTool, bashTool],
              Messages = messages,
          }, cancellationToken: deadline.Token).Aggregate();
          messages.Add(new AssistantMessageParam
          {
              Content = response.Content.Select(block => new ContentBlockParam(block.Json)).ToList(),
          });

          if (response.StopReason == StopReason.PauseTurn)
          {
              continue;
          }
          var calls = response.Content.Any(block => block.TryPickToolUse(out _));
          if ((response.StopReason != StopReason.ToolUse && response.StopReason != StopReason.MaxTokens) || !calls)
          {
              var text = string.Concat(
                  response.Content.Select(block => block.TryPickText(out var textBlock) ? textBlock.Text : ""));
              return text;
          }

          List<ContentBlockParam> toolResults = [];
          foreach (var block in response.Content)
          {
              if (!block.TryPickToolUse(out var toolUse))
              {
                  continue;
              }
              var (output, isError) = toolUse.Name switch
              {
                  // The input may be truncated, so report an error instead of running it.
                  _ when response.StopReason == StopReason.MaxTokens => ("cut off at max_tokens, so not run", true),
                  "Workflow" => await RunWorkflow(toolUse.Input.GetValueOrDefault("subtasks")),
                  "bash" => await HandleBashBlock(toolUse),
                  _ => ($"unknown tool: {toolUse.Name}", true),
              };
              toolResults.Add(new ToolResultBlockParam(toolUse.ID) { Content = output, IsError = isError });
          }
          messages.Add(new UserMessageParam { Content = toolResults });
      }
      return "(hit the main loop turn limit before finishing)";
  }
  ```

  ```go Go
  // modeAgent is an agent loop whose orchestration mode is toggled with mid-conversation
  // system messages.
  type modeAgent struct {
  	model              string
  	modeOn             bool
  	messages           []anthropic.MessageParam
  	modeAnnounced      bool
  	exitPending        bool
  	turnsSinceReminder int
  }

  // newModeAgent returns an agent that starts with the mode on.
  func newModeAgent(model string) *modeAgent {
  	return &modeAgent{model: model, modeOn: true}
  }

  // setMode turns the mode on or off. The notice is delivered with the next user turn:
  // an exit notice is owed only if the model was told the mode was on.
  func (agent *modeAgent) setMode(modeOn bool) {
  	if modeOn == agent.modeOn {
  		return
  	}
  	if !modeOn {
  		if agent.modeAnnounced {
  			agent.exitPending = true
  		}
  	} else {
  		agent.exitPending = false
  	}
  	agent.modeOn = modeOn
  }

  // dueSystemMessages returns the system messages owed on this turn: an exit notice, the
  // full mode text on entry, or a one-line refresher every turnsBetweenRefreshers user turns.
  func (agent *modeAgent) dueSystemMessages() []anthropic.MessageParam {
  	systemMessage := func(content string) anthropic.MessageParam {
  		return anthropic.MessageParam{OfSystem: &anthropic.SystemMessageParam{
  			Content: []anthropic.TextBlockParam{{Text: content}},
  		}}
  	}
  	var due []anthropic.MessageParam
  	if agent.exitPending {
  		agent.exitPending = false
  		agent.modeAnnounced = false
  		due = append(due, systemMessage(modeExit))
  	}
  	if agent.modeOn {
  		if !agent.modeAnnounced {
  			agent.modeAnnounced = true
  			agent.turnsSinceReminder = 0
  			due = append(due, systemMessage(modeEnter))
  		} else if agent.turnsSinceReminder >= turnsBetweenRefreshers {
  			agent.turnsSinceReminder = 0
  			due = append(due, systemMessage(modeRefresh))
  		}
  	}
  	return due
  }

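  // turn sends one user turn through the loop, running tool calls until the model stops.
  // Tool calls in a response cut off at max_tokens may have truncated input, so they are
  // answered with an error instead of being run.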
  func (agent *modeAgent) turn(ctx context.Context, userInput string) (string, error) {
  	// Mid-conversation system messages follow the user turn they apply to, which keeps
  	// the cached prefix ahead of them untouched.
  	agent.messages = append(agent.messages, anthropic.NewUserMessage(anthropic.NewTextBlock(userInput)))
  	agent.messages = append(agent.messages, agent.dueSystemMessages()...)
  	agent.turnsSinceReminder++

  	for range maxMainTurns {
  		response, err := streamMessage(ctx, anthropic.MessageNewParams{
  			Model:        agent.model,
  			MaxTokens:    64000,
  			System:       []anthropic.TextBlockParam{{Text: systemPrompt}}, // static for the whole session
  			OutputConfig: anthropic.OutputConfigParam{Effort: effort},
  			Tools:        []anthropic.ToolUnionParam{workflowTool, bashTool},
  			Messages:     agent.messages,
  		})
  		if err != nil {
  			return "", err
  		}
  		agent.messages = append(agent.messages, response.ToParam())

  		switch response.StopReason {
  		case anthropic.StopReasonPauseTurn:
  			continue
  		case anthropic.StopReasonToolUse, anthropic.StopReasonMaxTokens:
  		default:
  			return textOf(response), nil
  		}

  		var toolResults []anthropic.ContentBlockParamUnion
  		for _, block := range response.Content {
  			toolUse, ok := block.AsAny().(anthropic.ToolUseBlock)
  			if !ok {
  				continue
  			}
  			if response.StopReason == anthropic.StopReasonMaxTokens {
  				toolResults = append(toolResults, anthropic.NewToolResultBlock(toolUse.ID, "cut off at max_tokens, so not run", true))
  				continue
  			}
  			var output string
  			var isError bool
  			switch toolUse.Name {
  			case "Workflow":
  				var input struct {
  					Subtasks json.RawMessage `json:"subtasks"`
  				}
  				if err := json.Unmarshal(toolUse.Input, &input); err != nil {
  					output, isError = fmt.Sprintf("Workflow error: could not parse input: %s", err), true
  				} else {
  					output, isError = runWorkflow(ctx, agent.model, input.Subtasks)
  				}
  			case "bash":
  				output, isError = handleBashBlock(ctx, toolUse)
  			default:
  				output, isError = "unknown tool: "+toolUse.Name, true
  			}
  			toolResults = append(toolResults, anthropic.NewToolResultBlock(toolUse.ID, output, isError))
  		}
  		if len(toolResults) == 0 {
  			return textOf(response), nil
  		}
  		agent.messages = append(agent.messages, anthropic.NewUserMessage(toolResults...))
  	}
  	return "(hit the main loop turn limit before finishing)", nil
  }
  ```

  ```java Java
  // An agent loop whose orchestration mode is toggled with mid-conversation system messages.
  class ModeAgent {
      private final Model model;
      private final List<MessageParam> messages = new ArrayList<>();
      private boolean modeOn;
      private boolean modeAnnounced;
      private boolean exitPending;
      private int turnsSinceReminder;

      ModeAgent(Model model) {
          this(model, true);
      }

      ModeAgent(Model model, boolean modeOn) {
          this.model = model;
          this.modeOn = modeOn;
      }

      // Turn the mode on or off. The notice is delivered with the next user turn:
      // an exit notice is owed only if the model was told the mode was on.
      void setMode(boolean modeOn) {
          if (modeOn == this.modeOn) {
              return;
          }
          exitPending = !modeOn && modeAnnounced;
          this.modeOn = modeOn;
      }

      // System messages owed on this turn: an exit notice, the full mode text on entry,
      // or a one-line refresher every TURNS_BETWEEN_REFRESHERS user turns.
      private List<MessageParam> dueSystemMessages() {
          List<MessageParam> due = new ArrayList<>();
          if (exitPending) {
              exitPending = false;
              modeAnnounced = false;
              due.add(systemMessage(MODE_EXIT));
          }
          if (modeOn) {
              if (!modeAnnounced) {
                  modeAnnounced = true;
                  turnsSinceReminder = 0;
                  due.add(systemMessage(MODE_ENTER));
              } else if (turnsSinceReminder >= TURNS_BETWEEN_REFRESHERS) {
                  turnsSinceReminder = 0;
                  due.add(systemMessage(MODE_REFRESH));
              }
          }
          return due;
      }

      private MessageParam systemMessage(String content) {
          return MessageParam.ofSystem(content);
      }

      // Send one user turn through the loop, running tool calls until the model stops.
      String turn(String userInput) throws InterruptedException {
          // Mid-conversation system messages follow the user turn they apply to, which keeps
          // the cached prefix ahead of them untouched.
          messages.add(MessageParam.ofUser(userInput));
          messages.addAll(dueSystemMessages());
          turnsSinceReminder++;

          for (int turn = 0; turn < MAX_MAIN_TURNS; turn++) {
              MessageCreateParams params = MessageCreateParams.builder()
                  .model(model)
                  .maxTokens(64000L)
                  .system(SYSTEM_PROMPT) // static for the whole session
                  .outputConfig(OutputConfig.builder()
                      .effort(EFFORT)
                      .build())
                  .addTool(WORKFLOW_TOOL)
                  .addTool(BASH_TOOL)
                  .messages(messages)
                  .build();
              MessageAccumulator accumulator = MessageAccumulator.create();
              try (var stream = client.messages().createStreaming(params, REQUEST_OPTIONS)) {
                  stream.stream().forEach(accumulator::accumulate);
              }
              Message response = accumulator.message();
              messages.add(response.toParam());

              StopReason stopReason = response.stopReason().orElse(null);
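              // A paused turn resumes by sending the conversation again as it stands.
              if (StopReason.PAUSE_TURN.equals(stopReason)) {
                  continue;
              }
              // With no tool calls left to answer, the response text is the final answer.
              boolean calls = response.content().stream().anyMatch(block -> block.toolUse().isPresent());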
              if (!(StopReason.TOOL_USE.equals(stopReason) || StopReason.MAX_TOKENS.equals(stopReason)) || !calls) {
                  String text = response.content().stream()
                      .flatMap(block -> block.text().stream())
                      .map(TextBlock::text)
                      .collect(Collectors.joining());
                  return text;
              }

              List<ToolUseBlock> toolUses = response.content().stream()
                  .flatMap(block -> block.toolUse().stream())
                  .toList();
              List<ContentBlockParam> toolResults = new ArrayList<>();
              for (ToolUseBlock toolUse : toolUses) {
                  // A truncated call may carry incomplete input, so answer it with an error instead of running it.
                  ToolOutput result = StopReason.MAX_TOKENS.equals(stopReason)
                      ? new ToolOutput("cut off at max_tokens, so not run", true)
                      : switch (toolUse.name()) {
                          case "Workflow" -> runWorkflow(model,
                              toolInput(toolUse).getOrDefault("subtasks", JsonValue.from(List.of())));
                          case "bash" -> handleBashBlock(toolUse);
                          default -> new ToolOutput("unknown tool: " + toolUse.name(), true);
                      };
                  toolResults.add(ContentBlockParam.ofToolResult(ToolResultBlockParam.builder()
                      .toolUseId(toolUse.id())
                      .content(result.output())
                      .isError(result.isError())
                      .build()));
              }
              messages.add(MessageParam.ofUserOfContentBlockParams(toolResults));
          }
          return "(hit the main loop turn limit before finishing)";
      }
  }
  ```

  ```php PHP
  /** An agent loop whose orchestration mode is toggled with mid-conversation system messages. */
  class ModeAgent
  {
      private array $messages = [];
      private bool $modeAnnounced = false;
      private bool $exitPending = false;
      private int $turnsSinceReminder = 0;

      public function __construct(
          private readonly Client $client,
          private readonly string $model,
          private bool $modeOn = true,
      ) {
      }

      /** Turn the mode on or off. The notice is delivered with the next user turn. */
      public function setMode(bool $modeOn): void
      {
          if ($modeOn === $this->modeOn) {
              return;
          }
          if ($modeOn) {
              $this->exitPending = false;
          } elseif ($this->modeAnnounced) {
              $this->exitPending = true;
          }
          $this->modeOn = $modeOn;
      }

      /** Send one user turn through the loop, running tool calls until the model stops. */
      public function turn(string $userInput): string
      {
          // Mid-conversation system messages follow the user turn they apply to, which keeps
          // the cached prefix ahead of them untouched.
          $this->messages[] = ['role' => 'user', 'content' => $userInput];
          array_push($this->messages, ...$this->dueSystemMessages());
          $this->turnsSinceReminder++;

          for ($turn = 0; $turn < MAX_MAIN_TURNS; $turn++) {
              $stream = $this->client->messages->createStream(
                  model: $this->model,
                  maxTokens: 64000,
                  system: SYSTEM_PROMPT, // static for the whole session
                  outputConfig: ['effort' => EFFORT],
                  tools: [WORKFLOW_TOOL, BASH_TOOL],
                  messages: $this->messages,
                  requestOptions: ['timeout' => REQUEST_TIMEOUT_SECONDS],
              );
              [$content, $stopReason] = drainMessageStream($stream);
              $this->messages[] = ['role' => 'assistant', 'content' => $content];

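              // A paused turn resumes by sending the conversation again as it stands.
              if ($stopReason === 'pause_turn') {
                  continue;
              }
              // With no tool calls left to answer, the response text is the final answer.
              $calls = array_filter($content, fn ($block) => $block instanceof \Anthropic\Messages\ToolUseBlock);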
              if (!in_array($stopReason, ['tool_use', 'max_tokens'], true) || $calls === []) {
                  $text = '';
                  foreach ($content as $block) {
                      if ($block instanceof \Anthropic\Messages\TextBlock) {
                          $text .= $block->text;
                      }
                  }
                  return $text;
              }

              $toolResults = [];
              foreach ($content as $block) {
                  if (!$block instanceof \Anthropic\Messages\ToolUseBlock) {
                      continue;
                  }
                  // A truncated call may carry incomplete input, so answer it with an error instead of running it.
                  if ($stopReason === 'max_tokens') {
                      $output = 'cut off at max_tokens, so not run';
                      $isError = true;
                  } elseif ($block->name === 'Workflow') {
                      [$output, $isError] =
                          runWorkflow($this->client, $this->model, $block->input['subtasks'] ?? []);
                  } elseif ($block->name === 'bash') {
                      [$output, $isError] = handleBashBlock($block);
                  } else {
                      $output = "unknown tool: {$block->name}";
                      $isError = true;
                  }
                  $toolResults[] = [
                      'type' => 'tool_result',
                      'tool_use_id' => $block->id,
                      'content' => $output,
                      'is_error' => $isError,
                  ];
              }
              $this->messages[] = ['role' => 'user', 'content' => $toolResults];
          }
          return '(hit the main loop turn limit before finishing)';
      }

      /**
       * System messages owed on this turn: an exit notice, the full mode text on entry,
       * or a one-line refresher every TURNS_BETWEEN_REFRESHERS user turns.
       */
      private function dueSystemMessages(): array
      {
          $due = [];
          if ($this->exitPending) {
              $this->exitPending = false;
              $this->modeAnnounced = false;
              $due[] = ['role' => 'system', 'content' => MODE_EXIT];
          }
          if ($this->modeOn) {
              if (!$this->modeAnnounced) {
                  $this->modeAnnounced = true;
                  $this->turnsSinceReminder = 0;
                  $due[] = ['role' => 'system', 'content' => MODE_ENTER];
              } elseif ($this->turnsSinceReminder >= TURNS_BETWEEN_REFRESHERS) {
                  $this->turnsSinceReminder = 0;
                  $due[] = ['role' => 'system', 'content' => MODE_REFRESH];
              }
          }
          return $due;
      }
  }
  ```

  ```ruby Ruby
  # An agent loop whose orchestration mode is toggled with mid-conversation system messages.
  class ModeAgent
    def initialize(model, mode_on: true)
      @model = model
      @mode_on = mode_on
      @messages = []
      @mode_announced = false
      @exit_pending = false
      @turns_since_reminder = 0
    end

    # Turn the mode on or off. The notice is delivered with the next user turn.
    def set_mode(mode_on)
      return if mode_on == @mode_on

      if mode_on
        @exit_pending = false
      else
        @exit_pending = true if @mode_announced
      end
      @mode_on = mode_on
    end

    # Send one user turn through the loop, running tool calls until the model stops.
    def turn(user_input)
      # Mid-conversation system messages follow the user turn they apply to, which keeps
      # the cached prefix ahead of them untouched.
      @messages << {role: "user", content: user_input}
      @messages.concat(due_system_messages)
      @turns_since_reminder += 1

      MAX_MAIN_TURNS.times do
        stream = CLIENT.messages.stream(
          model: @model,
          max_tokens: 64_000,
          system_: SYSTEM_PROMPT, # static for the whole session
          output_config: {effort: EFFORT},
          tools: [WORKFLOW_TOOL, BASH_TOOL],
          messages: @messages,
          request_options: {timeout: REQUEST_TIMEOUT_SECONDS}
        )
        response = stream.accumulated_message
        @messages << {role: "assistant", content: assistant_content_param(response.content)}

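        # A paused turn resumes by sending the conversation again as it stands.
        next if response.stop_reason == :pause_turn

        # With no tool calls left to answer, the response text is the final answer.
        calls = response.content.any? { |block| block.type == :tool_use }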
        unless %i[tool_use max_tokens].include?(response.stop_reason) && calls
          text = response.content.select { |block| block.type == :text }.map(&:text).join
          return text
        end

        tool_results = []
        response.content.each do |block|
          next unless block.type == :tool_use

          # A truncated call may carry incomplete input, so answer it with an error instead of running it.
          if response.stop_reason == :max_tokens
            tool_results << {
              type: "tool_result",
              tool_use_id: block.id,
              content: "cut off at max_tokens, so not run",
              is_error: true
            }
            next
          end

          input = parse_tool_input(block.input)
          case block.name
          when "Workflow"
            output, is_error = run_workflow(@model, input["subtasks"] || [])
          when "bash"
            output, is_error = handle_bash_block(block)
          else
            output, is_error = "unknown tool: #{block.name}", true
          end
          tool_results << {
            type: "tool_result",
            tool_use_id: block.id,
            content: output,
            is_error: is_error
          }
        end
        @messages << {role: "user", content: tool_results}
      end
      "(hit the main loop turn limit before finishing)"
    end

    private

    # System messages owed on this turn: an exit notice, the full mode text on entry,
    # or a one-line refresher every TURNS_BETWEEN_REFRESHERS user turns.
    def due_system_messages
      due = []
      if @exit_pending
        @exit_pending = false
        @mode_announced = false
        due << {role: "system", content: MODE_EXIT}
      end
      if @mode_on
        if !@mode_announced
          @mode_announced = true
          @turns_since_reminder = 0
          due << {role: "system", content: MODE_ENTER}
        elsif @turns_since_reminder >= TURNS_BETWEEN_REFRESHERS
          @turns_since_reminder = 0
          due << {role: "system", content: MODE_REFRESH}
        end
      end
      due
    end
  end
  ```

  ```rust Rust
  /// An agent loop whose orchestration mode is toggled with mid-conversation system messages.
  struct ModeAgent {
      client: Client,
      params: MessageCreateParams,
      mode_on: bool,
      mode_announced: bool,
      turns_since_reminder: u32,
  }

  impl ModeAgent {
      fn new(client: Client) -> Self {
          let params = MessageCreateParams::builder()
              .model(MODEL)
              .max_tokens(64_000)
              .messages([])
              .system(SYSTEM_PROMPT) // static for the whole session
              .output_config(OutputConfig::new().effort(EFFORT))
              .add_tool(workflow_tool())
              .add_tool(ToolBash20250124::new())
              .build();
          Self {
              client,
              params,
              mode_on: true,
              mode_announced: false,
              turns_since_reminder: 0,
          }
      }

      /// Turns the mode on or off. The notice is delivered with the next user turn.
      fn set_mode(&mut self, mode_on: bool) {
          self.mode_on = mode_on;
      }

      /// The system message owed on this turn: an exit notice, the full mode text on entry,
      /// or a one-line refresher every TURNS_BETWEEN_REFRESHERS user turns.
      fn due_system_message(&mut self) -> Option<MessageParam> {
          let text = match (self.mode_on, self.mode_announced) {
              (false, true) => MODE_EXIT,
              (true, false) => MODE_ENTER,
              (true, true) if self.turns_since_reminder >= TURNS_BETWEEN_REFRESHERS => MODE_REFRESH,
              _ => return None,
          };
          self.mode_announced = self.mode_on;
          self.turns_since_reminder = 0;
          Some(MessageParam::system(text))
      }

      /// Sends one user turn through the loop, running tool calls until the model stops.
      async fn turn(&mut self, user_input: &str) -> anthropic::Result<String> {
          // Mid-conversation system messages follow the user turn they apply to, which keeps
          // the cached prefix ahead of them untouched.
          self.params.messages.push(MessageParam::user(user_input));
          if let Some(reminder) = self.due_system_message() {
              self.params.messages.push(reminder);
          }
          self.turns_since_reminder += 1;

          for _ in 0..*MAX_MAIN_TURNS {
              let request = self.client.messages().create_stream(&self.params);
              let stream = request.timeout(REQUEST_TIMEOUT).accumulate().await?;
              let response = stream.final_message().await?;
              self.params.messages.push(response.clone().into());

              // Answer pending tool calls, resend a paused turn, or return the final text.
              let calls = response.tool_uses().next().is_some();
              match response.stop_reason {
                  Some(StopReason::ToolUse | StopReason::MaxTokens) if calls => {}
                  Some(StopReason::PauseTurn) => continue,
                  _ => return Ok(response.text()),
              }

              let mut tool_results = Vec::new();
              for call in response.tool_uses() {
                  tool_results.push(match call.name.as_str() {
                      // A truncated call may carry incomplete input, so answer it with an error.
                      _ if response.stop_reason == Some(StopReason::MaxTokens) => {
                          call.error_result("cut off at max_tokens, so not run")
                      }
                      "Workflow" => run_workflow(&self.client, call).await,
                      "bash" => handle_bash_block(call).await,
                      name => call.error_result(format!("unknown tool: {name}")),
                  });
              }
              self.params.messages.push(MessageParam::user(tool_results));
          }
          Ok("(hit the main loop turn limit before finishing)".into())
      }
  }
  ```
</CodeGroup>
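
After each response, the main loop branches on two facts: the stop reason and whether the response contains tool calls. The following minimal sketch isolates that decision so it can be tested without an API call. `Action`, `next_action`, and `truncated_results` are hypothetical names; the stop reasons and the error text come from the loop above.

```python
from enum import Enum


class Action(Enum):
    """Hypothetical labels for what the main loop does next."""

    RESEND = "resend"  # send the conversation again as it stands
    RUN_TOOLS = "run_tools"  # execute each call and return its result
    REJECT_TOOLS = "reject_tools"  # answer each call with an error, run nothing
    FINISH = "finish"  # return the response text to the caller


def next_action(stop_reason: str, has_tool_calls: bool) -> Action:
    """Hypothetical helper: map one response to the loop's next step."""
    if stop_reason == "pause_turn":
        return Action.RESEND
    if has_tool_calls and stop_reason == "tool_use":
        return Action.RUN_TOOLS
    if has_tool_calls and stop_reason == "max_tokens":
        return Action.REJECT_TOOLS
    return Action.FINISH


def truncated_results(tool_use_ids: list[str]) -> list[dict]:
    """Hypothetical helper: one error result per call cut off at max_tokens."""
    return [
        {
            "type": "tool_result",
            "tool_use_id": tool_use_id,
            "content": "cut off at max_tokens, so not run",
            "is_error": True,
        }
        for tool_use_id in tool_use_ids
    ]
```

Rejecting a truncated call, rather than dropping it, keeps every `tool_use` block paired with a `tool_result` and tells the model why nothing ran.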

## Run it

<Warning>
  The bash tool in this example runs model-written commands directly on your machine with no sandbox, and the fan-out runs several subagents with that access in parallel. Run it only in a directory and environment you are comfortable exposing, and add sandboxing before adapting it for anything beyond local experimentation.
</Warning>
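
For local experiments, one way to narrow the exposure is to pass commands only an allowlist of environment variables and to cap their run time. The sketch below assumes `bash` is on your `PATH`; `run_limited`, `ALLOWED_ENV`, and the 60-second default are hypothetical choices. It is not a sandbox: commands can still read any file your user can read and reach the network.

```python
import os
import subprocess

# Assumption: the commands need only these variables. Secrets such as API keys stay out.
ALLOWED_ENV = ("PATH", "LANG")


def run_limited(command: str, workdir: str, timeout_seconds: float = 60) -> tuple[str, bool]:
    """Hypothetical helper: run one command and return (output, is_error)."""
    env = {name: os.environ[name] for name in ALLOWED_ENV if name in os.environ}
    env["HOME"] = workdir  # point "~" at the working directory
    try:
        result = subprocess.run(
            ["bash", "-c", command],
            cwd=workdir,
            env=env,
            stdin=subprocess.DEVNULL,  # commands that read stdin see EOF instead of hanging
            capture_output=True,
            text=True,
            timeout=timeout_seconds,
        )
    except subprocess.TimeoutExpired:
        return f"timed out after {timeout_seconds}s", True
    return result.stdout + result.stderr, result.returncode != 0
```

The timeout kills only the `bash` process itself, so background processes it started can outlive it. A container or virtual machine is the usual way to close that gap.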

<CodeGroup exclude="shell:cURL, shell:CLI">
  <CodeGroupItem language="cURL">
    The full example needs more logic than a single shell command. Use the [Anthropic SDK](https://platform.claude.com/docs/en/cli-sdks-libraries/overview) to run it.
  </CodeGroupItem>

  <CodeGroupItem language="CLI">
    The full example needs more logic than a single shell command. Use the [Anthropic SDK](https://platform.claude.com/docs/en/cli-sdks-libraries/overview) to run it.
  </CodeGroupItem>

  ```python Python
  if __name__ == "__main__":
      task = (
          sys.argv[1]
          if len(sys.argv) > 1
          else "Explore the current directory, then give a thorough review: what it does, "
          "code-quality issues, and concrete improvements."
      )
      agent = ModeAgent(MODEL)
      print(agent.turn(task))
      agent.set_mode(False)
      print(agent.turn("Briefly summarize what you found above, no fan-out needed."))
  ```

  ```typescript TypeScript
  const task =
    process.argv[2] ??
    "Explore the current directory, then give a thorough review: what it does, " +
      "code-quality issues, and concrete improvements.";
  const agent = new ModeAgent(MODEL);
  console.log(await agent.turn(task));
  agent.setMode(false);
  console.log(await agent.turn("Briefly summarize what you found above, no fan-out needed."));
  ```

  ```csharp C#
  var task = args.Length > 0
      ? args[0]
      : "Explore the current directory, then give a thorough review: what it does, "
          + "code-quality issues, and concrete improvements.";
  Console.WriteLine(await Turn(task));
  SetMode(false);
  Console.WriteLine(await Turn("Briefly summarize what you found above, no fan-out needed."));
  ```

  ```go Go
  func main() {
  	if err := run(context.Background()); err != nil {
  		log.Fatal(err)
  	}
  }

  func run(ctx context.Context) error {
  	if docTestMode {
  		defer os.RemoveAll(workDir)
  	}
  	task := "Explore the current directory, then give a thorough review: what it does, " +
  		"code-quality issues, and concrete improvements."
  	if len(os.Args) > 1 {
  		task = os.Args[1]
  	}
  	agent := newModeAgent(modelID)
  	answer, err := agent.turn(ctx, task)
  	if err != nil {
  		return err
  	}
  	fmt.Println(answer)

  	agent.setMode(false)
  	summary, err := agent.turn(ctx, "Briefly summarize what you found above, no fan-out needed.")
  	if err != nil {
  		return err
  	}
  	fmt.Println(summary)
  	return nil
  }
  ```

  ```java Java
  void main(String[] args) throws InterruptedException {
      String task = args.length > 0 ? args[0] : """
          Explore the current directory, then give a thorough review: what it does, \
          code-quality issues, and concrete improvements.""";
      ModeAgent agent = new ModeAgent(MODEL);
      IO.println(agent.turn(task));
      agent.setMode(false);
      IO.println(agent.turn("Briefly summarize what you found above, no fan-out needed."));
  }
  ```

  ```php PHP
  $task = $argv[1] ??
      'Explore the current directory, then give a thorough review: what it does, '
      . 'code-quality issues, and concrete improvements.';
  $agent = new ModeAgent($client, MODEL);
  echo $agent->turn($task), PHP_EOL;
  $agent->setMode(false);
  echo $agent->turn('Briefly summarize what you found above, no fan-out needed.'), PHP_EOL;
  ```

  ```ruby Ruby
  task = ARGV[0] ||
    "Explore the current directory, then give a thorough review: what it does, " \
    "code-quality issues, and concrete improvements."
  agent = ModeAgent.new(MODEL)
  puts agent.turn(task)
  agent.set_mode(false)
  puts agent.turn("Briefly summarize what you found above, no fan-out needed.")
  ```

  ```rust Rust
  #[tokio::main]
  async fn main() -> anthropic::Result<()> {
      let default_task = "Explore the current directory, then give a thorough review: what it does, \
                          code-quality issues, and concrete improvements.";
      let task = env::args().nth(1).unwrap_or(default_task.into());

      let _fixture_dir = DOC_TEST_MODE.then(enter_fixture_dir).transpose()?;
      let mut agent = ModeAgent::new(Client::from_env()?);
      println!("{}", agent.turn(&task).await?);
      agent.set_mode(false);
      let follow_up = "Briefly summarize what you found above, no fan-out needed.";
      println!("{}", agent.turn(follow_up).await?);
      Ok(())
  }
  ```
</CodeGroup>
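
The entry point sends one turn with the mode on, switches it off, and sends a second turn, so the model sees the full mode text first and the exit notice second. A minimal sketch of that schedule, with no API calls, shows which notice accompanies each user turn. `ReminderSchedule`, the notice labels, and the interval of 2 are assumptions for illustration; the example itself reads its interval from `TURNS_BETWEEN_REFRESHERS`.

```python
from typing import Optional


class ReminderSchedule:
    """Hypothetical stand-in for the mode bookkeeping inside ModeAgent."""

    def __init__(self, refresh_every: int, mode_on: bool = True) -> None:
        self.refresh_every = refresh_every
        self.mode_on = mode_on
        self.announced = False  # whether the model was last told the mode is on
        self.turns_since_reminder = 0

    def set_mode(self, mode_on: bool) -> None:
        # Only records the switch; the notice goes out with the next user turn.
        self.mode_on = mode_on

    def begin_turn(self) -> Optional[str]:
        """Return the notice owed on this user turn, or None."""
        notice = None
        if self.announced and not self.mode_on:
            notice = "exit"
        elif self.mode_on and not self.announced:
            notice = "enter"
        elif self.mode_on and self.turns_since_reminder >= self.refresh_every:
            notice = "refresh"
        if notice is not None:
            self.announced = self.mode_on
            self.turns_since_reminder = 0
        self.turns_since_reminder += 1
        return notice


schedule = ReminderSchedule(refresh_every=2)  # assumed interval, kept small for the demo
notices = [schedule.begin_turn() for _ in range(3)]
schedule.set_mode(False)
notices += [schedule.begin_turn() for _ in range(2)]
print(notices)  # ['enter', None, 'refresh', 'exit', None]
```

Because notices are computed only when a turn starts, switching the mode off and back on between two turns sends neither an exit nor an entry notice.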

Start the example from the directory you want the agents to work in, such as the root of a repository to review. With the Python version saved as `orchestration_mode.py`:

```bash
python orchestration_mode.py "Review this repository for flaky tests and propose fixes."
```

With the mode on, expect the model to scout with a few bash commands, call the Workflow tool without asking first, and synthesize the subagent reports into a final answer. It handles trivial or conversational requests itself, with no fan-out, as the reminder instructs.
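
To check whether a run followed that pattern, you can list the main loop's tool calls in order. This sketch assumes the history is a list of plain dictionaries in the Messages API shape (SDK block objects would need converting first); `tool_call_names` and the sample history are hypothetical.

```python
def tool_call_names(messages: list[dict]) -> list[str]:
    """Hypothetical helper: names of the tools the assistant called, in order."""
    names = []
    for message in messages:
        # Tool calls appear only in assistant messages whose content is a list of blocks.
        if message["role"] != "assistant" or isinstance(message["content"], str):
            continue
        names.extend(
            block["name"] for block in message["content"] if block["type"] == "tool_use"
        )
    return names


# Hypothetical history, trimmed to the fields the helper reads.
history = [
    {"role": "user", "content": "Review this repository for flaky tests."},
    {"role": "system", "content": "(mode reminder)"},
    {"role": "assistant", "content": [{"type": "tool_use", "name": "bash"}]},
    {"role": "user", "content": [{"type": "tool_result"}]},
    {"role": "assistant", "content": [{"type": "tool_use", "name": "Workflow"}]},
    {"role": "user", "content": [{"type": "tool_result"}]},
    {"role": "assistant", "content": [{"type": "text"}]},
]
print(tool_call_names(history))  # ['bash', 'Workflow']
```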

## Toward a production harness

This example is deliberately small. A harness meant for real workloads would typically add:

* **Sandboxed orchestration scripts:** let the model emit a short orchestration program (branching, loops, and reduce steps) and run it inside an isolated interpreter, rather than accepting only a flat list of subtask strings.
* **Durable journaling:** replace the local JSON file with a store that survives process restarts and is safe under concurrent writers across machines.
* **Budget enforcement:** track the total number of subagents launched across the whole session, not just per Workflow call, and refuse to exceed a hard cap so a runaway plan cannot exhaust your quota.
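
Budget enforcement is the smallest of these to add. A minimal sketch, assuming a single process with threaded subagents and a workflow runner that returns `(output, is_error)`: `SubagentBudget`, `run_with_budget`, and the cap of 5 are hypothetical.

```python
import threading
from typing import Callable


class SubagentBudget:
    """Hypothetical session-wide cap on subagent launches."""

    def __init__(self, cap: int) -> None:
        self._remaining = cap
        self._lock = threading.Lock()

    def try_reserve(self, count: int) -> tuple[bool, int]:
        """Reserve all `count` launches or none; return (granted, remaining)."""
        with self._lock:  # check and decrement atomically across threads
            if count > self._remaining:
                return False, self._remaining
            self._remaining -= count
            return True, self._remaining


def run_with_budget(
    budget: SubagentBudget,
    subtasks: list[str],
    run_workflow: Callable[[list[str]], tuple[str, bool]],
) -> tuple[str, bool]:
    """Hypothetical wrapper: refuse the whole call if it would exceed the cap."""
    granted, remaining = budget.try_reserve(len(subtasks))
    if not granted:
        return f"Workflow refused: {len(subtasks)} subtasks requested, {remaining} left", True
    return run_workflow(subtasks)


def fake_workflow(subtasks: list[str]) -> tuple[str, bool]:
    """Stand-in for the real fan-out."""
    return f"ran {len(subtasks)} subtasks", False


budget = SubagentBudget(cap=5)  # assumed cap, kept small for the demo
first = run_with_budget(budget, ["a", "b", "c"], fake_workflow)
second = run_with_budget(budget, ["d", "e", "f"], fake_workflow)
print(first)  # ('ran 3 subtasks', False)
print(second)  # ('Workflow refused: 3 subtasks requested, 2 left', True)
```

Returning the refusal as an error tool result, with the remaining count, lets the model plan a smaller workflow instead of failing outright. Any verification subagents should reserve from the same budget.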

The patterns in this example (the mode reminders, standing consent in the tool description, journaling, and a verification wave) carry over unchanged; only the infrastructure around them changes, gaining isolation, durable storage, and hard limits.
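
Journaling illustrates the split: the pattern stays the same while the store changes. The sketch below swaps SQLite in for the JSON file and keys each report by the SHA-256 of the subagent's prompt, as the JSON journal does; `Journal`, `run_once`, and the table layout are hypothetical. SQLite survives restarts and serializes writers on one machine, but writers across machines call for a networked database.

```python
import hashlib
import os
import sqlite3
import tempfile
from contextlib import closing
from typing import Callable, Optional


class Journal:
    """Hypothetical SQLite-backed record of finished subtasks."""

    def __init__(self, path: str) -> None:
        self._path = path
        with closing(self._connect()) as db, db:
            db.execute(
                "CREATE TABLE IF NOT EXISTS results (key TEXT PRIMARY KEY, report TEXT NOT NULL)"
            )

    def _connect(self) -> sqlite3.Connection:
        # One connection per call, so parallel threads never share one; wait up to 30s on locks.
        return sqlite3.connect(self._path, timeout=30)

    @staticmethod
    def _key(prompt: str) -> str:
        # The key is the SHA-256 of the subagent's prompt.
        return hashlib.sha256(prompt.encode()).hexdigest()

    def get(self, prompt: str) -> Optional[str]:
        with closing(self._connect()) as db:
            row = db.execute(
                "SELECT report FROM results WHERE key = ?", (self._key(prompt),)
            ).fetchone()
        return row[0] if row else None

    def put(self, prompt: str, report: str) -> None:
        # The second `db` context commits on success; the first report written wins.
        with closing(self._connect()) as db, db:
            db.execute(
                "INSERT OR IGNORE INTO results (key, report) VALUES (?, ?)",
                (self._key(prompt), report),
            )


def run_once(journal: Journal, prompt: str, run_subagent: Callable[[str], str]) -> str:
    """Hypothetical wrapper: reuse a journaled report, otherwise run and record it."""
    report = journal.get(prompt)
    if report is None:
        report = run_subagent(prompt)
        journal.put(prompt, report)
    return report


launched: list[str] = []


def fake_subagent(prompt: str) -> str:
    """Stand-in for a real subagent conversation."""
    launched.append(prompt)
    return f"report for {prompt}"


with tempfile.TemporaryDirectory() as tmp:
    path = os.path.join(tmp, "journal.db")
    before = run_once(Journal(path), "audit tests", fake_subagent)
    after = run_once(Journal(path), "audit tests", fake_subagent)  # new instance, as after a restart
print(launched)  # ['audit tests']
```

Two workers that miss the journal at the same moment still both run the subtask; only the stored report is deduplicated.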

## Related

<CardGroup cols={2}>
  <Card title="Mid-conversation system messages" icon="message" href="https://platform.claude.com/docs/en/build-with-claude/mid-conversation-system-messages">
    The mechanism the mode reminders use, and how it interacts with prompt caching.
  </Card>

  <Card title="Effort" icon="gauge" href="https://platform.claude.com/docs/en/build-with-claude/effort">
    The effort levels the API accepts and how to choose one.
  </Card>

  <Card title="Tool use with Claude" icon="wrench" href="https://platform.claude.com/docs/en/agents-and-tools/tool-use/overview">
    Defining tools, handling tool calls, and tool results.
  </Card>

  <Card title="Bash tool" icon="terminal" href="https://platform.claude.com/docs/en/agents-and-tools/tool-use/bash-tool">
    The Anthropic-defined bash tool this example runs locally.
  </Card>
</CardGroup>