---
title: Cache diagnostics
url: https://platform.claude.com/docs/en/build-with-claude/cache-diagnostics
description: Diagnose unexpected prompt cache misses by comparing consecutive requests and identifying exactly where the prompt prefix diverged.
featureMetadata:
  status: stable
  zdr:
    eligibility: qualified
    note: Restrictions apply to [Covered Models](https://platform.claude.com/docs/en/manage-claude/api-and-data-retention#model-specific-data-retention-requirements). Your prompts and Claude's outputs are not stored. A fingerprint of cryptographic hashes and token-count estimates is retained briefly to allow comparison against the next request.
  supportedModels:
    - claude-fable-5-2
    - claude-mythos-5-2
    - claude-fable-5-1
    - claude-mythos-5-1
    - claude-fable-5
    - claude-mythos-5
    - claude-mythos-preview
    - claude-opus-5-6
    - claude-opus-5-5
    - claude-opus-5
    - claude-sonnet-5-6
    - claude-sonnet-5-5
    - claude-sonnet-5
    - claude-haiku-5-5
    - claude-haiku-4-5-20251001
    - claude-opus-4-8
    - claude-opus-4-7
    - claude-opus-4-6
    - claude-sonnet-4-6
    - claude-opus-4-5-20251101
  supportedPlatforms:
    Claude API: stable
    Claude Models on Google Cloud (Anthropic managed): stable
---

[Prompt caching](https://platform.claude.com/docs/en/build-with-claude/prompt-caching) cuts latency and cost significantly, but only when the beginning of your prompt is byte-for-byte identical to the beginning of a recent request. A reordered tool, a timestamp interpolated into your system prompt, or an edit to an earlier message can silently invalidate the cache. Without cache diagnostics, the only signal is `usage.cache_read_input_tokens` dropping to zero, with no indication of what changed.
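
As a minimal sketch of the timestamp case, the snippet below builds the same request two ways and checks whether the system prompt stays identical between calls. The helper names and timestamps are hypothetical, and SHA-256 only stands in for a byte-for-byte comparison.

```python
import hashlib

SYSTEM = "You are an AI assistant analyzing a large document."


def digest(text: str) -> str:
    # Assumption: SHA-256 is used here only as a stand-in for byte equality.
    return hashlib.sha256(text.encode("utf-8")).hexdigest()


def unstable_request(now: str, question: str) -> dict:
    # Hypothetical builder: the timestamp lands in the system prompt,
    # so the start of the prompt changes on every call.
    return {
        "system": f"{SYSTEM} Current time: {now}.",
        "messages": [{"role": "user", "content": question}],
    }


def stable_request(now: str, question: str) -> dict:
    # Hypothetical builder: the timestamp moves to the newest user message,
    # so the system prompt is the same on every call.
    return {
        "system": SYSTEM,
        "messages": [{"role": "user", "content": f"{question} (current time: {now})"}],
    }


def system_matches(build) -> bool:
    # Build two requests five seconds apart and compare their system prompts.
    first = build("2025-01-01T09:00:00Z", "Summarize section 1.")
    second = build("2025-01-01T09:00:05Z", "Summarize section 1.")
    return digest(first["system"]) == digest(second["system"])


print(system_matches(unstable_request))  # False
print(system_matches(stable_request))  # True
```

When a timestamped user message later becomes part of the history, resend it exactly as it was first sent. Regenerating it would count as an edit to an earlier message.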

Cache diagnostics closes that gap. Pass the `id` of your previous response, and the API compares the two requests. It tells you where they diverged (the model, the system prompt, the tools, or the message history), so you can fix the root cause instead of guessing.

## How cache diagnostics works

For each request that includes the `diagnostics` object, the API stores a lightweight fingerprint keyed by the response `id`. It stores nothing for requests that omit the object. On your next request, include the previous response's `id` as `diagnostics.previous_message_id`. The API rebuilds the fingerprint for the new request, compares it against the stored one, and attaches a `diagnostics` object to the response describing the first point of divergence.

The comparison looks only at request structure, so its result is independent of whether the cache actually hit. See [Reading diagnostics alongside usage](https://platform.claude.com/docs/en/build-with-claude/cache-diagnostics#reading-diagnostics-alongside-usage) for how to combine the `diagnostics` result with `usage.cache_read_input_tokens`.
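
Because the two signals are independent, it can help to log them side by side. The following is a minimal sketch, assuming the response has been parsed into a plain dictionary and comes from a second or later turn. The `summarize` helper and the sample values are hypothetical.

```python
def summarize(response: dict) -> str:
    # Hypothetical helper: report the structural result and the cache read together.
    cache_read = response["usage"].get("cache_read_input_tokens") or 0
    diagnostics = response.get("diagnostics")

    if diagnostics is None:
        structure = "no divergence detected"
    elif diagnostics.get("cache_miss_reason") is None:
        structure = "comparison pending"
    elif diagnostics["cache_miss_reason"]["type"].endswith("_changed"):
        structure = f"diverged: {diagnostics['cache_miss_reason']['type']}"
    else:
        structure = f"no comparison produced: {diagnostics['cache_miss_reason']['type']}"

    return f"{structure}; cache_read_input_tokens={cache_read}"


# Hypothetical sample, trimmed to the fields the helper reads.
sample = {"diagnostics": None, "usage": {"cache_read_input_tokens": 0}}
print(summarize(sample))  # no divergence detected; cache_read_input_tokens=0
```

In a case like this sample, the request structure matched but nothing was read from the cache, so the cause likely lies somewhere other than a changed prefix.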

Fingerprints contain only hashes and token-count estimates (never raw prompt content), are retained for a limited time, are scoped to your organization and workspace, and are not used for any other purpose.

## Basic usage

Include the `diagnostics` object on every turn: it is the opt-in, and the API stores a fingerprint only for requests that include it. On the first turn, pass `"previous_message_id": null` to opt in without a prior message to compare against. On subsequent turns, pass the `id` from the previous response.

<CodeGroup>
  ```bash cURL
  # Turn 1: establish the cache and opt in to diagnostics
  response=$(curl -sS --fail-with-body https://api.anthropic.com/v1/messages \
    -H "x-api-key: $ANTHROPIC_API_KEY" \
    -H "anthropic-version: 2026-10-21" \
    -H "content-type: application/json" \
    -d '{
      "model": "claude-opus-5-6",
      "max_tokens": 1024,
      "cache_control": {"type": "ephemeral"},
      "system": "You are an AI assistant analyzing a large document. <document>...</document>",
      "messages": [{"role": "user", "content": "Summarize section 1."}],
      "diagnostics": {"previous_message_id": null}
    }')

  # Save the response id for turn 2 (requires jq)
  message_id=$(printf '%s' "$response" | jq -r '.id')

  # Turn 2: pass the id from the turn 1 response as previous_message_id, so the API can compare prefixes.
  # In the response, diagnostics: null means no divergence was found.
  curl -sS --fail-with-body https://api.anthropic.com/v1/messages \
    -H "x-api-key: $ANTHROPIC_API_KEY" \
    -H "anthropic-version: 2026-10-21" \
    -H "content-type: application/json" \
    -d '{
      "model": "claude-opus-5-6",
      "max_tokens": 1024,
      "cache_control": {"type": "ephemeral"},
      "system": "You are an AI assistant analyzing a large document. <document>...</document>",
      "messages": [
        {"role": "user", "content": "Summarize section 1."},
        {"role": "assistant", "content": "Section 1 covers..."},
        {"role": "user", "content": "Now summarize section 2."}
      ],
      "diagnostics": {"previous_message_id": "'"$message_id"'"}
    }'
  ```

  ```bash CLI
  # Turn 1: establish the cache and opt in to diagnostics
  ant beta:messages create <<'YAML'
  model: claude-opus-5-6
  max_tokens: 1024
  cache_control:
    type: ephemeral
  system: "You are an AI assistant analyzing a large document. <document>...</document>"
  messages:
    - role: user
      content: Summarize section 1.
  diagnostics:
    previous_message_id: null
  YAML

  # Turn 2: pass the id from the turn 1 response as previous_message_id.
  # Set the message_id shell variable to that id before running this command.
  ant beta:messages create <<YAML
  model: claude-opus-5-6
  max_tokens: 1024
  cache_control:
    type: ephemeral
  system: "You are an AI assistant analyzing a large document. <document>...</document>"
  messages:
    - role: user
      content: Summarize section 1.
    - role: assistant
      content: Section 1 covers...
    - role: user
      content: Now summarize section 2.
  diagnostics:
    previous_message_id: $message_id
  YAML
  ```

  ```python Python
  import anthropic

  client = anthropic.Anthropic()

  SYSTEM = "You are an AI assistant analyzing a large document. <document>...</document>"

  # Turn 1: opt in with previous_message_id=None
  r1 = client.beta.messages.create(
      model="claude-opus-5-6",
      max_tokens=1024,
      cache_control={"type": "ephemeral"},
      system=SYSTEM,
      messages=[{"role": "user", "content": "Summarize section 1."}],
      diagnostics={"previous_message_id": None},
  )

  # Turn 2: reference the previous response id
  r2 = client.beta.messages.create(
      model="claude-opus-5-6",
      max_tokens=1024,
      cache_control={"type": "ephemeral"},
      system=SYSTEM,
      messages=[
          {"role": "user", "content": "Summarize section 1."},
          {"role": "assistant", "content": r1.content},
          {"role": "user", "content": "Now summarize section 2."},
      ],
      diagnostics={"previous_message_id": r1.id},
  )

  diagnostics = r2.diagnostics
  if diagnostics is None:
      print("No divergence detected.")
  elif diagnostics.cache_miss_reason is None:
      print("Comparison still pending.")
  else:
      print(f"cache_miss_reason: {diagnostics.cache_miss_reason.type}")
  ```

  ```typescript TypeScript
  import Anthropic from "@anthropic-ai/sdk";

  const client = new Anthropic();

  const SYSTEM = "You are an AI assistant analyzing a large document. <document>...</document>";

  // Turn 1: opt in with previous_message_id: null
  const r1 = await client.beta.messages.create({
    model: "claude-opus-5-6",
    max_tokens: 1024,
    cache_control: { type: "ephemeral" },
    system: SYSTEM,
    messages: [{ role: "user", content: "Summarize section 1." }],
    diagnostics: { previous_message_id: null }
  });

  // Turn 2: reference the previous response id
  const r2 = await client.beta.messages.create({
    model: "claude-opus-5-6",
    max_tokens: 1024,
    cache_control: { type: "ephemeral" },
    system: SYSTEM,
    messages: [
      { role: "user", content: "Summarize section 1." },
      { role: "assistant", content: r1.content },
      { role: "user", content: "Now summarize section 2." }
    ],
    diagnostics: { previous_message_id: r1.id }
  });

  if (r2.diagnostics === null) {
    console.log("No divergence detected.");
  } else if (r2.diagnostics.cache_miss_reason === null) {
    console.log("Comparison still pending.");
  } else {
    console.log(`cache_miss_reason: ${r2.diagnostics.cache_miss_reason.type}`);
  }
  ```

  ```csharp C#
  using Anthropic;
  using Anthropic.Models.Beta;
  using Anthropic.Models.Beta.Messages;
  using Messages = Anthropic.Models.Messages;

  AnthropicClient client = new();

  var system = "You are an AI assistant analyzing a large document. <document>...</document>";

  // Turn 1: opt in with PreviousMessageID = null
  var r1 = await client.Beta.Messages.Create(
      new()
      {
          Model = Messages::Model.ClaudeOpus5_6,
          MaxTokens = 1024,
          CacheControl = new(),
          System = system,
          Messages = [new BetaUserMessageParam { Content = "Summarize section 1." }],
          Diagnostics = new() { PreviousMessageID = null },
      }
  );

  // Turn 2: reference the previous response id
  var r2 = await client.Beta.Messages.Create(
      new()
      {
          Model = Messages::Model.ClaudeOpus5_6,
          MaxTokens = 1024,
          CacheControl = new(),
          System = system,
          Messages =
          [
              new BetaUserMessageParam { Content = "Summarize section 1." },
              new BetaAssistantMessageParam
              {
                  Content = r1.Content.Select(block => new BetaContentBlockParam(block.Json)).ToList(),
              },
              new BetaUserMessageParam { Content = "Now summarize section 2." },
          ],
          Diagnostics = new() { PreviousMessageID = r1.ID },
      }
  );

  Console.WriteLine(r2.Diagnostics switch
  {
      null => "No divergence detected.",
      { CacheMissReason: null } => "Comparison still pending.",
      { CacheMissReason.Type: var type } => $"cache_miss_reason: {type.Raw()}",
  });
  ```

  ```go Go
  package main

  import (
  	"context"
  	"fmt"

  	"github.com/anthropics/anthropic-sdk-go/v2"
  	"github.com/anthropics/anthropic-sdk-go/v2/packages/param"
  )

  func main() {
  	client := anthropic.NewClient()
  	ctx := context.Background()

  	system := []anthropic.BetaTextBlockParam{
  		{Text: "You are an AI assistant analyzing a large document. <document>...</document>"},
  	}

  	// Turn 1: opt in with an explicit null previous_message_id
  	r1, err := client.Beta.Messages.New(ctx, anthropic.BetaMessageNewParams{
  		Model:        anthropic.ModelClaudeOpus5_6,
  		MaxTokens:    1024,
  		CacheControl: anthropic.BetaCacheControlEphemeralParam{},
  		System:       system,
  		Messages: []anthropic.BetaMessageParam{
  			anthropic.NewBetaUserMessage(anthropic.NewBetaTextBlock("Summarize section 1.")),
  		},
  		Diagnostics: anthropic.BetaDiagnosticsParam{
  			PreviousMessageID: param.Null[string](),
  		},
  	})
  	if err != nil {
  		panic(err)
  	}

  	// Turn 2: reference the previous response id
  	r2, err := client.Beta.Messages.New(ctx, anthropic.BetaMessageNewParams{
  		Model:        anthropic.ModelClaudeOpus5_6,
  		MaxTokens:    1024,
  		CacheControl: anthropic.BetaCacheControlEphemeralParam{},
  		System:       system,
  		Messages: []anthropic.BetaMessageParam{
  			anthropic.NewBetaUserMessage(anthropic.NewBetaTextBlock("Summarize section 1.")),
  			r1.ToParam(),
  			anthropic.NewBetaUserMessage(anthropic.NewBetaTextBlock("Now summarize section 2.")),
  		},
  		Diagnostics: anthropic.BetaDiagnosticsParam{
  			PreviousMessageID: anthropic.String(r1.ID),
  		},
  	})
  	if err != nil {
  		panic(err)
  	}

  	switch {
  	case !r2.JSON.Diagnostics.Valid():
  		fmt.Println("No divergence detected.")
  	case !r2.Diagnostics.JSON.CacheMissReason.Valid():
  		fmt.Println("Comparison still pending.")
  	default:
  		fmt.Printf("cache_miss_reason: %s\n", r2.Diagnostics.CacheMissReason.Type)
  	}
  }
  ```

  ```java Java
  import com.anthropic.client.okhttp.AnthropicOkHttpClient;
  import com.anthropic.models.beta.messages.BetaCacheControlEphemeral;
  import com.anthropic.models.beta.messages.BetaDiagnosticsParam;
  import com.anthropic.models.beta.messages.MessageCreateParams;
  import com.anthropic.models.messages.Model;

  void main() {
      var client = AnthropicOkHttpClient.fromEnv();

      var system = "You are an AI assistant analyzing a large document. <document>...</document>";

      var r1 = client.beta().messages().create(
          MessageCreateParams.builder()
              .model(Model.CLAUDE_OPUS_5_6)
              .maxTokens(1024)
              .cacheControl(BetaCacheControlEphemeral.builder().build())
              .system(system)
              .addUserMessage("Summarize section 1.")
              // Pass null on the first turn to opt in without a prior message to compare.
              .diagnostics(BetaDiagnosticsParam.builder().previousMessageId((String) null).build())
              .build()
      );

      // Turn 2: reference the previous response id
      var r2 = client.beta().messages().create(
          MessageCreateParams.builder()
              .model(Model.CLAUDE_OPUS_5_6)
              .maxTokens(1024)
              .cacheControl(BetaCacheControlEphemeral.builder().build())
              .system(system)
              .addUserMessage("Summarize section 1.")
              .addMessage(r1)
              .addUserMessage("Now summarize section 2.")
              .diagnostics(BetaDiagnosticsParam.builder().previousMessageId(r1.id()).build())
              .build()
      );

      if (r2.diagnostics().isEmpty()) {
          IO.println("No divergence detected.");
      } else if (r2.diagnostics().get().cacheMissReason().isEmpty()) {
          IO.println("Comparison still pending.");
      } else {
          var reason = r2.diagnostics().get().cacheMissReason().get();
          IO.println("cache_miss_reason: " + reason.type().asString());
      }
  }
  ```

  ```php PHP
  use Anthropic\Beta\Messages\BetaCacheControlEphemeral;
  use Anthropic\Beta\Messages\BetaDiagnosticsParam;
  use Anthropic\Client;
  use Anthropic\Messages\Model;

  $client = new Client();

  $system = 'You are an AI assistant analyzing a large document. <document>...</document>';

  // Turn 1: opt in with a previous message id of null
  $r1 = $client->beta->messages->create(
      model: Model::CLAUDE_OPUS_5_6,
      maxTokens: 1024,
      cacheControl: new BetaCacheControlEphemeral,
      system: $system,
      messages: [
          ['role' => 'user', 'content' => 'Summarize section 1.'],
      ],
      diagnostics: (new BetaDiagnosticsParam)->withPreviousMessageID(null),
  );

  // Turn 2: reference the previous response id
  $r2 = $client->beta->messages->create(
      model: Model::CLAUDE_OPUS_5_6,
      maxTokens: 1024,
      cacheControl: new BetaCacheControlEphemeral,
      system: $system,
      messages: [
          ['role' => 'user', 'content' => 'Summarize section 1.'],
          ['role' => 'assistant', 'content' => $r1->content],
          ['role' => 'user', 'content' => 'Now summarize section 2.'],
      ],
      diagnostics: (new BetaDiagnosticsParam)->withPreviousMessageID($r1->id),
  );

  echo match (true) {
      $r2->diagnostics === null => "No divergence detected.\n",
      $r2->diagnostics->cacheMissReason === null => "Comparison still pending.\n",
      default => "cache_miss_reason: {$r2->diagnostics->cacheMissReason->type}\n",
  };
  ```

  ```ruby Ruby
  require "anthropic"

  client = Anthropic::Client.new

  SYSTEM = "You are an AI assistant analyzing a large document. <document>...</document>"

  # Turn 1: opt in with previous_message_id: nil
  r1 = client.beta.messages.create(
    model: Anthropic::Model::CLAUDE_OPUS_5_6,
    max_tokens: 1024,
    cache_control: {type: "ephemeral"},
    system_: SYSTEM,
    messages: [
      {role: "user", content: "Summarize section 1."}
    ],
    diagnostics: {previous_message_id: nil}
  )

  # Turn 2: reference the previous response id
  r2 = client.beta.messages.create(
    model: Anthropic::Model::CLAUDE_OPUS_5_6,
    max_tokens: 1024,
    cache_control: {type: "ephemeral"},
    system_: SYSTEM,
    messages: [
      {role: "user", content: "Summarize section 1."},
      {role: "assistant", content: r1.content},
      {role: "user", content: "Now summarize section 2."}
    ],
    diagnostics: {previous_message_id: r1.id}
  )

  case r2.diagnostics
  in nil
    puts "No divergence detected."
  in {cache_miss_reason: nil}
    puts "Comparison still pending."
  in {cache_miss_reason: {type:}}
    puts "cache_miss_reason: #{type}"
  end
  ```

  ```rust Rust
  use anthropic::{
      Client, Nullable,
      types::{
          beta::messages::{
              BetaCacheControl, BetaDiagnosticsParam, BetaMessageParam, MessageCreateParams,
          },
          messages::Model,
      },
  };

  #[tokio::main]
  async fn main() -> anthropic::Result<()> {
      let client = Client::from_env()?;

      let system = "You are an AI assistant analyzing a large document. <document>...</document>";

      // Turn 1: opt in with a previous_message_id of null
      let question = BetaMessageParam::user("Summarize section 1.");
      let params = MessageCreateParams::builder()
          .model(Model::ClaudeOpus5_6)
          .max_tokens(1024)
          .messages([question])
          .cache_control(BetaCacheControl::ephemeral())
          .system(system)
          .diagnostics(BetaDiagnosticsParam::new().previous_message_id(Nullable::Null))
          .build();
      let first = client.beta().messages().create(&params).await?;

      // Turn 2: reference the previous response id
      let params = params
          .diagnostics(BetaDiagnosticsParam::new().previous_message_id(&first.id))
          .add_message(first)
          .add_message(BetaMessageParam::user("Now summarize section 2."));
      let second = client.beta().messages().create(params).await?;

      match second.diagnostics {
          None => println!("No divergence detected."),
          Some(diagnostics) => match diagnostics.cache_miss_reason {
              None => println!("Comparison still pending."),
              Some(reason) => println!("cache_miss_reason: {}", reason.kind()),
          },
      }
      Ok(())
  }
  ```
</CodeGroup>
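
To exercise the branch that handles `cache_miss_reason`, you can force a divergence on turn 2. The sketch below only builds request bodies and sends nothing. The `next_turn` helper, the `msg_example_1` id, and the stubbed turn 1 response are hypothetical.

```python
import copy
import json


def next_turn(previous_request: dict, previous_response: dict, question: str) -> dict:
    # Hypothetical helper: copy the prior request so its prefix is reused unchanged,
    # append the new turn, and point diagnostics at the prior response.
    request = copy.deepcopy(previous_request)
    request["messages"].append({"role": "assistant", "content": previous_response["content"]})
    request["messages"].append({"role": "user", "content": question})
    request["diagnostics"] = {"previous_message_id": previous_response["id"]}
    return request


turn1 = {
    "model": "claude-opus-5-6",
    "max_tokens": 1024,
    "cache_control": {"type": "ephemeral"},
    "system": "You are an AI assistant analyzing a large document. <document>...</document>",
    "messages": [{"role": "user", "content": "Summarize section 1."}],
    "diagnostics": {"previous_message_id": None},  # serializes as null
}

# Hypothetical stub standing in for the real turn 1 response.
response1 = {
    "id": "msg_example_1",
    "content": [{"type": "text", "text": "Section 1 covers..."}],
}

turn2 = next_turn(turn1, response1, "Now summarize section 2.")

# Deliberately edit the system prompt so this body diverges from turn 1.
diverged = copy.deepcopy(turn2)
diverged["system"] += " Answer briefly."

print(json.dumps(diverged, indent=2))
```

With a real response in place of the stub, sending `turn2` should report no divergence, while sending `diverged` should point at the system prompt once the comparison completes.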

## Streaming

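In streaming responses, `diagnostics` appears on the `message_start` event. The following examples show turn 2 only: they continue from turn 1 in [Basic usage](https://platform.claude.com/docs/en/build-with-claude/cache-diagnostics#basic-usage) and reuse its client, system prompt, and first response.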

<CodeGroup>
  ```bash cURL
  # Turn 2: stream the response. diagnostics arrives on the message_start event;
  # a null value means no divergence was found.
  curl -sS --fail-with-body https://api.anthropic.com/v1/messages \
    -H "x-api-key: $ANTHROPIC_API_KEY" \
    -H "anthropic-version: 2026-10-21" \
    -H "content-type: application/json" \
    -d '{
      "model": "claude-opus-5-6",
      "max_tokens": 1024,
      "stream": true,
      "cache_control": {"type": "ephemeral"},
      "system": "You are an AI assistant analyzing a large document. <document>...</document>",
      "messages": [
        {"role": "user", "content": "Summarize section 1."},
        {"role": "assistant", "content": "Section 1 covers..."},
        {"role": "user", "content": "Now summarize section 2."}
      ],
      "diagnostics": {"previous_message_id": "'"$message_id"'"}
    }'
  ```

  ```bash CLI
  # Turn 2: stream. With --stream the CLI emits each SSE event as one JSON object.
  # diagnostics arrives on the message_start event.
  # message_id must hold the id from the turn 1 response.
  ant beta:messages create --stream <<YAML
  model: claude-opus-5-6
  max_tokens: 1024
  cache_control:
    type: ephemeral
  system: "You are an AI assistant analyzing a large document. <document>...</document>"
  messages:
    - role: user
      content: Summarize section 1.
    - role: assistant
      content: Section 1 covers...
    - role: user
      content: Now summarize section 2.
  diagnostics:
    previous_message_id: $message_id
  YAML
  ```

  ```python Python
  # Turn 2: stream, referencing the previous response id
  with client.beta.messages.stream(
      model="claude-opus-5-6",
      max_tokens=1024,
      cache_control={"type": "ephemeral"},
      system=SYSTEM,
      messages=[
          {"role": "user", "content": "Summarize section 1."},
          {"role": "assistant", "content": r1.content},
          {"role": "user", "content": "Now summarize section 2."},
      ],
      diagnostics={"previous_message_id": r1.id},
  ) as stream:
      for text in stream.text_stream:
          print(text, end="", flush=True)
      print()
      r2 = stream.get_final_message()

  diagnostics = r2.diagnostics
  if diagnostics is None:
      print("No divergence detected.")
  elif diagnostics.cache_miss_reason is None:
      print("Comparison still pending.")
  else:
      print(f"cache_miss_reason: {diagnostics.cache_miss_reason.type}")
  ```

  ```typescript TypeScript
  // Turn 2: stream, referencing the previous response id
  const stream = client.beta.messages.stream({
    model: "claude-opus-5-6",
    max_tokens: 1024,
    cache_control: { type: "ephemeral" },
    system: SYSTEM,
    messages: [
      { role: "user", content: "Summarize section 1." },
      { role: "assistant", content: r1.content },
      { role: "user", content: "Now summarize section 2." }
    ],
    diagnostics: { previous_message_id: r1.id }
  });

  for await (const event of stream) {
    if (event.type === "content_block_delta" && event.delta.type === "text_delta") {
      process.stdout.write(event.delta.text);
    }
  }
  process.stdout.write("\n");

  // diagnostics arrives on message_start and is carried through to the final message
  const r2 = await stream.finalMessage();

  if (r2.diagnostics === null) {
    console.log("No divergence detected.");
  } else if (r2.diagnostics.cache_miss_reason === null) {
    console.log("Comparison still pending.");
  } else {
    console.log(`cache_miss_reason: ${r2.diagnostics.cache_miss_reason.type}`);
  }
  ```

  ```csharp C#
  // Turn 2: stream, referencing the previous response id
  BetaDiagnostics? diagnostics = null;

  var stream = client.Beta.Messages.CreateStreaming(
      new()
      {
          Model = Messages::Model.ClaudeOpus5_6,
          MaxTokens = 1024,
          CacheControl = new(),
          System = system,
          Messages =
          [
              new BetaUserMessageParam { Content = "Summarize section 1." },
              new BetaAssistantMessageParam
              {
                  Content = r1.Content.Select(block => new BetaContentBlockParam(block.Json)).ToList(),
              },
              new BetaUserMessageParam { Content = "Now summarize section 2." },
          ],
          Diagnostics = new() { PreviousMessageID = r1.ID },
      }
  );

  await foreach (var streamEvent in stream)
  {
      if (streamEvent.TryPickStart(out var start))
      {
          // diagnostics arrives on the message_start event
          diagnostics = start.Message.Diagnostics;
      }
      else if (streamEvent.TryPickContentBlockDelta(out var delta) && delta.Delta.TryPickText(out var textDelta))
      {
          Console.Write(textDelta.Text);
      }
  }
  Console.WriteLine();

  Console.WriteLine(diagnostics switch
  {
      null => "No divergence detected.",
      { CacheMissReason: null } => "Comparison still pending.",
      { CacheMissReason.Type: var type } => $"cache_miss_reason: {type.Raw()}",
  });
  ```

  ```go Go
  // Turn 2: stream, referencing the previous response id
  stream := client.Beta.Messages.NewStreaming(ctx, anthropic.BetaMessageNewParams{
  	Model:        anthropic.ModelClaudeOpus5_6,
  	MaxTokens:    1024,
  	CacheControl: anthropic.BetaCacheControlEphemeralParam{},
  	System:       system,
  	Messages: []anthropic.BetaMessageParam{
  		anthropic.NewBetaUserMessage(anthropic.NewBetaTextBlock("Summarize section 1.")),
  		r1.ToParam(),
  		anthropic.NewBetaUserMessage(anthropic.NewBetaTextBlock("Now summarize section 2.")),
  	},
  	Diagnostics: anthropic.BetaDiagnosticsParam{
  		PreviousMessageID: anthropic.String(r1.ID),
  	},
  })
  defer stream.Close()

  // diagnostics arrives on message_start; Accumulate carries it into r2
  var r2 anthropic.BetaMessage
  for stream.Next() {
  	if err := r2.Accumulate(stream.Current()); err != nil {
  		panic(err)
  	}
  }
  if err := stream.Err(); err != nil {
  	panic(err)
  }

  switch {
  case !r2.JSON.Diagnostics.Valid():
  	fmt.Println("No divergence detected.")
  case !r2.Diagnostics.JSON.CacheMissReason.Valid():
  	fmt.Println("Comparison still pending.")
  default:
  	fmt.Printf("cache_miss_reason: %s\n", r2.Diagnostics.CacheMissReason.Type)
  }
  ```

  ```java Java
  // Also requires: import com.anthropic.helpers.BetaMessageAccumulator;
  // Turn 2: stream, referencing the previous response id
  var params = MessageCreateParams.builder()
      .model(Model.CLAUDE_OPUS_5_6)
      .maxTokens(1024)
      .cacheControl(BetaCacheControlEphemeral.builder().build())
      .system(system)
      .addUserMessage("Summarize section 1.")
      .addMessage(r1)
      .addUserMessage("Now summarize section 2.")
      .diagnostics(BetaDiagnosticsParam.builder().previousMessageId(r1.id()).build())
      .build();

  var accumulator = BetaMessageAccumulator.create();
  try (var streamResponse = client.beta().messages().createStreaming(params)) {
      streamResponse.stream()
          .peek(accumulator::accumulate)
          .flatMap(event -> event.contentBlockDelta().stream())
          .flatMap(deltaEvent -> deltaEvent.delta().text().stream())
          .forEach(textDelta -> IO.print(textDelta.text()));
      IO.println("");
  }

  // diagnostics arrives on message_start and is carried through to the accumulated message
  var diagnostics = accumulator.message().diagnostics();
  if (diagnostics.isEmpty()) {
      IO.println("No divergence detected.");
  } else if (diagnostics.get().cacheMissReason().isEmpty()) {
      IO.println("Comparison still pending.");
  } else {
      var reason = diagnostics.get().cacheMissReason().get();
      IO.println("cache_miss_reason: " + reason.type().asString());
  }
  ```

  ```php PHP
  // Turn 2: stream, referencing the previous response id
  $stream = $client->beta->messages->createStream(
      model: Model::CLAUDE_OPUS_5_6,
      maxTokens: 1024,
      cacheControl: new BetaCacheControlEphemeral,
      system: $system,
      messages: [
          ['role' => 'user', 'content' => 'Summarize section 1.'],
          ['role' => 'assistant', 'content' => $r1->content],
          ['role' => 'user', 'content' => 'Now summarize section 2.'],
      ],
      diagnostics: (new BetaDiagnosticsParam)->withPreviousMessageID($r1->id),
  );

  $diagnostics = null;
  foreach ($stream as $event) {
      switch (true) {
          case $event instanceof \Anthropic\Beta\Messages\BetaRawMessageStartEvent:
              // diagnostics arrives on the message_start event's embedded BetaMessage
              $diagnostics = $event->message->diagnostics;
              break;
          case $event instanceof \Anthropic\Beta\Messages\BetaRawContentBlockDeltaEvent:
              if ($event->delta instanceof \Anthropic\Beta\Messages\BetaTextDelta) {
                  echo $event->delta->text;
              }
              break;
      }
  }
  echo PHP_EOL;

  echo match (true) {
      $diagnostics === null => "No divergence detected.\n",
      $diagnostics->cacheMissReason === null => "Comparison still pending.\n",
      default => "cache_miss_reason: {$diagnostics->cacheMissReason->type}\n",
  };
  ```

  ```ruby Ruby
  # Turn 2: stream, referencing the previous response id
  stream = client.beta.messages.stream(
    model: Anthropic::Model::CLAUDE_OPUS_5_6,
    max_tokens: 1024,
    cache_control: {type: "ephemeral"},
    system_: SYSTEM,
    messages: [
      {role: "user", content: "Summarize section 1."},
      {role: "assistant", content: r1.content},
      {role: "user", content: "Now summarize section 2."}
    ],
    diagnostics: {previous_message_id: r1.id}
  )

  stream.each do |event|
    print(event.text) if event.is_a?(Anthropic::Streaming::TextEvent)
  end
  puts

  # diagnostics arrives on message_start and is retained on the accumulated message
  r2 = stream.accumulated_message

  case r2.diagnostics
  in nil
    puts "No divergence detected."
  in {cache_miss_reason: nil}
    puts "Comparison still pending."
  in {cache_miss_reason: {type:}}
    puts "cache_miss_reason: #{type}"
  end
  ```

  ```rust Rust
  use std::io::{Write, stdout};

  // Turn 2: stream, referencing the previous response id
  let params = params
      .diagnostics(BetaDiagnosticsParam::new().previous_message_id(&first.id))
      .add_message(first)
      .add_message(BetaMessageParam::user("Now summarize section 2."));
  let call = client.beta().messages().create_stream(params);
  let mut stream = call.accumulate().await?;
  while let Some(event) = stream.try_next().await? {
      if let Some(text) = event.text_delta() {
          print!("{text}");
          stdout().flush()?;
      }
  }
  println!();
  let second = stream.final_message().await?;

  match second.diagnostics {
      None => println!("No divergence detected."),
      Some(diagnostics) => match diagnostics.cache_miss_reason {
          None => println!("Comparison still pending."),
          Some(reason) => println!("cache_miss_reason: {}", reason.kind()),
      },
  }
  ```
</CodeGroup>

The `message_start` event carries the full `diagnostics` field; see [Response format](https://platform.claude.com/docs/en/build-with-claude/cache-diagnostics#response-format) for the possible values.
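
If you read the server-sent events directly instead of using an SDK, you can pull the field out of the `message_start` payload yourself. This is a minimal sketch, assuming each event's JSON fits on a single `data:` line. The `diagnostics_from_sse` helper and the trimmed sample lines are hypothetical.

```python
import json
from typing import Iterable, Optional


def diagnostics_from_sse(lines: Iterable[str]) -> Optional[dict]:
    # Hypothetical helper: return the diagnostics value from message_start.
    for line in lines:
        if not line.startswith("data:"):
            continue  # skip "event:" lines and blank separators
        # Assumption: one complete JSON object per data line.
        event = json.loads(line[len("data:"):])
        if event.get("type") == "message_start":
            return event["message"].get("diagnostics")
    raise ValueError("stream ended without a message_start event")


# Hypothetical sample, trimmed to the fields the helper reads.
sample = [
    "event: message_start",
    'data: {"type": "message_start", "message": {"diagnostics": {"cache_miss_reason": null}}}',
    "",
    "event: message_stop",
    'data: {"type": "message_stop"}',
]

print(diagnostics_from_sse(sample))  # {'cache_miss_reason': None}
```

The helper raises instead of returning `None` when `message_start` is missing, so a truncated stream is not mistaken for "no divergence detected."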

## Threading diagnostics through a conversation loop

In a multi-turn conversation, carry the latest response `id` forward as `previous_message_id` on every turn. The first iteration passes `null` to opt in; each subsequent iteration passes the `id` from the previous response.
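
If one process interleaves several conversations, keep the latest `id` per conversation so that each request is compared against its own previous turn. One way to sketch that bookkeeping follows; the `DiagnosticsTracker` class, the conversation keys, and the response ids are hypothetical.

```python
class DiagnosticsTracker:
    """Hypothetical helper that remembers the last response id per conversation."""

    def __init__(self) -> None:
        self._last_id: dict[str, str] = {}

    def param(self, conversation: str) -> dict:
        # An unseen conversation yields None, which opts in on the first turn.
        return {"previous_message_id": self._last_id.get(conversation)}

    def record(self, conversation: str, response_id: str) -> None:
        # Call after each response so the next turn references it.
        self._last_id[conversation] = response_id


tracker = DiagnosticsTracker()
tracker.record("conversation-a", "msg_example_a1")  # hypothetical id

print(tracker.param("conversation-a"))  # {'previous_message_id': 'msg_example_a1'}
print(tracker.param("conversation-b"))  # {'previous_message_id': None}
```

For a single conversation, one variable is enough.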

<CodeGroup exclude="shell:cURL, shell:CLI">
  <CodeGroupItem language="cURL">
    This workflow needs more logic than a single shell command. Use the Anthropic SDK to run the loop. Each turn sends the same HTTP request as in [Basic usage](https://platform.claude.com/docs/en/build-with-claude/cache-diagnostics#basic-usage).
  </CodeGroupItem>

  <CodeGroupItem language="CLI">
    This workflow needs more logic than a single shell command. Use the Anthropic SDK to run the loop. Each turn sends the same request as in [Basic usage](https://platform.claude.com/docs/en/build-with-claude/cache-diagnostics#basic-usage).
  </CodeGroupItem>

  ```python Python
  import anthropic

  client = anthropic.Anthropic()

  SYSTEM = "You are an AI assistant analyzing a large document. <document>...</document>"

  messages = []
  prev_id = None

  for turn, user_message in enumerate(
      ["Summarize section 1.", "Now section 2.", "Now section 3."]
  ):
      messages.append({"role": "user", "content": user_message})

      response = client.beta.messages.create(
          model="claude-opus-5-6",
          max_tokens=1024,
          cache_control={"type": "ephemeral"},
          system=SYSTEM,
          messages=messages,
          diagnostics={"previous_message_id": prev_id},
      )

      if (
          response.diagnostics is not None
          and response.diagnostics.cache_miss_reason is not None
      ):
          print(
              f"Turn {turn + 1} cache_miss_reason: {response.diagnostics.cache_miss_reason.type}"
          )

      messages.append({"role": "assistant", "content": response.content})
      prev_id = response.id
  ```

  ```typescript TypeScript
  import Anthropic from "@anthropic-ai/sdk";
  import type { BetaMessage, BetaMessageParam } from "@anthropic-ai/sdk/resources/beta";

  const client = new Anthropic();

  const SYSTEM = "You are an AI assistant analyzing a large document. <document>...</document>";

  const prompts = ["Summarize section 1.", "Now section 2.", "Now section 3."];

  const messages: BetaMessageParam[] = [];
  let prevId: string | null = null;

  for (const [turn, prompt] of prompts.entries()) {
    messages.push({ role: "user", content: prompt });

    const response: BetaMessage = await client.beta.messages.create({
      model: "claude-opus-5-6",
      max_tokens: 1024,
      cache_control: { type: "ephemeral" },
      system: SYSTEM,
      messages,
      diagnostics: { previous_message_id: prevId }
    });

    if (response.diagnostics?.cache_miss_reason) {
      console.log(
        `Turn ${turn + 1} cache_miss_reason: ${response.diagnostics.cache_miss_reason.type}`
      );
    }

    messages.push({ role: "assistant", content: response.content });
    prevId = response.id;
  }
  ```

  ```csharp C#
  using Anthropic;
  using Anthropic.Models.Beta;
  using Anthropic.Models.Beta.Messages;
  using Messages = Anthropic.Models.Messages;

  AnthropicClient client = new();

  var system = "You are an AI assistant analyzing a large document. <document>...</document>";

  List<BetaMessageParam> messages = [];
  string? prevId = null;
  string[] prompts = ["Summarize section 1.", "Now section 2.", "Now section 3."];

  for (int turn = 0; turn < prompts.Length; turn++)
  {
      messages.Add(new BetaUserMessageParam { Content = prompts[turn] });

      var response = await client.Beta.Messages.Create(
          new()
          {
              Model = Messages::Model.ClaudeOpus5_6,
              MaxTokens = 1024,
              CacheControl = new(),
              System = system,
              Messages = messages,
              Diagnostics = new() { PreviousMessageID = prevId },
          }
      );

      if (response.Diagnostics?.CacheMissReason is { Type: var type })
      {
          Console.WriteLine($"Turn {turn + 1} cache_miss_reason: {type.Raw()}");
      }

      messages.Add(
          new BetaAssistantMessageParam
          {
              Content = response.Content.Select(block => new BetaContentBlockParam(block.Json)).ToList(),
          }
      );
      prevId = response.ID;
  }
  ```

  ```go Go
  client := anthropic.NewClient()
  ctx := context.Background()

  system := []anthropic.BetaTextBlockParam{
  	{Text: "You are an AI assistant analyzing a large document. <document>...</document>"},
  }

  prompts := []string{"Summarize section 1.", "Now section 2.", "Now section 3."}

  var messages []anthropic.BetaMessageParam
  prevID := param.Null[string]()

  for turn, prompt := range prompts {
  	messages = append(messages, anthropic.NewBetaUserMessage(anthropic.NewBetaTextBlock(prompt)))

  	response, err := client.Beta.Messages.New(ctx, anthropic.BetaMessageNewParams{
  		Model:        anthropic.ModelClaudeOpus5_6,
  		MaxTokens:    1024,
  		CacheControl: anthropic.BetaCacheControlEphemeralParam{},
  		System:       system,
  		Messages:     messages,
  		Diagnostics: anthropic.BetaDiagnosticsParam{
  			PreviousMessageID: prevID,
  		},
  	})
  	if err != nil {
  		panic(err)
  	}

  	if response.JSON.Diagnostics.Valid() && response.Diagnostics.JSON.CacheMissReason.Valid() {
  		fmt.Printf("Turn %d cache_miss_reason: %s\n", turn+1, response.Diagnostics.CacheMissReason.Type)
  	}

  	messages = append(messages, response.ToParam())
  	prevID = anthropic.String(response.ID)
  }
  ```

  ```java Java
  import com.anthropic.client.okhttp.AnthropicOkHttpClient;
  import com.anthropic.models.beta.messages.BetaCacheControlEphemeral;
  import com.anthropic.models.beta.messages.BetaDiagnosticsParam;
  import com.anthropic.models.beta.messages.BetaMessageParam;
  import com.anthropic.models.beta.messages.MessageCreateParams;
  import com.anthropic.models.messages.Model;

  void main() {
      var client = AnthropicOkHttpClient.fromEnv();

      var system = "You are an AI assistant analyzing a large document. <document>...</document>";
      var prompts = List.of("Summarize section 1.", "Now section 2.", "Now section 3.");

      var messages = new ArrayList<BetaMessageParam>();
      String prevId = null;

      for (var turn = 0; turn < prompts.size(); turn++) {
          messages.add(BetaMessageParam.ofUser(prompts.get(turn)));

          var response = client.beta().messages().create(
              MessageCreateParams.builder()
                  .model(Model.CLAUDE_OPUS_5_6)
                  .maxTokens(1024)
                  .cacheControl(BetaCacheControlEphemeral.builder().build())
                  .system(system)
                  .messages(messages)
                  .diagnostics(BetaDiagnosticsParam.builder().previousMessageId(prevId).build())
                  .build()
          );

          if (response.diagnostics().isPresent() && response.diagnostics().get().cacheMissReason().isPresent()) {
              var reason = response.diagnostics().get().cacheMissReason().get();
              IO.println("Turn " + (turn + 1) + " cache_miss_reason: " + reason.type().asString());
          }

          messages.add(response.toParam());
          prevId = response.id();
      }
  }
  ```

  ```php PHP
  use Anthropic\Beta\Messages\BetaCacheControlEphemeral;
  use Anthropic\Beta\Messages\BetaDiagnosticsParam;
  use Anthropic\Client;
  use Anthropic\Messages\Model;

  $client = new Client();

  $system = 'You are an AI assistant analyzing a large document. <document>...</document>';

  $messages = [];
  $prevId = null;

  foreach (['Summarize section 1.', 'Now section 2.', 'Now section 3.'] as $index => $userMsg) {
      $turn = $index + 1;
      $messages[] = ['role' => 'user', 'content' => $userMsg];

      $response = $client->beta->messages->create(
          model: Model::CLAUDE_OPUS_5_6,
          maxTokens: 1024,
          cacheControl: new BetaCacheControlEphemeral,
          system: $system,
          messages: $messages,
          diagnostics: (new BetaDiagnosticsParam)->withPreviousMessageID($prevId),
      );

      if ($response->diagnostics?->cacheMissReason !== null) {
          echo "Turn {$turn} cache_miss_reason: {$response->diagnostics->cacheMissReason->type}\n";
      }

      $messages[] = ['role' => 'assistant', 'content' => $response->content];
      $prevId = $response->id;
  }
  ```

  ```ruby Ruby
  require "anthropic"

  client = Anthropic::Client.new

  SYSTEM = "You are an AI assistant analyzing a large document. <document>...</document>"

  messages = []
  prev_id = nil

  ["Summarize section 1.", "Now section 2.", "Now section 3."].each_with_index do |user_msg, turn|
    messages << {role: "user", content: user_msg}

    response = client.beta.messages.create(
      model: Anthropic::Model::CLAUDE_OPUS_5_6,
      max_tokens: 1024,
      cache_control: {type: "ephemeral"},
      system_: SYSTEM,
      messages: messages,
      diagnostics: {previous_message_id: prev_id}
    )

    if (reason = response.diagnostics&.cache_miss_reason)
      puts "Turn #{turn + 1} cache_miss_reason: #{reason.type}"
    end

    messages << {role: "assistant", content: response.content}
    prev_id = response.id
  end
  ```

  ```rust Rust
  use anthropic::{
      Client, Nullable,
      types::{
          beta::messages::{
              BetaCacheControl, BetaDiagnosticsParam, BetaMessageParam, MessageCreateParams,
          },
          messages::Model,
      },
  };

  #[tokio::main]
  async fn main() -> anthropic::Result<()> {
      let client = Client::from_env()?;

      let system = "You are an AI assistant analyzing a large document. <document>...</document>";
      let questions = ["Summarize section 1.", "Now section 2.", "Now section 3."];

      let mut params = MessageCreateParams::builder()
          .model(Model::ClaudeOpus5_6)
          .max_tokens(1024)
          .messages([])
          .cache_control(BetaCacheControl::ephemeral())
          .system(system)
          .build();
      let mut previous_id = Nullable::Null;

      for (turn, question) in (1..).zip(questions) {
          params = params
              .add_message(BetaMessageParam::user(question))
              .diagnostics(BetaDiagnosticsParam::new().previous_message_id(previous_id));
          let response = client.beta().messages().create(&params).await?;

          if let Some(diagnostics) = &response.diagnostics
              && let Some(reason) = &diagnostics.cache_miss_reason
          {
              println!("Turn {turn} cache_miss_reason: {}", reason.kind());
          }

          previous_id = Nullable::Some(response.id.clone());
          params = params.add_message(response);
      }
      Ok(())
  }
  ```
</CodeGroup>

## Response format

The `diagnostics` field on the response `Message` has three possible values:

| Value | Meaning |
| ----- | ----- |
| `null` | The request did not include the `diagnostics` object, `previous_message_id` was `null` (first turn, nothing to compare), or nothing diverged before the last cache breakpoint. |
| `{"cache_miss_reason": null}` | The comparison was still running when the response was serialized. This can occur when the response starts very quickly. Treat it as inconclusive and check the next turn. |
| `{"cache_miss_reason": {...}}` | A `cache_miss_reason` is attached. The `*_changed` types identify the first divergence point; `previous_message_not_found` and `unavailable` mean no comparison was produced. |

When `cache_miss_reason` is non-null, the response looks like this:

```json
{
  "id": "msg_01Xyz...",
  "type": "message",
  "role": "assistant",
  "content": [{ "type": "text", "text": "..." }],
  "usage": {
    "input_tokens": 42,
    "cache_read_input_tokens": 0,
    "cache_creation_input_tokens": 41850,
    "output_tokens": 210
  },
  "diagnostics": {
    "cache_miss_reason": {
      "type": "system_changed",
      "cache_missed_input_tokens": 41850
    }
  }
}
```
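
Two of the three values involve a `null`, and they mean different things. The following is a minimal sketch of telling them apart, assuming the response has already been decoded into a plain dictionary. The `describe_diagnostics` helper and its return labels are hypothetical names, not part of any SDK.

```python
from typing import Any


def describe_diagnostics(message: dict[str, Any]) -> str:
    """Hypothetical helper: label the `diagnostics` field of a decoded response."""
    diagnostics = message.get("diagnostics")
    if diagnostics is None:
        # Not requested, first turn, or nothing diverged before the last breakpoint.
        return "no divergence reported"

    reason = diagnostics.get("cache_miss_reason")
    if reason is None:
        # The comparison was still running: inconclusive, check the next turn.
        return "pending"

    # A `*_changed` type, `previous_message_not_found`, or `unavailable`.
    return reason["type"]


example = {
    "diagnostics": {
        "cache_miss_reason": {
            "type": "system_changed",
            "cache_missed_input_tokens": 41850,
        }
    }
}
print(describe_diagnostics(example))  # system_changed
```

Checking the two levels separately keeps a pending comparison from being logged as a matching request.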

## Cache miss reason types

`cache_miss_reason` is a discriminated union on `type`. The response reports the earliest divergence only, so fix it first; later ones might be hidden behind it.

| Type | What it means | What to change |
| ----- | ----- | ----- |
| `model_changed` | The `model` differs from the previous request (for example, a router, A/B test, or fallback selected a different model). The cache is per-model. | Hold the model constant within a cached conversation. |
| `system_changed` | The `system` parameter differs. Typically a timestamp, request ID, or other per-request value was interpolated into the system prompt. | Make the system prompt a byte-stable constant and put the changing value in the `user` message you’re about to send. |
| `tools_changed` | The `tools` array differs: tools were added, removed, or reordered between turns, or tool `input_schema` JSON was serialized non-deterministically. | Send the same tool list on every turn in a fixed order with deterministically serialized schemas (for example, sort keys). |
| `messages_changed` | The model, system, and tools all match, but an earlier entry in `messages` was altered, reordered, or removed rather than appended to. Typically conversation history was truncated or edited, or assistant turns and `tool_result` blocks were re-serialized differently on resend. | Treat the history as append-only; echo assistant `content` and tool results back verbatim. |
| `previous_message_not_found` | No stored fingerprint exists for the supplied `previous_message_id`. This is not evidence that your request changed. Typically the previous request did not include the `diagnostics` object, it came from a different workspace, or too much time has passed since it was sent. | Include the `diagnostics` object on every turn and keep consecutive turns close together in time. |
| `unavailable` | Diagnostic information was not available for this request, which was still processed normally. One cause is that `model`, `system`, and `tools` match but another prompt-affecting request parameter differs (`tool_choice`, `thinking`, `context_management`, `output_config`, `output_format`, or the set of active `anthropic-beta` headers). Another is a very long conversation where the divergence is beyond the comparison horizon. | Keep the prompt-affecting request parameters constant for the lifetime of a cached conversation. If the result persists, apply the manual checks under [Troubleshooting common issues](https://platform.claude.com/docs/en/build-with-claude/prompt-caching#troubleshooting-common-issues) on the prompt caching page. |
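
The fixes for the four `*_changed` types can live in one place: the code that builds each request. The following is one possible sketch, assuming every tool has a unique `name` and none carries its own `cache_control` marker. The `canonical_tools` and `build_request` helpers and the bracketed timestamp format are hypothetical.

```python
import json
from typing import Any, Optional

# Constants: the model and system prompt never vary within a conversation.
MODEL = "claude-opus-5-6"
SYSTEM = "You are an AI assistant analyzing a large document. <document>...</document>"


def canonical_tools(tools: list[dict[str, Any]]) -> list[dict[str, Any]]:
    """Hypothetical helper: fixed tool order and recursively sorted object keys."""
    # Assumption: tool names are unique, so sorting by name gives one fixed order.
    ordered = sorted(tools, key=lambda tool: tool["name"])
    # The round trip rebuilds every nested dict with its keys in sorted order.
    return json.loads(json.dumps(ordered, sort_keys=True))


def build_request(
    history: list[dict[str, Any]],
    tools: list[dict[str, Any]],
    text: str,
    timestamp: str,
    previous_message_id: Optional[str],
) -> dict[str, Any]:
    """Hypothetical helper: append one user turn and return the request body."""
    # The per-request value goes in the new user message and is stored as sent,
    # so later turns replay it unchanged.
    history.append({"role": "user", "content": f"[{timestamp}] {text}"})
    return {
        "model": MODEL,
        "max_tokens": 1024,
        "cache_control": {"type": "ephemeral"},
        "system": SYSTEM,
        "tools": canonical_tools(tools),
        "messages": list(history),
        "diagnostics": {"previous_message_id": previous_message_id},
    }
```

Storing the timestamped message in `history` matters: regenerating the timestamp for an earlier message on resend would trade a `system_changed` miss for a `messages_changed` one.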

<Note>
  The four `*_changed` types also carry a `cache_missed_input_tokens` integer: an estimate of how many input tokens fell after the divergence point, giving you a sense of how much cacheable prefix was lost. It is derived from byte lengths before tokenization, so treat it as a magnitude indicator rather than a billing number. It can differ from (and occasionally exceed) `usage.input_tokens`.
</Note>
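
Because the estimate indicates magnitude, one plausible use is ranking causes across many turns to decide what to fix first. This sketch assumes responses were logged as plain dictionaries. The `missed_tokens_by_type` helper is hypothetical, and the token counts in `log` are placeholder values.

```python
from collections import Counter
from collections.abc import Iterable
from typing import Any


def missed_tokens_by_type(responses: Iterable[dict[str, Any]]) -> Counter:
    """Hypothetical helper: sum estimated missed tokens per `*_changed` type."""
    totals: Counter = Counter()
    for response in responses:
        reason = (response.get("diagnostics") or {}).get("cache_miss_reason")
        # Only the `*_changed` types carry `cache_missed_input_tokens`.
        if reason is not None and reason["type"].endswith("_changed"):
            totals[reason["type"]] += reason["cache_missed_input_tokens"]
    return totals


# Placeholder data for illustration only.
log = [
    {"diagnostics": None},
    {"diagnostics": {"cache_miss_reason": {"type": "system_changed", "cache_missed_input_tokens": 40000}}},
    {"diagnostics": {"cache_miss_reason": {"type": "messages_changed", "cache_missed_input_tokens": 900}}},
    {"diagnostics": {"cache_miss_reason": {"type": "unavailable"}}},
    {"diagnostics": {"cache_miss_reason": {"type": "messages_changed", "cache_missed_input_tokens": 1100}}},
]
print(missed_tokens_by_type(log).most_common())
# [('system_changed', 40000), ('messages_changed', 2000)]
```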

## Reading diagnostics alongside usage

`diagnostics` tells you whether your request changed, and `usage.cache_read_input_tokens` tells you whether the cache hit. Combining them tells you where to look.

This matrix applies to turns where you passed a real `previous_message_id`. It does not apply in these cases:

* **First turn (`previous_message_id: null`):** `diagnostics` is always `null`, and `cache_read_input_tokens` is normally zero because the cache is being written, not read. No troubleshooting is needed.
* **`cache_miss_reason` is `null`:** The comparison is still pending; check the next turn.
* **`type` is `previous_message_not_found` or `unavailable`:** No comparison was produced.

| Diagnostics result | Cache read tokens | Interpretation |
| ----- | ----- | ----- |
| `null` | high | The cache hit. |
| `null` | low or zero | Your requests match, but there was no cache entry to read: it had expired, or the prompt is shorter than the [minimum cacheable length](https://platform.claude.com/docs/en/build-with-claude/prompt-caching#cache-limitations). |
| `cache_miss_reason` is a `*_changed` type | low or zero | The request changed; fix the cause indicated by `type`. |
| `cache_miss_reason` is a `*_changed` type | high | Rare. A change occurred late in the prompt but an earlier `cache_control` breakpoint still hit. Worth fixing, but low impact. |
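
The matrix and its exclusions can be sketched as a small decision function. The matrix does not define "high", so this example assumes it means at least half of all input tokens were read from the cache; tune that threshold for your workload. The `interpret_turn` helper and its return strings are hypothetical.

```python
from typing import Any, Optional

# Assumption: "high" means cache reads cover at least half of all input tokens.
HIGH_READ_FRACTION = 0.5


def interpret_turn(message: dict[str, Any], previous_message_id: Optional[str]) -> str:
    """Hypothetical helper: combine `diagnostics` with `usage` for one response."""
    if previous_message_id is None:
        return "first turn: nothing to compare"

    usage = message["usage"]
    read = usage["cache_read_input_tokens"]
    total = read + usage["cache_creation_input_tokens"] + usage["input_tokens"]
    high = total > 0 and read / total >= HIGH_READ_FRACTION

    diagnostics = message.get("diagnostics")
    if diagnostics is None:
        return "cache hit" if high else "requests match: entry expired or prompt too short"

    reason = diagnostics.get("cache_miss_reason")
    if reason is None:
        return "pending: check the next turn"
    if not reason["type"].endswith("_changed"):
        # `previous_message_not_found` or `unavailable`.
        return "no comparison produced"
    if high:
        return f"late change, low impact: {reason['type']}"
    return f"fix: {reason['type']}"
```

For the sample payload under Response format, where no tokens were read from the cache, passing a real previous ID yields `fix: system_changed`.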

## Limitations

* **Limited retention:** Fingerprints for `previous_message_id` lookup expire after a short period. Run diagnostic comparisons between closely spaced requests.

* **Same workspace:** The previous request must have run in the same organization and workspace. Otherwise, the result is `previous_message_not_found`. How you check that two requests share a workspace depends on the platform:

  * **Claude API:** Compare the `anthropic-workspace-id` [response header](https://platform.claude.com/docs/en/api/overview#response-headers) on the two responses.
  * **Claude Models on Google Cloud (Anthropic managed):** Compare the workspace ID in the two [request URLs](https://platform.claude.com/docs/en/build-with-claude/claude-models-on-google-cloud/anthropic-managed#making-requests).

* **Comparison horizon:** For very long conversations where the only change is deep in the message list, the response might be `unavailable` rather than a precise location.

* **Best-effort:** Diagnostics never blocks or fails your request. If diagnostic information is not available, the response returns `unavailable`, or `cache_miss_reason: null` when the comparison was still running.
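
On the Claude API, the workspace check above comes down to comparing one response header. A minimal sketch follows, assuming you have captured each response's headers as a mapping of strings. The `same_workspace` helper is hypothetical, and the header values in the usage lines are placeholders.

```python
from collections.abc import Mapping
from typing import Optional

HEADER = "anthropic-workspace-id"


def same_workspace(first: Mapping[str, str], second: Mapping[str, str]) -> Optional[bool]:
    """Hypothetical helper: compare workspace IDs, or return None if either is missing."""

    def lookup(headers: Mapping[str, str]) -> Optional[str]:
        # HTTP header names are case-insensitive, so normalize before matching.
        return {name.lower(): value for name, value in headers.items()}.get(HEADER)

    first_id, second_id = lookup(first), lookup(second)
    if first_id is None or second_id is None:
        return None
    return first_id == second_id


# Placeholder workspace IDs for illustration only.
print(same_workspace({HEADER: "workspace-a"}, {"Anthropic-Workspace-Id": "workspace-a"}))  # True
print(same_workspace({HEADER: "workspace-a"}, {HEADER: "workspace-b"}))  # False
```

A `False` result explains a `previous_message_not_found` response. With `True`, check next whether the earlier request included the `diagnostics` object and how long ago it was sent.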

## Data retention

Cache diagnostics is eligible for zero data retention (ZDR) on a qualified basis. Anthropic does not store the raw text of your prompts or Claude’s outputs for this feature.

The API stores a fingerprint only for requests that include the `diagnostics` object. The fingerprint consists only of cryptographic hashes and token-count estimates, keyed by the response `id` and scoped to your organization and workspace. Fingerprints expire after a short period and are not used for any other purpose.

## See also

* [Prompt caching](https://platform.claude.com/docs/en/build-with-claude/prompt-caching)
* [Token counting](https://platform.claude.com/docs/en/build-with-claude/token-counting)

## Availability

Cache diagnostics is available on every model.

### API support

* **[Managed Agents](https://platform.claude.com/docs/en/managed-agents/overview)**: Not available.

#### Claude API, [Claude Models on Google Cloud (Anthropic managed)](https://platform.claude.com/docs/en/build-with-claude/claude-models-on-google-cloud/anthropic-managed)

| API | Status | Models |
| ----- | ----- | ----- |
| [Messages API](https://platform.claude.com/docs/en/build-with-claude/working-with-messages) | Available | [All models](https://platform.claude.com/docs/en/models/overview) |

### Data handling

[Data handling overview](https://platform.claude.com/docs/en/manage-claude/api-and-data-retention#feature-eligibility)

| Item | Zero data retention | HIPAA |
| ----- | ----- | ----- |
| Status | Eligible (qualified; restrictions apply to [Covered Models](https://platform.claude.com/docs/en/manage-claude/api-and-data-retention#model-specific-data-retention-requirements)) | Not eligible |
| Details | Your prompts and Claude’s outputs are not stored. A fingerprint of cryptographic hashes and token-count estimates is retained briefly to allow comparison against the next request. [Learn more](https://platform.claude.com/docs/en/build-with-claude/cache-diagnostics#data-retention) | — |

Applicable endpoints:

* `/v1/messages` with `diagnostics`