---
title: Context editing
url: https://platform.claude.com/docs/en/build-with-claude/context-editing
description: Automatically manage conversation context as it grows with context editing.
featureMetadata:
  status: beta
  betaHeader: context-management-2025-06-27
  zdr:
    eligibility: eligible
    note: Restrictions apply to [Covered Models](https://platform.claude.com/docs/en/manage-claude/api-and-data-retention#model-specific-data-retention-requirements). Context edits (tool use clearing and thinking clearing) are applied in real time.
  supportedModels:
    - claude-fable-5-2
    - claude-mythos-5-2
    - claude-fable-5-1
    - claude-mythos-5-1
    - claude-fable-5
    - claude-mythos-5
    - claude-mythos-preview
    - claude-opus-5-6
    - claude-opus-5-5
    - claude-opus-5
    - claude-sonnet-5-6
    - claude-sonnet-5-5
    - claude-sonnet-5
    - claude-haiku-5-5
    - claude-haiku-4-5-20251001
    - claude-opus-4-8
    - claude-opus-4-7
    - claude-opus-4-6
    - claude-sonnet-4-6
    - claude-opus-4-5-20251101
  supportedPlatforms:
    Claude API: beta
    Amazon Bedrock: beta
    Amazon Bedrock (bedrock-runtime): beta
    Claude Platform on AWS: beta
    Claude Models on Google Cloud (Anthropic managed): beta
    Claude Models on Google Cloud (Google managed): beta
    Microsoft Foundry: beta
---

## Overview

<Note>
  For most use cases, [server-side compaction](https://platform.claude.com/docs/en/build-with-claude/compaction) is the primary strategy for managing context in long-running conversations. Use the strategies on this page when you need finer-grained control over which content is cleared.
</Note>

Context editing lets you selectively clear specific content from the conversation history as it grows. Beyond reducing costs and staying within context limits, it lets you actively curate what Claude receives: context is a finite resource with diminishing returns, and irrelevant content degrades model focus. Context editing gives you fine-grained runtime control over that curation. For the broader principles behind context management, see [Effective context engineering](https://www.anthropic.com/engineering/effective-context-engineering-for-ai-agents). This page covers:

* **Tool result clearing:** Best for agentic workflows with heavy tool use where old tool results are no longer needed
* **Thinking block clearing:** For managing thinking blocks from earlier turns, with options to preserve recent thinking for context continuity
* **Client-side SDK compaction:** An SDK-based alternative for summary-based context management (server-side compaction is generally preferred)

| Approach | Where it runs | Strategies | How it works |
| ----- | ----- | ----- | ----- |
| **Server-side** | API | Tool result clearing (`clear_tool_uses_20250919`)<br />Thinking block clearing (`clear_thinking_20251015`) | Applied before the prompt reaches Claude. Clears specific content from conversation history. Each strategy can be configured independently. |
| **Client-side** | SDK | Compaction | Available in [TypeScript and Ruby SDKs](https://platform.claude.com/docs/en/cli-sdks-libraries/overview) when using [`tool_runner`](https://platform.claude.com/docs/en/agents-and-tools/tool-use/tool-runner). Generates a summary and replaces full conversation history. See [Client-side compaction](https://platform.claude.com/docs/en/build-with-claude/context-editing#client-side-compaction-sdk). |

## Server-side strategies

<Note>
  Context editing is in beta with support for tool result clearing and thinking block clearing. To enable it, use the beta header `context-management-2025-06-27` in your API requests.

  Share feedback on this feature through the [feedback form](https://forms.gle/YXC2EKGMhjN1c4L88).
</Note>

### Tool result clearing

The `clear_tool_uses_20250919` strategy clears tool results when the conversation context grows beyond your configured threshold. This is particularly useful for agentic workflows with heavy tool use, where older tool results (such as file contents or search results) are often no longer needed once Claude has processed them.

When the strategy triggers, the API clears tool results in chronological order, starting with the oldest. It replaces each cleared result with placeholder text that tells Claude the result was removed. By default, only tool results are cleared. To also clear the tool calls (the tool use parameters), set `clear_tool_inputs` to `true`.
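
The following is a minimal local sketch of this clearing order, not the API's implementation. The `clear_tool_results` helper, the `read_file` tool, and the placeholder text are all illustrative.

```python
import copy

# Hypothetical placeholder; the text the API uses may differ.
PLACEHOLDER = "[tool result cleared]"


def clear_tool_results(messages, keep):
    """Hypothetical helper: return a copy with all but the newest `keep` tool uses cleared."""
    edited = copy.deepcopy(messages)
    blocks = [
        block
        for message in edited
        if isinstance(message["content"], list)
        for block in message["content"]
    ]
    # Tool use IDs appear in chronological order, so the oldest come first.
    tool_ids = [b["id"] for b in blocks if b["type"] == "tool_use"]
    to_clear = set(tool_ids[: max(len(tool_ids) - keep, 0)])
    for block in blocks:
        if block["type"] == "tool_result" and block["tool_use_id"] in to_clear:
            block["content"] = PLACEHOLDER
    return edited


# Build a history with three calls to a hypothetical read_file tool.
history = [{"role": "user", "content": "Read three files"}]
for i in range(1, 4):
    call = {"type": "tool_use", "id": f"t{i}", "name": "read_file", "input": {"n": i}}
    result = {"type": "tool_result", "tool_use_id": f"t{i}", "content": f"file {i}"}
    history.append({"role": "assistant", "content": [call]})
    history.append({"role": "user", "content": [result]})

edited = clear_tool_results(history, keep=1)
results = [m["content"][0]["content"] for m in edited[2::2]]
print(results)  # ['[tool result cleared]', '[tool result cleared]', 'file 3']
```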

With [async tools](https://platform.claude.com/docs/en/agents-and-tools/tool-use/async-tools), you can answer a tool call with `status: "running"`. The strategy never clears such a call or any of its results, even after the call has ended. It also doesn’t count the call toward `keep` or toward a `trigger` of type `tool_uses`, and the call’s tokens stay in the prompt.
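
A rough way to reason about this exemption is sketched here. It assumes the `status` field sits on the `tool_result` block; the `countable_tool_ids` helper and the tool names are hypothetical.

```python
def countable_tool_ids(blocks):
    """Hypothetical helper: list tool calls that can be cleared or counted."""
    # Assumption: `status` is a field on the tool_result block.
    async_ids = {
        b["tool_use_id"]
        for b in blocks
        if b["type"] == "tool_result" and b.get("status") == "running"
    }
    # A call answered with "running" stays exempt even after its final result arrives.
    return [b["id"] for b in blocks if b["type"] == "tool_use" and b["id"] not in async_ids]


blocks = [
    {"type": "tool_use", "id": "t1", "name": "read_file", "input": {}},
    {"type": "tool_result", "tool_use_id": "t1", "content": "done"},
    {"type": "tool_use", "id": "t2", "name": "run_job", "input": {}},
    {"type": "tool_result", "tool_use_id": "t2", "status": "running", "content": "started"},
    {"type": "tool_result", "tool_use_id": "t2", "content": "finished"},
]
print(countable_tool_ids(blocks))  # ['t1']
```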

### Thinking block clearing

The `clear_thinking_20251015` strategy manages `thinking` blocks from earlier assistant turns. You can keep more thinking blocks to maintain reasoning continuity, or clear them more aggressively to save context space.

When a request doesn’t include the `clear_thinking_20251015` strategy, how much prior thinking is kept depends on the model class:

| Model class | Keep all prior thinking | Keep thinking only for the turn in progress |
| ----- | ----- | ----- |
| Opus | Claude Opus 4.5 and later | Claude Opus 4.1 and earlier |
| Sonnet | Claude Sonnet 4.6 and later | Claude Sonnet 4.5 and earlier |
| Haiku | Claude Haiku 5.5 and later | Claude Haiku 4.5 and earlier |
| Fable and Mythos | All models | (none) |

Use this strategy to override the default. If your code runs across multiple model classes, include this strategy and set `keep` explicitly rather than relying on the per-model default.
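
For example, Claude Opus models from 4.5 onward and Claude Haiku 4.5 have different defaults, so a shared request builder can pin the same `keep` value for both. In this minimal sketch, `build_request` is a hypothetical helper, and any thinking configuration a given model requires is left out.

```python
def build_request(model, messages, thinking_turns=2):
    """Hypothetical helper: build keyword arguments for client.beta.messages.create()."""
    return {
        "model": model,
        "max_tokens": 16000,
        "messages": messages,
        "betas": ["context-management-2025-06-27"],
        "context_management": {
            "edits": [
                {
                    "type": "clear_thinking_20251015",
                    # An explicit keep value replaces the per-model default.
                    "keep": {"type": "thinking_turns", "value": thinking_turns},
                }
            ]
        },
    }


messages = [{"role": "user", "content": "Hello"}]
opus = build_request("claude-opus-5-6", messages)
haiku = build_request("claude-haiku-4-5-20251001", messages)
print(opus["context_management"] == haiku["context_management"])  # True
```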

An assistant conversation turn might include multiple content blocks (for example, when using tools) and multiple thinking blocks (for example, with [interleaved thinking](https://platform.claude.com/docs/en/build-with-claude/thinking/interleaved)).
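
The distinction between turns and blocks matters when you choose a `thinking_turns` value. This sketch counts thinking blocks per turn, assuming that a user message containing only tool results continues the current turn. The `thinking_blocks_per_turn` helper is hypothetical, and the blocks are reduced to their `type` field.

```python
def thinking_blocks_per_turn(messages):
    """Hypothetical helper: count thinking blocks in each assistant turn."""
    counts = []
    for message in messages:
        content = message["content"]
        if message["role"] == "user":
            # Assumption: a message with only tool results does not start a new turn.
            is_tool_reply = isinstance(content, list) and all(
                block["type"] == "tool_result" for block in content
            )
            if not is_tool_reply:
                counts.append(0)
        elif isinstance(content, list):
            counts[-1] += sum(block["type"] == "thinking" for block in content)
    return counts


conversation = [
    {"role": "user", "content": "Look this up"},
    {"role": "assistant", "content": [{"type": "thinking"}, {"type": "tool_use"}]},
    {"role": "user", "content": [{"type": "tool_result"}]},
    {"role": "assistant", "content": [{"type": "thinking"}, {"type": "text"}]},
    {"role": "user", "content": "Summarize it"},
    {"role": "assistant", "content": [{"type": "thinking"}, {"type": "text"}]},
]
print(thinking_blocks_per_turn(conversation))  # [2, 1]
```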

### Context editing occurs server-side

The API edits the context before the prompt reaches Claude. Your application keeps the full, unmodified conversation history, and you don’t need to sync it with the edited version.

On [models with preserved thinking](https://platform.claude.com/docs/en/build-with-claude/preserved-thinking/prefix-checks#outcomes), server-side context management never invalidates thinking blocks. Client-side edits to earlier turns can [invalidate the thinking blocks](https://platform.claude.com/docs/en/build-with-claude/preserved-thinking/prefix-checks#prefix-check) in every later assistant turn.
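
One way to stay on the safe side is to keep the client history append-only and resend it in full on each request. In this minimal sketch, `run_turn` and `fake_send` are hypothetical; `fake_send` stands in for a real API call so the example runs offline.

```python
CONTEXT_MANAGEMENT = {"edits": [{"type": "clear_tool_uses_20250919"}]}


def run_turn(history, user_text, send):
    """Hypothetical helper: append to the history without modifying earlier turns."""
    history.append({"role": "user", "content": user_text})
    # Send the full history; any clearing happens on the server.
    reply = send(messages=list(history), context_management=CONTEXT_MANAGEMENT)
    history.append({"role": "assistant", "content": reply})
    return reply


sent_sizes = []


def fake_send(messages, context_management):
    """Hypothetical stand-in for the API call; records how many messages were sent."""
    sent_sizes.append(len(messages))
    return [{"type": "text", "text": "ok"}]


history = []
run_turn(history, "First question", fake_send)
run_turn(history, "Second question", fake_send)
print(sent_sizes, len(history))  # [1, 3] 4
```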

### Context editing and prompt caching

Context editing’s interaction with [prompt caching](https://platform.claude.com/docs/en/build-with-claude/prompt-caching) varies by strategy:

* **Tool result clearing:** Invalidates the cached prompt prefix when content is cleared. You incur cache write costs each time this happens, but subsequent requests can reuse the newly cached prefix. To make the invalidation worthwhile, use the `clear_at_least` parameter to set a minimum number of tokens to clear each time.

* **Thinking block clearing:** When thinking blocks are **kept** in context (not cleared), the prompt cache is preserved, allowing cache hits and reducing input token costs. When thinking blocks are **cleared**, the cache is invalidated at the point where clearing occurs. Configure the `keep` parameter based on whether you want to prioritize cache performance or context window availability.
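
The caching trade-off can be estimated with a back-of-the-envelope calculation: clearing costs one cache rewrite of the tokens after the invalidation point and saves a cache read of the cleared tokens on every request. The `requests_to_break_even` helper and the rates (percentages of the base input price) are assumptions for illustration, so substitute the current prices for your model.

```python
import math


def requests_to_break_even(cleared, rewritten, write_pct=125, read_pct=10):
    """Hypothetical helper: requests needed before clearing pays for the cache rewrite.

    write_pct and read_pct are assumed prices, as a percentage of the base input price.
    """
    # One-time extra cost: tokens written to the cache instead of read from it.
    rewrite_cost = rewritten * (write_pct - read_pct)
    # Recurring saving: cleared tokens are no longer read from the cache.
    saving_per_request = cleared * read_pct
    return math.ceil(rewrite_cost / saving_per_request)


small = requests_to_break_even(cleared=5_000, rewritten=20_000)
large = requests_to_break_even(cleared=50_000, rewritten=20_000)
print(small, large)  # 46 5
```

Under these assumed rates, larger clears recover the rewrite cost in far fewer requests, which is the reason to set a meaningful `clear_at_least` value.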

## Supported models

Context editing is available on all supported Claude models.

## Tool result clearing usage

The simplest way to enable tool result clearing is to specify only the strategy type. All other [configuration options](https://platform.claude.com/docs/en/build-with-claude/context-editing#configuration-options-for-tool-result-clearing) use their default values:

<CodeGroup>
  ```bash cURL
  curl https://api.anthropic.com/v1/messages \
    -H "x-api-key: $ANTHROPIC_API_KEY" \
    -H "anthropic-version: 2026-10-21" \
    -H "content-type: application/json" \
    -H "anthropic-beta: context-management-2025-06-27" \
    -d '{
      "model": "claude-opus-5-6",
      "max_tokens": 4096,
      "messages": [
        {
          "role": "user",
          "content": "Search for recent developments in AI"
        }
      ],
      "tools": [
        {
          "type": "web_search_20250305",
          "name": "web_search"
        }
      ],
      "context_management": {
        "edits": [
          {"type": "clear_tool_uses_20250919"}
        ]
      }
    }'
  ```

  ```bash CLI
  ant beta:messages create --beta context-management-2025-06-27 <<'YAML'
  model: claude-opus-5-6
  max_tokens: 4096
  messages:
    - role: user
      content: Search for recent developments in AI
  tools:
    - type: web_search_20250305
      name: web_search
  context_management:
    edits:
      - type: clear_tool_uses_20250919
  YAML
  ```

  ```python Python
  import anthropic

  client = anthropic.Anthropic()

  response = client.beta.messages.create(
      model="claude-opus-5-6",
      max_tokens=4096,
      messages=[{"role": "user", "content": "Search for recent developments in AI"}],
      tools=[{"type": "web_search_20250305", "name": "web_search"}],
      betas=["context-management-2025-06-27"],
      context_management={"edits": [{"type": "clear_tool_uses_20250919"}]},
  )
  ```

  ```typescript TypeScript
  import Anthropic from "@anthropic-ai/sdk";

  const anthropic = new Anthropic({
    apiKey: process.env.ANTHROPIC_API_KEY
  });

  const response = await anthropic.beta.messages.create({
    model: "claude-opus-5-6",
    max_tokens: 4096,
    messages: [
      {
        role: "user",
        content: "Search for recent developments in AI"
      }
    ],
    tools: [
      {
        type: "web_search_20250305",
        name: "web_search"
      }
    ],
    context_management: {
      edits: [{ type: "clear_tool_uses_20250919" }]
    },
    betas: ["context-management-2025-06-27"]
  });
  ```

  ```csharp C#
  using Anthropic;
  using Anthropic.Models.Beta;
  using Anthropic.Models.Beta.Messages;
  using Messages = Anthropic.Models.Messages;

  AnthropicClient client = new();

  var parameters = new MessageCreateParams
  {
      Model = Messages::Model.ClaudeOpus5_6,
      MaxTokens = 4096,
      Messages = [new BetaUserMessageParam { Content = "Search for recent developments in AI" }],
      Tools = [
          new BetaWebSearchTool20250305()
      ],
      ContextManagement = new BetaContextManagementConfig
      {
          Edits = [new BetaClearToolUses20250919Edit()]
      },
      Betas = [AnthropicBeta.ContextManagement2025_06_27]
  };

  var response = await client.Beta.Messages.Create(parameters);
  Console.WriteLine(response);
  ```

  ```go Go
  package main

  import (
  	"context"
  	"fmt"
  	"log"

  	"github.com/anthropics/anthropic-sdk-go/v2"
  )

  func main() {
  	client := anthropic.NewClient()

  	response, err := client.Beta.Messages.New(context.TODO(), anthropic.BetaMessageNewParams{
  		Model:     anthropic.ModelClaudeOpus5_6,
  		MaxTokens: 4096,
  		Messages: []anthropic.BetaMessageParam{
  			anthropic.NewBetaUserMessage(anthropic.NewBetaTextBlock("Search for recent developments in AI")),
  		},
  		Tools: []anthropic.BetaToolUnionParam{
  			{OfWebSearchTool20250305: &anthropic.BetaWebSearchTool20250305Param{}},
  		},
  		ContextManagement: anthropic.BetaContextManagementConfigParam{
  			Edits: []anthropic.BetaContextManagementConfigEditUnionParam{
  				{OfClearToolUses20250919: &anthropic.BetaClearToolUses20250919EditParam{}},
  			},
  		},
  		Betas: []anthropic.AnthropicBeta{
  			anthropic.AnthropicBetaContextManagement2025_06_27,
  		},
  	})
  	if err != nil {
  		log.Fatal(err)
  	}
  	fmt.Println(response)
  }
  ```

  ```java Java
  import com.anthropic.models.beta.messages.BetaWebSearchTool20250305;
  import com.anthropic.models.beta.messages.BetaContextManagementConfig;
  import com.anthropic.models.beta.messages.BetaClearToolUses20250919Edit;
  import com.anthropic.models.beta.AnthropicBeta;
  // ...
  void main() {
      AnthropicClient client = AnthropicOkHttpClient.fromEnv();

      MessageCreateParams params = MessageCreateParams.builder()
          .model(Model.CLAUDE_OPUS_5_6)
          .maxTokens(4096L)
          .addUserMessage("Search for recent developments in AI")
          .addTool(BetaWebSearchTool20250305.builder().build())
          .contextManagement(BetaContextManagementConfig.builder()
              .addEdit(BetaClearToolUses20250919Edit.builder().build())
              .build())
          .addBeta(AnthropicBeta.CONTEXT_MANAGEMENT_2025_06_27)
          .build();

      BetaMessage response = client.beta().messages().create(params);
      IO.println(response);
  }
  ```

  ```php PHP
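  <?php

  require_once __DIR__ . '/vendor/autoload.php';

  use Anthropic\Client;
  use Anthropic\Messages\Model;

  $client = new Client();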

  $response = $client->beta->messages->create(
      maxTokens: 4096,
      messages: [
          ['role' => 'user', 'content' => 'Search for recent developments in AI']
      ],
      model: Model::CLAUDE_OPUS_5_6,
      betas: ['context-management-2025-06-27'],
      tools: [
          ['type' => 'web_search_20250305', 'name' => 'web_search']
      ],
      contextManagement: [
          'edits' => [
              ['type' => 'clear_tool_uses_20250919']
          ]
      ],
  );

  echo $response;
  ```

  ```ruby Ruby
  require "anthropic"

  client = Anthropic::Client.new

  response = client.beta.messages.create(
    model: Anthropic::Model::CLAUDE_OPUS_5_6,
    max_tokens: 4096,
    messages: [
      { role: "user", content: "Search for recent developments in AI" }
    ],
    tools: [
      { type: "web_search_20250305", name: "web_search" }
    ],
    context_management: {
      edits: [
        { type: "clear_tool_uses_20250919" }
      ]
    },
    betas: ["context-management-2025-06-27"]
  )
  puts response
  ```

  ```rust Rust
  use anthropic::{
      Client,
      types::{
          beta::{
              AnthropicBeta,
              messages::{
                  BetaClearToolUses20250919Edit, BetaContextManagementConfig, BetaMessageParam,
                  BetaWebSearchTool20250305, MessageCreateParams,
              },
          },
          messages::Model,
      },
  };

  #[tokio::main]
  async fn main() -> anthropic::Result<()> {
      let client = Client::from_env()?;

      let edit = BetaClearToolUses20250919Edit::new();
      let question = BetaMessageParam::user("Search for recent developments in AI");
      let params = MessageCreateParams::builder()
          .model(Model::ClaudeOpus5_6)
          .max_tokens(4096)
          .messages([question])
          .add_tool(BetaWebSearchTool20250305::new())
          .add_beta(AnthropicBeta::ContextManagement2025_06_27)
          .context_management(BetaContextManagementConfig::new().add_edit(edit))
          .build();
      let response = client.beta().messages().create(params).await?;
      Ok(())
  }
  ```
</CodeGroup>

### Advanced configuration

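You can customize tool result clearing with additional parameters. This example starts clearing once input exceeds 30,000 tokens, keeps the three most recent tool uses, clears at least 5,000 tokens at a time, and excludes `web_search` from clearing: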

<CodeGroup>
  ```bash cURL
  curl https://api.anthropic.com/v1/messages \
    -H "x-api-key: $ANTHROPIC_API_KEY" \
    -H "anthropic-version: 2026-10-21" \
    -H "content-type: application/json" \
    -H "anthropic-beta: context-management-2025-06-27" \
    -d '{
      "model": "claude-opus-5-6",
      "max_tokens": 4096,
      "messages": [
        {
          "role": "user",
          "content": "Create a simple command line calculator app using Python"
        }
      ],
      "tools": [
        {
          "type": "text_editor_20250728",
          "name": "str_replace_based_edit_tool",
          "max_characters": 10000
        },
        {
          "type": "web_search_20250305",
          "name": "web_search",
          "max_uses": 3
        }
      ],
      "context_management": {
        "edits": [
          {
            "type": "clear_tool_uses_20250919",
            "trigger": {
              "type": "input_tokens",
              "value": 30000
            },
            "keep": {
              "type": "tool_uses",
              "value": 3
            },
            "clear_at_least": {
              "type": "input_tokens",
              "value": 5000
            },
            "exclude_tools": ["web_search"]
          }
        ]
      }
    }'
  ```

  ```bash CLI
  ant beta:messages create --beta context-management-2025-06-27 <<'YAML'
  model: claude-opus-5-6
  max_tokens: 4096
  messages:
    - role: user
      content: Create a simple command line calculator app using Python
  tools:
    - type: text_editor_20250728
      name: str_replace_based_edit_tool
      max_characters: 10000
    - type: web_search_20250305
      name: web_search
      max_uses: 3
  context_management:
    edits:
      - type: clear_tool_uses_20250919
        trigger:
          type: input_tokens
          value: 30000
        keep:
          type: tool_uses
          value: 3
        clear_at_least:
          type: input_tokens
          value: 5000
        exclude_tools:
          - web_search
  YAML
  ```

  ```python Python
  import anthropic

  client = anthropic.Anthropic()

  response = client.beta.messages.create(
      model="claude-opus-5-6",
      max_tokens=4096,
      messages=[
          {
              "role": "user",
              "content": "Create a simple command line calculator app using Python",
          }
      ],
      tools=[
          {
              "type": "text_editor_20250728",
              "name": "str_replace_based_edit_tool",
              "max_characters": 10000,
          },
          {"type": "web_search_20250305", "name": "web_search", "max_uses": 3},
      ],
      betas=["context-management-2025-06-27"],
      context_management={
          "edits": [
              {
                  "type": "clear_tool_uses_20250919",
                  # Trigger clearing when threshold is exceeded
                  "trigger": {"type": "input_tokens", "value": 30000},
                  # Number of tool uses to keep after clearing
                  "keep": {"type": "tool_uses", "value": 3},
                  # Optional: Clear at least this many tokens
                  "clear_at_least": {"type": "input_tokens", "value": 5000},
                  # Exclude these tools from being cleared
                  "exclude_tools": ["web_search"],
              }
          ]
      },
  )
  ```

  ```typescript TypeScript
  import Anthropic from "@anthropic-ai/sdk";

  const anthropic = new Anthropic({
    apiKey: process.env.ANTHROPIC_API_KEY
  });

  const response = await anthropic.beta.messages.create({
    model: "claude-opus-5-6",
    max_tokens: 4096,
    messages: [
      {
        role: "user",
        content: "Create a simple command line calculator app using Python"
      }
    ],
    tools: [
      {
        type: "text_editor_20250728",
        name: "str_replace_based_edit_tool",
        max_characters: 10000
      },
      {
        type: "web_search_20250305",
        name: "web_search",
        max_uses: 3
      }
    ],
    betas: ["context-management-2025-06-27"],
    context_management: {
      edits: [
        {
          type: "clear_tool_uses_20250919",
          // Trigger clearing when threshold is exceeded
          trigger: {
            type: "input_tokens",
            value: 30000
          },
          // Number of tool uses to keep after clearing
          keep: {
            type: "tool_uses",
            value: 3
          },
          // Optional: Clear at least this many tokens
          clear_at_least: {
            type: "input_tokens",
            value: 5000
          },
          // Exclude these tools from being cleared
          exclude_tools: ["web_search"]
        }
      ]
    }
  });
  ```

  ```csharp C#
  using Anthropic;
  using Anthropic.Models.Beta;
  using Anthropic.Models.Beta.Messages;
  using Messages = Anthropic.Models.Messages;

  AnthropicClient client = new();

  var parameters = new MessageCreateParams
  {
      Model = Messages::Model.ClaudeOpus5_6,
      MaxTokens = 4096,
      Messages = [
          new BetaUserMessageParam { Content = "Create a simple command line calculator app using Python" }
      ],
      Tools = [
          new BetaToolTextEditor20250728 { MaxCharacters = 10000 },
          new BetaWebSearchTool20250305 { MaxUses = 3 }
      ],
      Betas = [AnthropicBeta.ContextManagement2025_06_27],
      ContextManagement = new BetaContextManagementConfig
      {
          Edits = [
              new BetaClearToolUses20250919Edit
              {
                  Trigger = new BetaInputTokensTrigger(30000),
                  Keep = new BetaToolUsesKeep(3),
                  ClearAtLeast = new BetaInputTokensClearAtLeast(5000),
                  ExcludeTools = ["web_search"]
              }
          ]
      }
  };

  var response = await client.Beta.Messages.Create(parameters);
  Console.WriteLine(response);
  ```

  ```go Go
  package main

  import (
  	"context"
  	"fmt"
  	"log"

  	"github.com/anthropics/anthropic-sdk-go/v2"
  )

  func main() {
  	client := anthropic.NewClient()

  	response, err := client.Beta.Messages.New(context.TODO(), anthropic.BetaMessageNewParams{
  		Model:     anthropic.ModelClaudeOpus5_6,
  		MaxTokens: 4096,
  		Messages: []anthropic.BetaMessageParam{
  			anthropic.NewBetaUserMessage(anthropic.NewBetaTextBlock("Create a simple command line calculator app using Python")),
  		},
  		Tools: []anthropic.BetaToolUnionParam{
  			{OfTextEditor20250728: &anthropic.BetaToolTextEditor20250728Param{
  				MaxCharacters: anthropic.Int(10000),
  			}},
  			{OfWebSearchTool20250305: &anthropic.BetaWebSearchTool20250305Param{
  				MaxUses: anthropic.Int(3),
  			}},
  		},
  		Betas: []anthropic.AnthropicBeta{anthropic.AnthropicBetaContextManagement2025_06_27},
  		ContextManagement: anthropic.BetaContextManagementConfigParam{
  			Edits: []anthropic.BetaContextManagementConfigEditUnionParam{
  				{OfClearToolUses20250919: &anthropic.BetaClearToolUses20250919EditParam{
  					Trigger: anthropic.BetaClearToolUses20250919EditTriggerUnionParam{
  						OfInputTokens: &anthropic.BetaInputTokensTriggerParam{
  							Value: 30000,
  						},
  					},
  					Keep: anthropic.BetaToolUsesKeepParam{
  						Value: 3,
  					},
  					ClearAtLeast: anthropic.BetaInputTokensClearAtLeastParam{
  						Value: 5000,
  					},
  					ExcludeTools: []string{"web_search"},
  				}},
  			},
  		},
  	})
  	if err != nil {
  		log.Fatal(err)
  	}
  	fmt.Println(response)
  }
  ```

  ```java Java
  import com.anthropic.models.beta.messages.BetaToolTextEditor20250728;
  import com.anthropic.models.beta.messages.BetaWebSearchTool20250305;
  import com.anthropic.models.beta.messages.BetaContextManagementConfig;
  import com.anthropic.models.beta.messages.BetaClearToolUses20250919Edit;
  import com.anthropic.models.beta.messages.BetaInputTokensTrigger;
  import com.anthropic.models.beta.messages.BetaInputTokensClearAtLeast;
  import com.anthropic.models.beta.messages.BetaToolUsesKeep;
  import com.anthropic.models.beta.AnthropicBeta;
  // ...
  void main() {
      AnthropicClient client = AnthropicOkHttpClient.fromEnv();

      MessageCreateParams params = MessageCreateParams.builder()
          .model(Model.CLAUDE_OPUS_5_6)
          .maxTokens(4096L)
          .addUserMessage("Create a simple command line calculator app using Python")
          .addTool(BetaToolTextEditor20250728.builder()
              .maxCharacters(10000L)
              .build())
          .addTool(BetaWebSearchTool20250305.builder()
              .maxUses(3L)
              .build())
          .addBeta(AnthropicBeta.CONTEXT_MANAGEMENT_2025_06_27)
          .contextManagement(BetaContextManagementConfig.builder()
              .addEdit(BetaClearToolUses20250919Edit.builder()
                  .trigger(BetaInputTokensTrigger.builder()
                      .value(30000L)
                      .build())
                  .keep(BetaToolUsesKeep.builder()
                      .value(3L)
                      .build())
                  .clearAtLeast(BetaInputTokensClearAtLeast.builder()
                      .value(5000L)
                      .build())
                  .addExcludeTool("web_search")
                  .build())
              .build())
          .build();

      BetaMessage response = client.beta().messages().create(params);
      IO.println(response);
  }
  ```

  ```php PHP
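  <?php

  require_once __DIR__ . '/vendor/autoload.php';

  use Anthropic\Client;
  use Anthropic\Messages\Model;

  $client = new Client();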

  $response = $client->beta->messages->create(
      maxTokens: 4096,
      messages: [
          [
              'role' => 'user',
              'content' => 'Create a simple command line calculator app using Python'
          ]
      ],
      model: Model::CLAUDE_OPUS_5_6,
      betas: ['context-management-2025-06-27'],
      tools: [
          [
              'type' => 'text_editor_20250728',
              'name' => 'str_replace_based_edit_tool',
              'max_characters' => 10000
          ],
          [
              'type' => 'web_search_20250305',
              'name' => 'web_search',
              'max_uses' => 3
          ]
      ],
      contextManagement: [
          'edits' => [
              [
                  'type' => 'clear_tool_uses_20250919',
                  'trigger' => [
                      'type' => 'input_tokens',
                      'value' => 30000
                  ],
                  'keep' => [
                      'type' => 'tool_uses',
                      'value' => 3
                  ],
                  'clear_at_least' => [
                      'type' => 'input_tokens',
                      'value' => 5000
                  ],
                  'exclude_tools' => ['web_search']
              ]
          ]
      ],
  );

  echo $response;
  ```

  ```ruby Ruby
  require "anthropic"

  client = Anthropic::Client.new

  response = client.beta.messages.create(
    model: Anthropic::Model::CLAUDE_OPUS_5_6,
    max_tokens: 4096,
    messages: [
      {
        role: "user",
        content: "Create a simple command line calculator app using Python"
      }
    ],
    tools: [
      {
        type: "text_editor_20250728",
        name: "str_replace_based_edit_tool",
        max_characters: 10000
      },
      {
        type: "web_search_20250305",
        name: "web_search",
        max_uses: 3
      }
    ],
    betas: ["context-management-2025-06-27"],
    context_management: {
      edits: [
        {
          type: "clear_tool_uses_20250919",
          trigger: {
            type: "input_tokens",
            value: 30000
          },
          keep: {
            type: "tool_uses",
            value: 3
          },
          clear_at_least: {
            type: "input_tokens",
            value: 5000
          },
          exclude_tools: ["web_search"]
        }
      ]
    }
  )
  puts response
  ```

  ```rust Rust
  use anthropic::{
      Client,
      types::{
          beta::{
              AnthropicBeta,
              messages::{
                  BetaClearToolUses20250919Edit, BetaContextManagementConfig,
                  BetaInputTokensClearAtLeast, BetaInputTokensTrigger, BetaMessageParam,
                  BetaToolTextEditor20250728, BetaToolUsesKeep, BetaWebSearchTool20250305,
                  MessageCreateParams,
              },
          },
          messages::Model,
      },
  };

  #[tokio::main]
  async fn main() -> anthropic::Result<()> {
      let client = Client::from_env()?;

      let edit = BetaClearToolUses20250919Edit::new()
          // Trigger clearing when threshold is exceeded
          .trigger(BetaInputTokensTrigger::new(30_000))
          // Number of tool uses to keep after clearing
          .keep(BetaToolUsesKeep::new(3))
          // Optional: Clear at least this many tokens
          .clear_at_least(BetaInputTokensClearAtLeast::new(5000))
          // Exclude these tools from being cleared
          .exclude_tools(["web_search"]);

      let question =
          BetaMessageParam::user("Create a simple command line calculator app using Python");
      let params = MessageCreateParams::builder()
          .model(Model::ClaudeOpus5_6)
          .max_tokens(4096)
          .messages([question])
          .add_tool(BetaToolTextEditor20250728::new().max_characters(10_000))
          .add_tool(BetaWebSearchTool20250305::new().max_uses(3))
          .add_beta(AnthropicBeta::ContextManagement2025_06_27)
          .context_management(BetaContextManagementConfig::new().add_edit(edit))
          .build();
      let response = client.beta().messages().create(params).await?;
      Ok(())
  }
  ```
</CodeGroup>
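
To see how `trigger`, `keep`, and `clear_at_least` interact, here is a local sketch rather than the API's logic. Nothing is cleared when fewer than `clear_at_least` tokens can be freed. The `plan_clearing` helper and the token counts are hypothetical.

```python
EDIT = {
    "type": "clear_tool_uses_20250919",
    "trigger": {"type": "input_tokens", "value": 30000},
    "keep": {"type": "tool_uses", "value": 3},
    "clear_at_least": {"type": "input_tokens", "value": 5000},
}


def plan_clearing(edit, input_tokens, tool_uses):
    """Hypothetical helper: return the IDs of tool uses whose results would be cleared."""
    if input_tokens <= edit["trigger"]["value"]:
        return []  # The trigger threshold has not been exceeded.
    candidates = tool_uses[: max(len(tool_uses) - edit["keep"]["value"], 0)]
    # Skip clearing entirely when it would free too few tokens.
    if sum(t["tokens"] for t in candidates) < edit["clear_at_least"]["value"]:
        return []
    return [t["id"] for t in candidates]


EDITOR = "str_replace_based_edit_tool"
tool_uses = [  # Oldest first, with hypothetical result sizes.
    {"id": "t1", "name": EDITOR, "tokens": 4000},
    {"id": "t2", "name": "web_search", "tokens": 6000},
    {"id": "t3", "name": EDITOR, "tokens": 2000},
    {"id": "t4", "name": EDITOR, "tokens": 1000},
    {"id": "t5", "name": EDITOR, "tokens": 1000},
    {"id": "t6", "name": EDITOR, "tokens": 1000},
]
print(plan_clearing(EDIT, 25000, tool_uses))  # []
print(plan_clearing(EDIT, 35000, tool_uses))  # ['t1', 't2', 't3']
```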

## Thinking block clearing usage

Use thinking block clearing to manage context and prompt caching in conversations that carry thinking blocks from earlier turns. This example sets `keep` to two `thinking_turns`:

<CodeGroup>
  ```bash cURL
  curl https://api.anthropic.com/v1/messages \
    -H "x-api-key: $ANTHROPIC_API_KEY" \
    -H "anthropic-version: 2026-10-21" \
    -H "content-type: application/json" \
    -H "anthropic-beta: context-management-2025-06-27" \
    -d '{
      "model": "claude-opus-5-6",
      "max_tokens": 16000,
      "messages": [{"role": "user", "content": "Hello"}],
      "context_management": {
        "edits": [
          {
            "type": "clear_thinking_20251015",
            "keep": {
              "type": "thinking_turns",
              "value": 2
            }
          }
        ]
      }
    }'
  ```

  ```bash CLI
  ant beta:messages create --beta context-management-2025-06-27 <<'YAML'
  model: claude-opus-5-6
  max_tokens: 16000
  messages:
    - role: user
      content: Hello
  context_management:
    edits:
      - type: clear_thinking_20251015
        keep:
          type: thinking_turns
          value: 2
  YAML
  ```

  ```python Python
  import anthropic

  client = anthropic.Anthropic()

  response = client.beta.messages.create(
      model="claude-opus-5-6",
      max_tokens=16000,
      messages=[{"role": "user", "content": "Hello"}],
      betas=["context-management-2025-06-27"],
      context_management={
          "edits": [
              {
                  "type": "clear_thinking_20251015",
                  "keep": {"type": "thinking_turns", "value": 2},
              }
          ]
      },
  )
  ```

  ```typescript TypeScript
  import Anthropic from "@anthropic-ai/sdk";

  const anthropic = new Anthropic({
    apiKey: process.env.ANTHROPIC_API_KEY
  });

  const response = await anthropic.beta.messages.create({
    model: "claude-opus-5-6",
    max_tokens: 16000,
    messages: [{ role: "user", content: "Hello" }],
    betas: ["context-management-2025-06-27"],
    context_management: {
      edits: [
        {
          type: "clear_thinking_20251015",
          keep: {
            type: "thinking_turns",
            value: 2
          }
        }
      ]
    }
  });
  ```

  ```csharp C#
  using Anthropic;
  using Anthropic.Models.Beta;
  using Anthropic.Models.Beta.Messages;
  using Messages = Anthropic.Models.Messages;

  AnthropicClient client = new();

  var parameters = new MessageCreateParams
  {
      Model = Messages::Model.ClaudeOpus5_6,
      MaxTokens = 16000,
      Messages = [new BetaUserMessageParam { Content = "Hello" }],
      Betas = [AnthropicBeta.ContextManagement2025_06_27],
      ContextManagement = new BetaContextManagementConfig
      {
          Edits = [
              new BetaClearThinking20251015Edit
              {
                  Keep = new BetaThinkingTurns(2)
              }
          ]
      }
  };

  var response = await client.Beta.Messages.Create(parameters);
  Console.WriteLine(response);
  ```

  ```go Go
  package main

  import (
  	"context"
  	"fmt"
  	"log"

  	"github.com/anthropics/anthropic-sdk-go/v2"
  )

  func main() {
  	client := anthropic.NewClient()

  	response, err := client.Beta.Messages.New(context.TODO(), anthropic.BetaMessageNewParams{
  		Model:     anthropic.ModelClaudeOpus5_6,
  		MaxTokens: 16000,
  		Messages: []anthropic.BetaMessageParam{
  			anthropic.NewBetaUserMessage(anthropic.NewBetaTextBlock("Hello")),
  		},
  		Betas: []anthropic.AnthropicBeta{anthropic.AnthropicBetaContextManagement2025_06_27},
  		ContextManagement: anthropic.BetaContextManagementConfigParam{
  			Edits: []anthropic.BetaContextManagementConfigEditUnionParam{
  				{OfClearThinking20251015: &anthropic.BetaClearThinking20251015EditParam{
  					Keep: anthropic.BetaClearThinking20251015EditKeepUnionParam{
  						OfThinkingTurns: &anthropic.BetaThinkingTurnsParam{
  							Value: 2,
  						},
  					},
  				}},
  			},
  		},
  	})
  	if err != nil {
  		log.Fatal(err)
  	}
  	fmt.Println(response)
  }
  ```

  ```java Java
  import com.anthropic.models.beta.messages.BetaContextManagementConfig;
  import com.anthropic.models.beta.messages.BetaClearThinking20251015Edit;
  import com.anthropic.models.beta.messages.BetaThinkingTurns;
  import com.anthropic.models.beta.AnthropicBeta;
  // ...
  void main() {
      AnthropicClient client = AnthropicOkHttpClient.fromEnv();

      MessageCreateParams params = MessageCreateParams.builder()
          .model(Model.CLAUDE_OPUS_5_6)
          .maxTokens(16000L)
          .addUserMessage("Hello")
          .addBeta(AnthropicBeta.CONTEXT_MANAGEMENT_2025_06_27)
          .contextManagement(BetaContextManagementConfig.builder()
              .addEdit(BetaClearThinking20251015Edit.builder()
                  .keep(BetaThinkingTurns.builder()
                      .value(2L)
                      .build())
                  .build())
              .build())
          .build();

      BetaMessage response = client.beta().messages().create(params);
      IO.println(response);
  }
  ```

  ```php PHP
  $client = new Client();

  $response = $client->beta->messages->create(
      maxTokens: 16000,
      messages: [
          ['role' => 'user', 'content' => 'Hello']
      ],
      model: Model::CLAUDE_OPUS_5_6,
      betas: ['context-management-2025-06-27'],
      contextManagement: [
          'edits' => [
              [
                  'type' => 'clear_thinking_20251015',
                  'keep' => [
                      'type' => 'thinking_turns',
                      'value' => 2
                  ]
              ]
          ]
      ],
  );

  echo $response;
  ```

  ```ruby Ruby
  client = Anthropic::Client.new

  response = client.beta.messages.create(
    model: Anthropic::Model::CLAUDE_OPUS_5_6,
    max_tokens: 16000,
    messages: [{ role: "user", content: "Hello" }],
    betas: ["context-management-2025-06-27"],
    context_management: {
      edits: [
        {
          type: "clear_thinking_20251015",
          keep: {
            type: "thinking_turns",
            value: 2
          }
        }
      ]
    }
  )
  puts response
  ```

  ```rust Rust
  use anthropic::{
      Client,
      types::{
          beta::{
              AnthropicBeta,
              messages::{
                  BetaClearThinking20251015Edit, BetaContextManagementConfig, BetaMessageParam,
                  BetaThinkingTurns, MessageCreateParams,
              },
          },
          messages::Model,
      },
  };

  #[tokio::main]
  async fn main() -> anthropic::Result<()> {
      let client = Client::from_env()?;

      let edit = BetaClearThinking20251015Edit::new().keep(BetaThinkingTurns::new(2));
      let question = BetaMessageParam::user("Hello");
      let params = MessageCreateParams::builder()
          .model(Model::ClaudeOpus5_6)
          .max_tokens(16_000)
          .messages([question])
          .add_beta(AnthropicBeta::ContextManagement2025_06_27)
          .context_management(BetaContextManagementConfig::new().add_edit(edit))
          .build();
      let response = client.beta().messages().create(params).await?;
      println!("{response:#?}");
      Ok(())
  }
  ```
</CodeGroup>

### Configuration options for thinking block clearing

The `clear_thinking_20251015` strategy supports the following configuration:

| Configuration option | Default | Description |
| ----- | ----- | ----- |
| `keep` | `{type: "thinking_turns", value: 1}` | Defines how many recent assistant turns keep their thinking blocks. Use `{type: "thinking_turns", value: N}` to keep the last N turns (N must be greater than 0), or `"all"` to keep all thinking blocks. |

A request that includes this strategy without `keep` gets `{type: "thinking_turns", value: 1}` on every model, including models whose [per-model default](https://platform.claude.com/docs/en/build-with-claude/context-editing#thinking-block-clearing) keeps all thinking. A request without this strategy gets the per-model default.
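
The practical consequence is that adding this strategy without `keep` can clear more thinking than omitting the strategy entirely. The following is a minimal sketch of that precedence. The `effective_keep` helper and its `model_default` parameter are hypothetical names for illustration, not part of the API or SDK.

```python Python
from typing import Any


def effective_keep(edits: list[dict[str, Any]], model_default: Any) -> Any:
    """Hypothetical helper: return the thinking `keep` setting a request gets."""
    for edit in edits:
        if edit["type"] == "clear_thinking_20251015":
            # Strategy present: use the explicit value, else the fixed default.
            return edit.get("keep", {"type": "thinking_turns", "value": 1})
    # Strategy absent: the per-model default applies.
    return model_default


# Assumption: a model whose per-model default keeps all thinking.
print(effective_keep([], model_default="all"))  # all
print(effective_keep([{"type": "clear_thinking_20251015"}], model_default="all"))
# {'type': 'thinking_turns', 'value': 1}
```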

N includes the assistant turn in progress and any turns that have no thinking blocks. A user message that contains only `tool_result` blocks continues the turn in progress. Any other user message starts a new turn. As a result, when a request ends with a message that starts a new turn, that new turn uses up a value of 1, and the thinking from every earlier assistant turn is cleared.
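
The counting rule above can be sketched locally to predict which assistant messages keep their thinking. This is a simplified model, not the server implementation. The helper names and the sample conversation are hypothetical, and content blocks are reduced to their `type` field.

```python Python
from typing import Any


def starts_new_turn(message: dict[str, Any]) -> bool:
    """Hypothetical helper: True for user messages that aren't only tool results."""
    if message["role"] != "user":
        return False
    content = message["content"]
    if isinstance(content, str):
        return True
    return not all(block["type"] == "tool_result" for block in content)


def kept_assistant_indexes(messages: list[dict[str, Any]], n: int) -> list[int]:
    """Hypothetical helper: indexes of assistant messages in the last n turns."""
    if n <= 0:
        raise ValueError("n must be greater than 0")
    turn = 0
    turn_of: dict[int, int] = {}
    for index, message in enumerate(messages):
        if starts_new_turn(message):
            turn += 1
        elif message["role"] == "assistant":
            turn_of[index] = turn
    # After the loop, `turn` is the turn in progress, which counts toward n.
    return [index for index, t in turn_of.items() if t > turn - n]


# Hypothetical conversation; blocks are reduced to their type.
messages = [
    {"role": "user", "content": "What's the weather in Paris?"},  # starts turn 1
    {"role": "assistant", "content": [{"type": "thinking"}, {"type": "tool_use"}]},
    {"role": "user", "content": [{"type": "tool_result"}]},  # continues turn 1
    {"role": "assistant", "content": [{"type": "thinking"}, {"type": "text"}]},
    {"role": "user", "content": "And in Rome?"},  # starts turn 2
]

print(kept_assistant_indexes(messages[:3], 1))  # [1]
print(kept_assistant_indexes(messages, 1))  # []
print(kept_assistant_indexes(messages, 2))  # [1, 3]
```

In the first call the request ends with a tool result, so turn 1 is still in progress and keeps its thinking. In the second call the follow-up question starts turn 2, so a value of 1 keeps nothing from turn 1.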

**Example configurations:**

Keep thinking blocks from the last 3 assistant turns, counting the turn in progress:

<CodeGroup>
  ```bash cURL
  curl https://api.anthropic.com/v1/messages \
    -H "x-api-key: $ANTHROPIC_API_KEY" \
    -H "anthropic-version: 2026-10-21" \
    -H "content-type: application/json" \
    -H "anthropic-beta: context-management-2025-06-27" \
    -d '{
      "model": "claude-opus-5-6",
      "max_tokens": 16000,
      "messages": [{"role": "user", "content": "Hello"}],
      "context_management": {
        "edits": [
          {
            "type": "clear_thinking_20251015",
            "keep": {
              "type": "thinking_turns",
              "value": 3
            }
          }
        ]
      }
    }'
  ```

  ```bash CLI
  ant beta:messages create --beta context-management-2025-06-27 <<'YAML'
  model: claude-opus-5-6
  max_tokens: 16000
  messages:
    - role: user
      content: Hello
  context_management:
    edits:
      - type: clear_thinking_20251015
        keep:
          type: thinking_turns
          value: 3
  YAML
  ```

  ```python Python
  import anthropic

  client = anthropic.Anthropic()

  response = client.beta.messages.create(
      model="claude-opus-5-6",
      max_tokens=16000,
      messages=[{"role": "user", "content": "Hello"}],
      betas=["context-management-2025-06-27"],
      context_management={
          "edits": [
              {
                  "type": "clear_thinking_20251015",
                  "keep": {"type": "thinking_turns", "value": 3},
              }
          ]
      },
  )

  print(response)
  ```

  ```typescript TypeScript
  import Anthropic from "@anthropic-ai/sdk";

  const anthropic = new Anthropic({
    apiKey: process.env.ANTHROPIC_API_KEY
  });

  const response = await anthropic.beta.messages.create({
    model: "claude-opus-5-6",
    max_tokens: 16000,
    messages: [{ role: "user", content: "Hello" }],
    betas: ["context-management-2025-06-27"],
    context_management: {
      edits: [
        {
          type: "clear_thinking_20251015",
          keep: {
            type: "thinking_turns",
            value: 3
          }
        }
      ]
    }
  });

  console.log(response);
  ```

  ```csharp C#
  using Anthropic;
  using Anthropic.Models.Beta;
  using Anthropic.Models.Beta.Messages;
  using Messages = Anthropic.Models.Messages;

  AnthropicClient client = new();

  var parameters = new MessageCreateParams
  {
      Model = Messages::Model.ClaudeOpus5_6,
      MaxTokens = 16000,
      Messages = [new BetaUserMessageParam { Content = "Hello" }],
      Betas = [AnthropicBeta.ContextManagement2025_06_27],
      ContextManagement = new BetaContextManagementConfig
      {
          Edits = [
              new BetaClearThinking20251015Edit
              {
                  Keep = new BetaThinkingTurns(3)
              }
          ]
      }
  };

  var response = await client.Beta.Messages.Create(parameters);
  Console.WriteLine(response);
  ```

  ```go Go
  client := anthropic.NewClient()

  response, err := client.Beta.Messages.New(context.TODO(), anthropic.BetaMessageNewParams{
  	Model:     anthropic.ModelClaudeOpus5_6,
  	MaxTokens: 16000,
  	Messages: []anthropic.BetaMessageParam{
  		anthropic.NewBetaUserMessage(anthropic.NewBetaTextBlock("Hello")),
  	},
  	Betas: []anthropic.AnthropicBeta{anthropic.AnthropicBetaContextManagement2025_06_27},
  	ContextManagement: anthropic.BetaContextManagementConfigParam{
  		Edits: []anthropic.BetaContextManagementConfigEditUnionParam{
  			{OfClearThinking20251015: &anthropic.BetaClearThinking20251015EditParam{
  				Keep: anthropic.BetaClearThinking20251015EditKeepUnionParam{
  					OfThinkingTurns: &anthropic.BetaThinkingTurnsParam{
  						Value: 3,
  					},
  				},
  			}},
  		},
  	},
  })
  if err != nil {
  	log.Fatal(err)
  }
  fmt.Println(response)
  ```

  ```java Java
  AnthropicClient client = AnthropicOkHttpClient.fromEnv();

  MessageCreateParams params = MessageCreateParams.builder()
      .model(Model.CLAUDE_OPUS_5_6)
      .maxTokens(16000L)
      .addUserMessage("Hello")
      .addBeta(AnthropicBeta.CONTEXT_MANAGEMENT_2025_06_27)
      .contextManagement(BetaContextManagementConfig.builder()
          .addEdit(BetaClearThinking20251015Edit.builder()
              .keep(BetaThinkingTurns.builder()
                  .value(3L)
                  .build())
              .build())
          .build())
      .build();

  BetaMessage response = client.beta().messages().create(params);
  IO.println(response);
  ```

  ```php PHP
  $client = new Client();

  $response = $client->beta->messages->create(
      maxTokens: 16000,
      messages: [
          ['role' => 'user', 'content' => 'Hello']
      ],
      model: Model::CLAUDE_OPUS_5_6,
      betas: ['context-management-2025-06-27'],
      contextManagement: [
          'edits' => [
              [
                  'type' => 'clear_thinking_20251015',
                  'keep' => [
                      'type' => 'thinking_turns',
                      'value' => 3
                  ]
              ]
          ]
      ],
  );

  echo $response;
  ```

  ```ruby Ruby
  client = Anthropic::Client.new

  response = client.beta.messages.create(
    model: Anthropic::Model::CLAUDE_OPUS_5_6,
    max_tokens: 16000,
    messages: [{ role: "user", content: "Hello" }],
    betas: ["context-management-2025-06-27"],
    context_management: {
      edits: [
        {
          type: "clear_thinking_20251015",
          keep: {
            type: "thinking_turns",
            value: 3
          }
        }
      ]
    }
  )
  puts response
  ```

  ```rust Rust
  use anthropic::{
      Client,
      types::{
          beta::{
              AnthropicBeta,
              messages::{
                  BetaClearThinking20251015Edit, BetaContextManagementConfig, BetaMessageParam,
                  BetaThinkingTurns, MessageCreateParams,
              },
          },
          messages::Model,
      },
  };

  #[tokio::main]
  async fn main() -> anthropic::Result<()> {
      let client = Client::from_env()?;

      let edit = BetaClearThinking20251015Edit::new().keep(BetaThinkingTurns::new(3));
      let question = BetaMessageParam::user("Hello");
      let params = MessageCreateParams::builder()
          .model(Model::ClaudeOpus5_6)
          .max_tokens(16_000)
          .messages([question])
          .add_beta(AnthropicBeta::ContextManagement2025_06_27)
          .context_management(BetaContextManagementConfig::new().add_edit(edit))
          .build();
      let response = client.beta().messages().create(params).await?;
      println!("{response:#?}");
      Ok(())
  }
  ```
</CodeGroup>

Keep all thinking blocks (maximizes cache hits):

<CodeGroup>
  ```bash cURL
  curl https://api.anthropic.com/v1/messages \
    -H "x-api-key: $ANTHROPIC_API_KEY" \
    -H "anthropic-version: 2026-10-21" \
    -H "content-type: application/json" \
    -H "anthropic-beta: context-management-2025-06-27" \
    -d '{
      "model": "claude-opus-5-6",
      "max_tokens": 16000,
      "messages": [{"role": "user", "content": "Hello"}],
      "context_management": {
        "edits": [
          {
            "type": "clear_thinking_20251015",
            "keep": "all"
          }
        ]
      }
    }'
  ```

  ```bash CLI
  ant beta:messages create --beta context-management-2025-06-27 <<'YAML'
  model: claude-opus-5-6
  max_tokens: 16000
  messages:
    - role: user
      content: Hello
  context_management:
    edits:
      - type: clear_thinking_20251015
        keep: all
  YAML
  ```

  ```python Python
  import anthropic

  client = anthropic.Anthropic()

  response = client.beta.messages.create(
      model="claude-opus-5-6",
      max_tokens=16000,
      messages=[{"role": "user", "content": "Hello"}],
      betas=["context-management-2025-06-27"],
      context_management={
          "edits": [
              {
                  "type": "clear_thinking_20251015",
                  "keep": "all",
              }
          ]
      },
  )

  print(response)
  ```

  ```typescript TypeScript
  import Anthropic from "@anthropic-ai/sdk";

  const anthropic = new Anthropic({
    apiKey: process.env.ANTHROPIC_API_KEY
  });

  const response = await anthropic.beta.messages.create({
    model: "claude-opus-5-6",
    max_tokens: 16000,
    messages: [{ role: "user", content: "Hello" }],
    betas: ["context-management-2025-06-27"],
    context_management: {
      edits: [
        {
          type: "clear_thinking_20251015",
          keep: "all"
        }
      ]
    }
  });

  console.log(response);
  ```

  ```csharp C#
  using Anthropic;
  using Anthropic.Models.Beta;
  using Anthropic.Models.Beta.Messages;
  using Messages = Anthropic.Models.Messages;

  AnthropicClient client = new();

  var parameters = new MessageCreateParams
  {
      Model = Messages::Model.ClaudeOpus5_6,
      MaxTokens = 16000,
      Messages = [new BetaUserMessageParam { Content = "Hello" }],
      Betas = [AnthropicBeta.ContextManagement2025_06_27],
      ContextManagement = new BetaContextManagementConfig
      {
          Edits = [
              new BetaClearThinking20251015Edit
              {
                  Keep = new All()
              }
          ]
      }
  };

  var response = await client.Beta.Messages.Create(parameters);
  Console.WriteLine(response);
  ```

  ```go Go
  // constant is github.com/anthropics/anthropic-sdk-go/v2/shared/constant
  client := anthropic.NewClient()

  response, err := client.Beta.Messages.New(context.TODO(), anthropic.BetaMessageNewParams{
  	Model:     anthropic.ModelClaudeOpus5_6,
  	MaxTokens: 16000,
  	Messages: []anthropic.BetaMessageParam{
  		anthropic.NewBetaUserMessage(anthropic.NewBetaTextBlock("Hello")),
  	},
  	Betas: []anthropic.AnthropicBeta{anthropic.AnthropicBetaContextManagement2025_06_27},
  	ContextManagement: anthropic.BetaContextManagementConfigParam{
  		Edits: []anthropic.BetaContextManagementConfigEditUnionParam{
  			{OfClearThinking20251015: &anthropic.BetaClearThinking20251015EditParam{
  				Keep: anthropic.BetaClearThinking20251015EditKeepUnionParam{
  					OfAll: constant.ValueOf[constant.All](),
  				},
  			}},
  		},
  	},
  })
  if err != nil {
  	log.Fatal(err)
  }
  fmt.Println(response)
  ```

  ```java Java
  AnthropicClient client = AnthropicOkHttpClient.fromEnv();

  MessageCreateParams params = MessageCreateParams.builder()
      .model(Model.CLAUDE_OPUS_5_6)
      .maxTokens(16000L)
      .addUserMessage("Hello")
      .addBeta(AnthropicBeta.CONTEXT_MANAGEMENT_2025_06_27)
      .contextManagement(BetaContextManagementConfig.builder()
          .addEdit(BetaClearThinking20251015Edit.builder()
              .keepAll()
              .build())
          .build())
      .build();

  BetaMessage response = client.beta().messages().create(params);
  IO.println(response);
  ```

  ```php PHP
  $client = new Client();

  $response = $client->beta->messages->create(
      maxTokens: 16000,
      messages: [
          ['role' => 'user', 'content' => 'Hello']
      ],
      model: Model::CLAUDE_OPUS_5_6,
      betas: ['context-management-2025-06-27'],
      contextManagement: [
          'edits' => [
              [
                  'type' => 'clear_thinking_20251015',
                  'keep' => 'all'
              ]
          ]
      ],
  );

  echo $response;
  ```

  ```ruby Ruby
  client = Anthropic::Client.new

  response = client.beta.messages.create(
    model: Anthropic::Model::CLAUDE_OPUS_5_6,
    max_tokens: 16000,
    messages: [{ role: "user", content: "Hello" }],
    betas: ["context-management-2025-06-27"],
    context_management: {
      edits: [
        {
          type: "clear_thinking_20251015",
          keep: "all"
        }
      ]
    }
  )
  puts response
  ```

  ```rust Rust
  use anthropic::{
      Client,
      types::{
          beta::{
              AnthropicBeta,
              messages::{
                  BetaClearThinking20251015Edit, BetaClearThinking20251015EditKeep,
                  BetaContextManagementConfig, BetaMessageParam, MessageCreateParams,
              },
          },
          messages::Model,
      },
  };

  #[tokio::main]
  async fn main() -> anthropic::Result<()> {
      let client = Client::from_env()?;

      let edit = BetaClearThinking20251015Edit::new().keep(BetaClearThinking20251015EditKeep::All);
      let question = BetaMessageParam::user("Hello");
      let params = MessageCreateParams::builder()
          .model(Model::ClaudeOpus5_6)
          .max_tokens(16_000)
          .messages([question])
          .add_beta(AnthropicBeta::ContextManagement2025_06_27)
          .context_management(BetaContextManagementConfig::new().add_edit(edit))
          .build();
      let response = client.beta().messages().create(params).await?;
      println!("{response:#?}");
      Ok(())
  }
  ```
</CodeGroup>

### Combining strategies

You can use thinking block clearing and tool result clearing in the same request.

<Note>
  When using multiple strategies, you must list the `clear_thinking_20251015` strategy first in the `edits` array.
</Note>

<CodeGroup>
  ```bash cURL
  curl https://api.anthropic.com/v1/messages \
    -H "x-api-key: $ANTHROPIC_API_KEY" \
    -H "anthropic-version: 2026-10-21" \
    -H "content-type: application/json" \
    -H "anthropic-beta: context-management-2025-06-27" \
    -d '{
      "model": "claude-opus-5-6",
      "max_tokens": 16000,
      "messages": [
        {
          "role": "user",
          "content": "Search for the latest developments in quantum error correction and summarize the key breakthroughs."
        }
      ],
      "tools": [
        {
          "type": "web_search_20250305",
          "name": "web_search",
          "max_uses": 5
        }
      ],
      "context_management": {
        "edits": [
          {
            "type": "clear_thinking_20251015",
            "keep": {
              "type": "thinking_turns",
              "value": 2
            }
          },
          {
            "type": "clear_tool_uses_20250919",
            "trigger": {
              "type": "input_tokens",
              "value": 50000
            },
            "keep": {
              "type": "tool_uses",
              "value": 5
            }
          }
        ]
      }
    }'
  ```

  ```bash CLI
  ant beta:messages create --beta context-management-2025-06-27 <<'YAML'
  model: claude-opus-5-6
  max_tokens: 16000
  messages:
    - role: user
      content: Search for the latest developments in quantum error correction and summarize the key breakthroughs.
  tools:
    - type: web_search_20250305
      name: web_search
      max_uses: 5
  context_management:
    edits:
      - type: clear_thinking_20251015
        keep:
          type: thinking_turns
          value: 2
      - type: clear_tool_uses_20250919
        trigger:
          type: input_tokens
          value: 50000
        keep:
          type: tool_uses
          value: 5
  YAML
  ```

  ```python Python
  import anthropic

  client = anthropic.Anthropic()

  response = client.beta.messages.create(
      model="claude-opus-5-6",
      max_tokens=16000,
      messages=[
          {
              "role": "user",
              "content": "Search for the latest developments in quantum error correction and summarize the key breakthroughs.",
          }
      ],
      tools=[
          {
              "type": "web_search_20250305",
              "name": "web_search",
              "max_uses": 5,
          }
      ],
      betas=["context-management-2025-06-27"],
      context_management={
          "edits": [
              {
                  "type": "clear_thinking_20251015",
                  "keep": {"type": "thinking_turns", "value": 2},
              },
              {
                  "type": "clear_tool_uses_20250919",
                  "trigger": {"type": "input_tokens", "value": 50000},
                  "keep": {"type": "tool_uses", "value": 5},
              },
          ]
      },
  )

  print(response)
  ```

  ```typescript TypeScript
  import Anthropic from "@anthropic-ai/sdk";

  const anthropic = new Anthropic({
    apiKey: process.env.ANTHROPIC_API_KEY
  });

  const response = await anthropic.beta.messages.create({
    model: "claude-opus-5-6",
    max_tokens: 16000,
    messages: [
      {
        role: "user",
        content:
          "Search for the latest developments in quantum error correction and summarize the key breakthroughs."
      }
    ],
    tools: [
      {
        type: "web_search_20250305",
        name: "web_search",
        max_uses: 5
      }
    ],
    betas: ["context-management-2025-06-27"],
    context_management: {
      edits: [
        {
          type: "clear_thinking_20251015",
          keep: {
            type: "thinking_turns",
            value: 2
          }
        },
        {
          type: "clear_tool_uses_20250919",
          trigger: {
            type: "input_tokens",
            value: 50000
          },
          keep: {
            type: "tool_uses",
            value: 5
          }
        }
      ]
    }
  });

  console.log(response);
  ```

  ```csharp C#
  using Anthropic;
  using Anthropic.Models.Beta;
  using Anthropic.Models.Beta.Messages;
  using Messages = Anthropic.Models.Messages;

  AnthropicClient client = new();

  var parameters = new MessageCreateParams
  {
      Model = Messages::Model.ClaudeOpus5_6,
      MaxTokens = 16000,
      Messages = [
          new BetaUserMessageParam { Content = "Search for the latest developments in quantum error correction and summarize the key breakthroughs." }
      ],
      Tools = [
          new BetaWebSearchTool20250305 { MaxUses = 5 }
      ],
      Betas = [AnthropicBeta.ContextManagement2025_06_27],
      ContextManagement = new BetaContextManagementConfig
      {
          Edits = [
              new BetaClearThinking20251015Edit
              {
                  Keep = new BetaThinkingTurns(2)
              },
              new BetaClearToolUses20250919Edit
              {
                  Trigger = new BetaInputTokensTrigger(50000),
                  Keep = new BetaToolUsesKeep(5)
              }
          ]
      }
  };

  var response = await client.Beta.Messages.Create(parameters);
  Console.WriteLine(response);
  ```

  ```go Go
  client := anthropic.NewClient()

  response, err := client.Beta.Messages.New(context.TODO(), anthropic.BetaMessageNewParams{
  	Model:     anthropic.ModelClaudeOpus5_6,
  	MaxTokens: 16000,
  	Messages: []anthropic.BetaMessageParam{
  		anthropic.NewBetaUserMessage(anthropic.NewBetaTextBlock("Search for the latest developments in quantum error correction and summarize the key breakthroughs.")),
  	},
  	Tools: []anthropic.BetaToolUnionParam{
  		{OfWebSearchTool20250305: &anthropic.BetaWebSearchTool20250305Param{
  			MaxUses: anthropic.Int(5),
  		}},
  	},
  	Betas: []anthropic.AnthropicBeta{
  		anthropic.AnthropicBetaContextManagement2025_06_27,
  	},
  	ContextManagement: anthropic.BetaContextManagementConfigParam{
  		Edits: []anthropic.BetaContextManagementConfigEditUnionParam{
  			{OfClearThinking20251015: &anthropic.BetaClearThinking20251015EditParam{
  				Keep: anthropic.BetaClearThinking20251015EditKeepUnionParam{
  					OfThinkingTurns: &anthropic.BetaThinkingTurnsParam{
  						Value: 2,
  					},
  				},
  			}},
  			{OfClearToolUses20250919: &anthropic.BetaClearToolUses20250919EditParam{
  				Trigger: anthropic.BetaClearToolUses20250919EditTriggerUnionParam{
  					OfInputTokens: &anthropic.BetaInputTokensTriggerParam{
  						Value: 50000,
  					},
  				},
  				Keep: anthropic.BetaToolUsesKeepParam{
  					Value: 5,
  				},
  			}},
  		},
  	},
  })
  if err != nil {
  	log.Fatal(err)
  }
  fmt.Println(response)
  ```

  ```java Java
  import com.anthropic.models.beta.messages.BetaWebSearchTool20250305;
  import com.anthropic.models.beta.messages.BetaContextManagementConfig;
  import com.anthropic.models.beta.messages.BetaClearThinking20251015Edit;
  import com.anthropic.models.beta.messages.BetaClearToolUses20250919Edit;
  import com.anthropic.models.beta.messages.BetaThinkingTurns;
  import com.anthropic.models.beta.messages.BetaInputTokensTrigger;
  import com.anthropic.models.beta.messages.BetaToolUsesKeep;
  import com.anthropic.models.beta.AnthropicBeta;
  // ...
  void main() {
      AnthropicClient client = AnthropicOkHttpClient.fromEnv();

      MessageCreateParams params = MessageCreateParams.builder()
          .model(Model.CLAUDE_OPUS_5_6)
          .maxTokens(16000L)
          .addUserMessage("Search for the latest developments in quantum error correction and summarize the key breakthroughs.")
          .addTool(BetaWebSearchTool20250305.builder()
              .maxUses(5L)
              .build())
          .addBeta(AnthropicBeta.CONTEXT_MANAGEMENT_2025_06_27)
          .contextManagement(BetaContextManagementConfig.builder()
              .addEdit(BetaClearThinking20251015Edit.builder()
                  .keep(BetaThinkingTurns.builder()
                      .value(2L)
                      .build())
                  .build())
              .addEdit(BetaClearToolUses20250919Edit.builder()
                  .trigger(BetaInputTokensTrigger.builder()
                      .value(50000L)
                      .build())
                  .keep(BetaToolUsesKeep.builder()
                      .value(5L)
                      .build())
                  .build())
              .build())
          .build();

      BetaMessage response = client.beta().messages().create(params);
      IO.println(response);
  }
  ```

  ```php PHP
  $client = new Client();

  $response = $client->beta->messages->create(
      maxTokens: 16000,
      messages: [
          [
              'role' => 'user',
              'content' => 'Search for the latest developments in quantum error correction and summarize the key breakthroughs.'
          ]
      ],
      model: Model::CLAUDE_OPUS_5_6,
      betas: ['context-management-2025-06-27'],
      tools: [
          [
              'type' => 'web_search_20250305',
              'name' => 'web_search',
              'max_uses' => 5
          ]
      ],
      contextManagement: [
          'edits' => [
              [
                  'type' => 'clear_thinking_20251015',
                  'keep' => [
                      'type' => 'thinking_turns',
                      'value' => 2
                  ]
              ],
              [
                  'type' => 'clear_tool_uses_20250919',
                  'trigger' => [
                      'type' => 'input_tokens',
                      'value' => 50000
                  ],
                  'keep' => [
                      'type' => 'tool_uses',
                      'value' => 5
                  ]
              ]
          ]
      ],
  );

  echo $response;
  ```

  ```ruby Ruby
  client = Anthropic::Client.new

  response = client.beta.messages.create(
    model: Anthropic::Model::CLAUDE_OPUS_5_6,
    max_tokens: 16000,
    messages: [
      {
        role: "user",
        content: "Search for the latest developments in quantum error correction and summarize the key breakthroughs."
      }
    ],
    tools: [
      {
        type: "web_search_20250305",
        name: "web_search",
        max_uses: 5
      }
    ],
    betas: ["context-management-2025-06-27"],
    context_management: {
      edits: [
        {
          type: "clear_thinking_20251015",
          keep: {
            type: "thinking_turns",
            value: 2
          }
        },
        {
          type: "clear_tool_uses_20250919",
          trigger: {
            type: "input_tokens",
            value: 50000
          },
          keep: {
            type: "tool_uses",
            value: 5
          }
        }
      ]
    }
  )
  puts response
  ```

  ```rust Rust
  use anthropic::{
      Client,
      types::{
          beta::{
              AnthropicBeta,
              messages::{
                  BetaClearThinking20251015Edit, BetaClearToolUses20250919Edit,
                  BetaContextManagementConfig, BetaInputTokensTrigger, BetaMessageParam,
                  BetaThinkingTurns, BetaToolUsesKeep, BetaWebSearchTool20250305,
                  MessageCreateParams,
              },
          },
          messages::Model,
      },
  };

  #[tokio::main]
  async fn main() -> anthropic::Result<()> {
      let client = Client::from_env()?;

      let clear_thinking = BetaClearThinking20251015Edit::new().keep(BetaThinkingTurns::new(2));
      let clear_tool_uses = BetaClearToolUses20250919Edit::new()
          .trigger(BetaInputTokensTrigger::new(50_000))
          .keep(BetaToolUsesKeep::new(5));
      let context_management = BetaContextManagementConfig::new()
          .add_edit(clear_thinking)
          .add_edit(clear_tool_uses);

      let question = BetaMessageParam::user(
          "Search for the latest developments in quantum error correction and summarize the key \
           breakthroughs.",
      );
      let params = MessageCreateParams::builder()
          .model(Model::ClaudeOpus5_6)
          .max_tokens(16_000)
          .messages([question])
          .add_tool(BetaWebSearchTool20250305::new().max_uses(5))
          .add_beta(AnthropicBeta::ContextManagement2025_06_27)
          .context_management(context_management)
          .build();
      let response = client.beta().messages().create(params).await?;
      println!("{response:#?}");
      Ok(())
  }
  ```
</CodeGroup>
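
If your application builds the `edits` array dynamically, one way to satisfy the ordering requirement is to sort the array before sending it. This is a minimal sketch, and `order_edits` is a hypothetical helper rather than an SDK function.

```python Python
from typing import Any


def order_edits(edits: list[dict[str, Any]]) -> list[dict[str, Any]]:
    """Hypothetical helper: move the thinking strategy to the front."""
    # False sorts before True, and sorted() is stable, so the remaining
    # edits keep their relative order.
    return sorted(edits, key=lambda edit: edit["type"] != "clear_thinking_20251015")


edits = order_edits(
    [
        {"type": "clear_tool_uses_20250919"},
        {"type": "clear_thinking_20251015"},
    ]
)
print([edit["type"] for edit in edits])
# ['clear_thinking_20251015', 'clear_tool_uses_20250919']
```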

## Configuration options for tool result clearing

None of these options clears a tool call that you answered with `status: "running"`, or that call’s results. For details, see [Tool result clearing](https://platform.claude.com/docs/en/build-with-claude/context-editing#tool-result-clearing).

| Configuration option | Default | Description |
| ----- | ----- | ----- |
| `trigger` | 100,000 input tokens | Defines when the context editing strategy activates. Once the prompt exceeds this threshold, clearing starts. You can specify this value in either `input_tokens` or `tool_uses`. |
| `keep` | 3 tool uses | Defines how many recent tool use/result pairs to keep after clearing occurs. The API removes the oldest tool interactions first, preserving the most recent ones. |
| `clear_at_least` | None | Sets the minimum number of tokens to clear each time the strategy activates. If the API can’t clear at least this amount, the strategy isn’t applied. Use it to make sure each clearing frees enough tokens to be worth breaking your prompt cache. |
| `exclude_tools` | None | Lists the names of tools whose uses and results are never cleared. Use it to preserve important context. |
| `clear_tool_inputs` | `false` | Controls whether tool call parameters are cleared along with tool results. By default, only the results are cleared, and Claude’s original tool calls remain visible. |
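
To show how these options interact, the following sketch models the decision locally. It is an approximation, not the server implementation. The `ToolUse` class, `plan_clearing` helper, tool names other than `web_search`, and token counts are hypothetical. It handles only an `input_tokens` trigger.

```python Python
from dataclasses import dataclass
from typing import Any


@dataclass
class ToolUse:
    """Hypothetical record of one tool use/result pair."""

    name: str
    input_tokens: int
    result_tokens: int
    running: bool = False  # answered with status: "running"


def plan_clearing(
    edit: dict[str, Any], history: list[ToolUse], prompt_tokens: int
) -> list[int]:
    """Hypothetical helper: indexes of tool uses that would be cleared."""
    if prompt_tokens <= edit["trigger"]["value"]:
        return []  # Threshold not exceeded, so the strategy stays inactive.

    # Keep the most recent tool use/result pairs.
    cutoff = max(len(history) - edit["keep"]["value"], 0)
    candidates = [
        i
        for i, use in enumerate(history[:cutoff])
        if use.name not in edit["exclude_tools"] and not use.running
    ]

    freed = sum(history[i].result_tokens for i in candidates)
    if edit["clear_tool_inputs"]:
        freed += sum(history[i].input_tokens for i in candidates)

    # Skip clearing entirely when it frees too few tokens.
    return candidates if freed >= edit["clear_at_least"]["value"] else []


edit = {
    "type": "clear_tool_uses_20250919",
    "trigger": {"type": "input_tokens", "value": 30000},
    "keep": {"type": "tool_uses", "value": 2},
    "clear_at_least": {"type": "input_tokens", "value": 5000},
    "exclude_tools": ["web_search"],
    "clear_tool_inputs": False,
}

history = [  # Oldest first; hypothetical token counts.
    ToolUse("read_file", 50, 4000),
    ToolUse("web_search", 50, 6000),
    ToolUse("read_file", 50, 3000),
    ToolUse("run_tests", 50, 2000),
    ToolUse("read_file", 50, 1000),
]

print(plan_clearing(edit, history, prompt_tokens=20000))  # []
print(plan_clearing(edit, history, prompt_tokens=40000))  # [0, 2]
```

At 40,000 tokens the two newest pairs are kept, the `web_search` result is excluded, and the remaining two results free 7,000 tokens, which meets the 5,000-token minimum.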

## Context editing response

The `context_management` response field lists the context edits applied to your request. Each entry reports how many thinking turns or tool uses were cleared and how many input tokens were removed.

```json Output
{
  "id": "msg_013Zva2CMHLNnXjNJJKqJ2EF",
  "type": "message",
  "role": "assistant",
  "content": [
    // ...
  ],
  "usage": {
    // ...
  },
  "context_management": {
    "applied_edits": [
      // When using `clear_thinking_20251015`
      {
        "type": "clear_thinking_20251015",
        "cleared_thinking_turns": 3,
        "cleared_input_tokens": 15000
      },
      // When using `clear_tool_uses_20250919`
      {
        "type": "clear_tool_uses_20250919",
        "cleared_tool_uses": 8,
        "cleared_input_tokens": 50000
      }
    ]
  }
}
```
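
You might log these statistics to check how much context each strategy removes. The following minimal sketch works on the response parsed as a dictionary and reuses the values from the sample output above. The `cleared_tokens_by_strategy` helper is hypothetical, and it defensively treats a missing `context_management` field as "nothing cleared".

```python Python
from typing import Any


def cleared_tokens_by_strategy(response: dict[str, Any]) -> dict[str, int]:
    """Hypothetical helper: map each applied strategy to the tokens it cleared."""
    # The field can be null.
    management = response.get("context_management") or {}
    return {
        edit["type"]: edit["cleared_input_tokens"]
        for edit in management.get("applied_edits", [])
    }


response = {
    "context_management": {
        "applied_edits": [
            {
                "type": "clear_thinking_20251015",
                "cleared_thinking_turns": 3,
                "cleared_input_tokens": 15000,
            },
            {
                "type": "clear_tool_uses_20250919",
                "cleared_tool_uses": 8,
                "cleared_input_tokens": 50000,
            },
        ]
    }
}

cleared = cleared_tokens_by_strategy(response)
print(sum(cleared.values()))  # 65000
```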

For streaming responses, the context edits are included in the final `message_delta` event:

```json Streaming Response
{
  "type": "message_delta",
  "delta": {
    "stop_reason": "end_turn",
    "stop_sequence": null
  },
  "usage": {
    "output_tokens": 1024
  },
  "context_management": {
    "applied_edits": [
      // ...
    ]
  }
}
```
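
Because the edits arrive only near the end of the stream, one approach is to watch for `message_delta` events while you consume it. This sketch assumes each event is already parsed into a dictionary; `applied_edits_from_stream` is a hypothetical helper, and the sample events are abbreviated and illustrative.

```python Python
from typing import Iterable


def applied_edits_from_stream(events: Iterable[dict]) -> list[dict]:
    """Hypothetical helper: return the edits from the last message_delta that reports any."""
    applied: list[dict] = []
    for event in events:
        if event.get("type") == "message_delta" and event.get("context_management"):
            # Overwrite on each match so the latest report wins
            applied = event["context_management"].get("applied_edits", [])
    return applied


# Abbreviated, illustrative event sequence
events = [
    {"type": "message_start"},
    {"type": "content_block_delta"},
    {
        "type": "message_delta",
        "delta": {"stop_reason": "end_turn", "stop_sequence": None},
        "usage": {"output_tokens": 1024},
        "context_management": {
            "applied_edits": [
                {
                    "type": "clear_tool_uses_20250919",
                    "cleared_tool_uses": 8,
                    "cleared_input_tokens": 50000,
                }
            ]
        },
    },
    {"type": "message_stop"},
]

for edit in applied_edits_from_stream(events):
    print(edit["type"], edit["cleared_input_tokens"])  # clear_tool_uses_20250919 50000
```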

## Token counting

The [token counting](https://platform.claude.com/docs/en/build-with-claude/token-counting) endpoint supports context management, so you can preview how many tokens your prompt will use after context editing is applied.

<CodeGroup>
  ```bash cURL
  curl https://api.anthropic.com/v1/messages/count_tokens \
    -H "x-api-key: $ANTHROPIC_API_KEY" \
    -H "anthropic-version: 2026-10-21" \
    -H "content-type: application/json" \
    -H "anthropic-beta: context-management-2025-06-27" \
    -d '{
      "model": "claude-opus-5-6",
      "messages": [
        {
          "role": "user",
          "content": "Continue our conversation..."
        }
      ],
      "context_management": {
        "edits": [
          {
            "type": "clear_tool_uses_20250919",
            "trigger": {
              "type": "input_tokens",
              "value": 30000
            },
            "keep": {
              "type": "tool_uses",
              "value": 5
            }
          }
        ]
      }
    }'
  ```

  ```bash CLI
  ant beta:messages count-tokens --beta context-management-2025-06-27 <<'YAML'
  model: claude-opus-5-6
  messages:
    - role: user
      content: Continue our conversation...
  context_management:
    edits:
      - type: clear_tool_uses_20250919
        trigger:
          type: input_tokens
          value: 30000
        keep:
          type: tool_uses
          value: 5
  YAML
  ```

  ```python Python
  import anthropic

  client = anthropic.Anthropic()

  response = client.beta.messages.count_tokens(
      model="claude-opus-5-6",
      messages=[{"role": "user", "content": "Continue our conversation..."}],
      betas=["context-management-2025-06-27"],
      context_management={
          "edits": [
              {
                  "type": "clear_tool_uses_20250919",
                  "trigger": {"type": "input_tokens", "value": 30000},
                  "keep": {"type": "tool_uses", "value": 5},
              }
          ]
      },
  )

  print(f"Original tokens: {response.context_management.original_input_tokens}")
  print(f"After clearing: {response.input_tokens}")
  print(
      f"Savings: {response.context_management.original_input_tokens - response.input_tokens} tokens"
  )
  ```

  ```typescript TypeScript
  import Anthropic from "@anthropic-ai/sdk";

  const anthropic = new Anthropic({
    apiKey: process.env.ANTHROPIC_API_KEY
  });

  const response = await anthropic.beta.messages.countTokens({
    model: "claude-opus-5-6",
    messages: [
      {
        role: "user",
        content: "Continue our conversation..."
      }
    ],
    betas: ["context-management-2025-06-27"],
    context_management: {
      edits: [
        {
          type: "clear_tool_uses_20250919",
          trigger: {
            type: "input_tokens",
            value: 30000
          },
          keep: {
            type: "tool_uses",
            value: 5
          }
        }
      ]
    }
  });

  console.log(`Original tokens: ${response.context_management?.original_input_tokens}`);
  console.log(`After clearing: ${response.input_tokens}`);
  console.log(
    `Savings: ${
      (response.context_management?.original_input_tokens || 0) - response.input_tokens
    } tokens`
  );
  ```

  ```csharp C#
  using Anthropic;
  using Anthropic.Models.Beta;
  using Anthropic.Models.Beta.Messages;
  using Messages = Anthropic.Models.Messages;

  AnthropicClient client = new();

  var parameters = new MessageCountTokensParams
  {
      Model = Messages::Model.ClaudeOpus5_6,
      Messages = [new BetaUserMessageParam { Content = "Continue our conversation..." }],
      Betas = [AnthropicBeta.ContextManagement2025_06_27],
      ContextManagement = new BetaContextManagementConfig
      {
          Edits = [
              new BetaClearToolUses20250919Edit
              {
                  Trigger = new BetaInputTokensTrigger(30000),
                  Keep = new BetaToolUsesKeep(5)
              }
          ]
      }
  };

  var response = await client.Beta.Messages.CountTokens(parameters);

  Console.WriteLine($"Original tokens: {response.ContextManagement?.OriginalInputTokens}");
  Console.WriteLine($"After clearing: {response.InputTokens}");
  Console.WriteLine($"Savings: {(response.ContextManagement?.OriginalInputTokens ?? 0) - response.InputTokens} tokens");
  ```

  ```go Go
  client := anthropic.NewClient()

  response, err := client.Beta.Messages.CountTokens(context.TODO(), anthropic.BetaMessageCountTokensParams{
  	Model: anthropic.ModelClaudeOpus5_6,
  	Messages: []anthropic.BetaMessageParam{
  		anthropic.NewBetaUserMessage(anthropic.NewBetaTextBlock("Continue our conversation...")),
  	},
  	Betas: []anthropic.AnthropicBeta{
  		anthropic.AnthropicBetaContextManagement2025_06_27,
  	},
  	ContextManagement: anthropic.BetaContextManagementConfigParam{
  		Edits: []anthropic.BetaContextManagementConfigEditUnionParam{
  			{OfClearToolUses20250919: &anthropic.BetaClearToolUses20250919EditParam{
  				Trigger: anthropic.BetaClearToolUses20250919EditTriggerUnionParam{
  					OfInputTokens: &anthropic.BetaInputTokensTriggerParam{
  						Value: 30000,
  					},
  				},
  				Keep: anthropic.BetaToolUsesKeepParam{
  					Value: 5,
  				},
  			}},
  		},
  	},
  })
  if err != nil {
  	log.Fatal(err)
  }

  fmt.Printf("Original tokens: %d\n", response.ContextManagement.OriginalInputTokens)
  fmt.Printf("After clearing: %d\n", response.InputTokens)
  fmt.Printf("Savings: %d tokens\n", response.ContextManagement.OriginalInputTokens-response.InputTokens)
  ```

  ```java Java
  import com.anthropic.models.beta.messages.BetaMessageTokensCount;
  import com.anthropic.models.beta.messages.MessageCountTokensParams;
  import com.anthropic.models.beta.messages.BetaContextManagementConfig;
  import com.anthropic.models.beta.messages.BetaClearToolUses20250919Edit;
  import com.anthropic.models.beta.messages.BetaInputTokensTrigger;
  import com.anthropic.models.beta.messages.BetaToolUsesKeep;
  import com.anthropic.models.beta.AnthropicBeta;
  // ...
  void main() {
      AnthropicClient client = AnthropicOkHttpClient.fromEnv();

      MessageCountTokensParams params = MessageCountTokensParams.builder()
          .model(Model.CLAUDE_OPUS_5_6)
          .addUserMessage("Continue our conversation...")
          .addBeta(AnthropicBeta.CONTEXT_MANAGEMENT_2025_06_27)
          .contextManagement(BetaContextManagementConfig.builder()
              .addEdit(BetaClearToolUses20250919Edit.builder()
                  .trigger(BetaInputTokensTrigger.builder()
                      .value(30000L)
                      .build())
                  .keep(BetaToolUsesKeep.builder()
                      .value(5L)
                      .build())
                  .build())
              .build())
          .build();

      BetaMessageTokensCount response = client.beta().messages().countTokens(params);

      IO.println("Original tokens: " + response.contextManagement().get().originalInputTokens());
      IO.println("After clearing: " + response.inputTokens());
      IO.println("Savings: " + (response.contextManagement().get().originalInputTokens() - response.inputTokens()) + " tokens");
  }
  ```

  ```php PHP
  $client = new Client();

  $response = $client->beta->messages->countTokens(
      messages: [
          ['role' => 'user', 'content' => 'Continue our conversation...']
      ],
      model: Model::CLAUDE_OPUS_5_6,
      betas: ['context-management-2025-06-27'],
      contextManagement: [
          'edits' => [
              [
                  'type' => 'clear_tool_uses_20250919',
                  'trigger' => [
                      'type' => 'input_tokens',
                      'value' => 30000
                  ],
                  'keep' => [
                      'type' => 'tool_uses',
                      'value' => 5
                  ]
              ]
          ]
      ],
  );

  echo 'Original tokens: ' . $response->contextManagement->originalInputTokens . "\n";
  echo 'After clearing: ' . $response->inputTokens . "\n";
  echo 'Savings: ' . ($response->contextManagement->originalInputTokens - $response->inputTokens) . " tokens\n";
  ```

  ```ruby Ruby
  require "anthropic"

  client = Anthropic::Client.new

  response = client.beta.messages.count_tokens(
    model: Anthropic::Model::CLAUDE_OPUS_5_6,
    messages: [
      { role: "user", content: "Continue our conversation..." }
    ],
    betas: ["context-management-2025-06-27"],
    context_management: {
      edits: [
        {
          type: "clear_tool_uses_20250919",
          trigger: {
            type: "input_tokens",
            value: 30000
          },
          keep: {
            type: "tool_uses",
            value: 5
          }
        }
      ]
    }
  )

  puts "Original tokens: #{response.context_management.original_input_tokens}"
  puts "After clearing: #{response.input_tokens}"
  puts "Savings: #{response.context_management.original_input_tokens - response.input_tokens} tokens"
  ```

  ```rust Rust
  use anthropic::{
      Client,
      types::{
          beta::{
              AnthropicBeta,
              messages::{
                  BetaClearToolUses20250919Edit, BetaContextManagementConfig, BetaInputTokensTrigger,
                  BetaMessageParam, BetaToolUsesKeep, MessageCountTokensParams,
              },
          },
          messages::Model,
      },
  };

  #[tokio::main]
  async fn main() -> anthropic::Result<()> {
      let client = Client::from_env()?;

      let edit = BetaClearToolUses20250919Edit::new()
          .trigger(BetaInputTokensTrigger::new(30_000))
          .keep(BetaToolUsesKeep::new(5));
      let params = MessageCountTokensParams::builder()
          .model(Model::ClaudeOpus5_6)
          .messages([BetaMessageParam::user("Continue our conversation...")])
          .add_beta(AnthropicBeta::ContextManagement2025_06_27)
          .context_management(BetaContextManagementConfig::new().add_edit(edit))
          .build();
      let response = client.beta().messages().count_tokens(params).await?;

      if let Some(context) = response.context_management {
          let original_tokens = context.original_input_tokens;
          println!("Original tokens: {original_tokens}");
          println!("After clearing: {}", response.input_tokens);
          let savings = original_tokens - response.input_tokens;
          println!("Savings: {savings} tokens");
      }
      Ok(())
  }
  ```
</CodeGroup>

```json Output
{
  "input_tokens": 25000,
  "context_management": {
    "original_input_tokens": 70000
  }
}
```

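The response shows the token count after context editing is applied (`input_tokens`) and the count before any clearing (`original_input_tokens`). This sample output represents a long conversation with tool use; the single placeholder message in the requests above is far below the 30,000-token trigger, so nothing would be cleared.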
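
You can compare these two counts to judge whether a configuration frees enough tokens before you send the real request. This sketch assumes a parsed response dictionary; `preview_savings` is a hypothetical helper, and the 20,000-token minimum is an arbitrary example value.

```python Python
def preview_savings(count_response: dict) -> tuple[int, float]:
    """Hypothetical helper: return (tokens saved, fraction of the original saved)."""
    after = count_response["input_tokens"]
    # The field can be null
    context_management = count_response.get("context_management") or {}
    before = context_management.get("original_input_tokens", after)
    saved = before - after
    return saved, (saved / before if before else 0.0)


MIN_SAVINGS = 20_000  # Arbitrary example threshold

# Values from the sample output
sample = {"input_tokens": 25000, "context_management": {"original_input_tokens": 70000}}

saved, fraction = preview_savings(sample)
print(f"Saved {saved} tokens ({fraction:.0%})")  # Saved 45000 tokens (64%)
print(saved >= MIN_SAVINGS)  # True
```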

## Using with the memory tool

Combine context editing with the [memory tool](https://platform.claude.com/docs/en/agents-and-tools/tool-use/memory-tool) when a long workflow would exceed the context window and Claude still needs details from old tool results. Claude can write those details to memory files, then look them up after the results are cleared. For example, while it edits many files, Claude can keep a summary of the changes it has completed.

To use both features, enable them in the same request:

<CodeGroup>
  ```bash cURL
  curl https://api.anthropic.com/v1/messages \
    -H "x-api-key: $ANTHROPIC_API_KEY" \
    -H "anthropic-version: 2026-10-21" \
    -H "content-type: application/json" \
    -H "anthropic-beta: context-management-2025-06-27" \
    -d '{
      "model": "claude-opus-5-6",
      "max_tokens": 4096,
      "messages": [
        {
          "role": "user",
          "content": "Hello"
        }
      ],
      "tools": [
        {
          "type": "memory_20250818",
          "name": "memory"
        }
      ],
      "context_management": {
        "edits": [
          {"type": "clear_tool_uses_20250919"}
        ]
      }
    }'
  ```

  ```bash CLI
  ant beta:messages create --beta context-management-2025-06-27 <<'YAML'
  model: claude-opus-5-6
  max_tokens: 4096
  messages:
    - role: user
      content: Hello
  tools:
    - type: memory_20250818
      name: memory
  context_management:
    edits:
      - type: clear_tool_uses_20250919
  YAML
  ```

  ```python Python
  import anthropic

  client = anthropic.Anthropic()

  response = client.beta.messages.create(
      model="claude-opus-5-6",
      max_tokens=4096,
      messages=[{"role": "user", "content": "Hello"}],
      tools=[{"type": "memory_20250818", "name": "memory"}],
      betas=["context-management-2025-06-27"],
      context_management={"edits": [{"type": "clear_tool_uses_20250919"}]},
  )
  ```

  ```typescript TypeScript
  import Anthropic from "@anthropic-ai/sdk";

  const anthropic = new Anthropic({
    apiKey: process.env.ANTHROPIC_API_KEY
  });

  const response = await anthropic.beta.messages.create({
    model: "claude-opus-5-6",
    max_tokens: 4096,
    messages: [{ role: "user", content: "Hello" }],
    tools: [
      {
        type: "memory_20250818",
        name: "memory"
      }
    ],
    betas: ["context-management-2025-06-27"],
    context_management: {
      edits: [{ type: "clear_tool_uses_20250919" }]
    }
  });
  ```

  ```csharp C#
  using Anthropic;
  using Anthropic.Models.Beta;
  using Anthropic.Models.Beta.Messages;
  using Messages = Anthropic.Models.Messages;

  AnthropicClient client = new();

  var parameters = new MessageCreateParams
  {
      Model = Messages::Model.ClaudeOpus5_6,
      MaxTokens = 4096,
      Messages = [new BetaUserMessageParam { Content = "Hello" }],
      Tools = [
          new BetaMemoryTool20250818()
      ],
      Betas = [AnthropicBeta.ContextManagement2025_06_27],
      ContextManagement = new BetaContextManagementConfig
      {
          Edits = [new BetaClearToolUses20250919Edit()]
      }
  };

  var response = await client.Beta.Messages.Create(parameters);
  Console.WriteLine(response);
  ```

  ```go Go
  client := anthropic.NewClient()

  response, err := client.Beta.Messages.New(context.TODO(), anthropic.BetaMessageNewParams{
  	Model:     anthropic.ModelClaudeOpus5_6,
  	MaxTokens: 4096,
  	Messages: []anthropic.BetaMessageParam{
  		anthropic.NewBetaUserMessage(anthropic.NewBetaTextBlock("Hello")),
  	},
  	Tools: []anthropic.BetaToolUnionParam{
  		{OfMemoryTool20250818: &anthropic.BetaMemoryTool20250818Param{}},
  	},
  	Betas: []anthropic.AnthropicBeta{anthropic.AnthropicBetaContextManagement2025_06_27},
  	ContextManagement: anthropic.BetaContextManagementConfigParam{
  		Edits: []anthropic.BetaContextManagementConfigEditUnionParam{
  			{OfClearToolUses20250919: &anthropic.BetaClearToolUses20250919EditParam{}},
  		},
  	},
  })
  if err != nil {
  	log.Fatal(err)
  }
  fmt.Println(response)
  ```

  ```java Java
  import com.anthropic.models.beta.messages.BetaMemoryTool20250818;
  import com.anthropic.models.beta.messages.BetaContextManagementConfig;
  import com.anthropic.models.beta.messages.BetaClearToolUses20250919Edit;
  import com.anthropic.models.beta.AnthropicBeta;
  // ...
  void main() {
      AnthropicClient client = AnthropicOkHttpClient.fromEnv();

      MessageCreateParams params = MessageCreateParams.builder()
          .model(Model.CLAUDE_OPUS_5_6)
          .maxTokens(4096L)
          .addUserMessage("Hello")
          .addTool(BetaMemoryTool20250818.builder().build())
          .addBeta(AnthropicBeta.CONTEXT_MANAGEMENT_2025_06_27)
          .contextManagement(BetaContextManagementConfig.builder()
              .addEdit(BetaClearToolUses20250919Edit.builder().build())
              .build())
          .build();

      BetaMessage response = client.beta().messages().create(params);
      IO.println(response);
  }
  ```

  ```php PHP
  $client = new Client();

  $response = $client->beta->messages->create(
      maxTokens: 4096,
      messages: [
          ['role' => 'user', 'content' => 'Hello']
      ],
      model: Model::CLAUDE_OPUS_5_6,
      betas: ['context-management-2025-06-27'],
      tools: [
          [
              'type' => 'memory_20250818',
              'name' => 'memory'
          ]
      ],
      contextManagement: [
          'edits' => [
              ['type' => 'clear_tool_uses_20250919']
          ]
      ],
  );

  echo $response;
  ```

  ```ruby Ruby
  require "anthropic"

  client = Anthropic::Client.new

  response = client.beta.messages.create(
    model: Anthropic::Model::CLAUDE_OPUS_5_6,
    max_tokens: 4096,
    messages: [{ role: "user", content: "Hello" }],
    tools: [
      {
        type: "memory_20250818",
        name: "memory"
      }
    ],
    betas: ["context-management-2025-06-27"],
    context_management: {
      edits: [
        { type: "clear_tool_uses_20250919" }
      ]
    }
  )
  puts response
  ```

  ```rust Rust
  use anthropic::{
      Client,
      types::{
          beta::{
              AnthropicBeta,
              messages::{
                  BetaClearToolUses20250919Edit, BetaContextManagementConfig, BetaMemoryTool20250818,
                  BetaMessageParam, MessageCreateParams,
              },
          },
          messages::Model,
      },
  };

  #[tokio::main]
  async fn main() -> anthropic::Result<()> {
      let client = Client::from_env()?;

      let edit = BetaClearToolUses20250919Edit::new();
      let question = BetaMessageParam::user("Hello");
      let params = MessageCreateParams::builder()
          .model(Model::ClaudeOpus5_6)
          .max_tokens(4096)
          .messages([question])
          .add_tool(BetaMemoryTool20250818::new())
          .add_beta(AnthropicBeta::ContextManagement2025_06_27)
          .context_management(BetaContextManagementConfig::new().add_edit(edit))
          .build();
      let response = client.beta().messages().create(params).await?;
      Ok(())
  }
  ```
</CodeGroup>

The memory tool [tells Claude to save its progress](https://platform.claude.com/docs/en/agents-and-tools/tool-use/memory-tool#prompting-guidance) as it works. As the context nears the clearing threshold, the API also warns Claude to save important information before it’s cleared.

On Claude Opus 5.6 and Claude Sonnet 5.6, the API doesn’t send this warning, so test whether Claude saves what it needs in time. If Claude loses something it needs from a tool’s results, list that tool in the `exclude_tools` (java, php: `excludeTools`; csharp, go: `ExcludeTools`) [configuration option](https://platform.claude.com/docs/en/build-with-claude/context-editing#configuration-options-for-tool-result-clearing). Its results are then never cleared, but they keep taking up context.
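
As a minimal sketch, the request body below enables the memory tool and exempts one tool from clearing. The `read_spec` tool, its schema, and the user message are hypothetical placeholders for your own.

```python Python
import json

# Hypothetical custom tool whose results Claude needs throughout the task
read_spec_tool = {
    "name": "read_spec",
    "description": "Read the project specification.",
    "input_schema": {"type": "object", "properties": {}},
}

request_body = {
    "model": "claude-opus-5-6",
    "max_tokens": 4096,
    "messages": [{"role": "user", "content": "Update the files to match the spec."}],
    "tools": [{"type": "memory_20250818", "name": "memory"}, read_spec_tool],
    "context_management": {
        "edits": [
            {
                "type": "clear_tool_uses_20250919",
                # Tool uses and results for these tools are never cleared
                "exclude_tools": [read_spec_tool["name"]],
            }
        ]
    },
}

print(json.dumps(request_body, indent=2))
```

Send the body with the `context-management-2025-06-27` beta header. Keeping the list short limits how much context the excluded results hold.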

## Client-side compaction (SDK)

<Warning>
  **Anthropic recommends server-side compaction over SDK compaction.** [Server-side compaction](https://platform.claude.com/docs/en/build-with-claude/compaction) handles context management automatically with less integration complexity, better token usage calculation, and no client-side limitations. Use SDK compaction only if you specifically need client-side control over the summarization process.

  The `compaction_control` parameter is deprecated in the TypeScript and Ruby SDKs and will be removed in a future version. The TypeScript and Ruby SDKs emit a deprecation warning when it is enabled. The Python SDK removed it in v1.0. To use server-side compaction with a tool runner, pass the `compact_20260112` edit in the request’s `context_management` parameter.
</Warning>

<Note>
  Compaction is available in the [TypeScript and Ruby SDKs](https://platform.claude.com/docs/en/cli-sdks-libraries/overview) when using the [`tool_runner` method](https://platform.claude.com/docs/en/agents-and-tools/tool-use/tool-runner).
</Note>

Client-side compaction is an SDK feature that summarizes the conversation automatically when token usage exceeds a threshold. Unlike the server-side context editing strategies, which clear selected content, compaction instructs Claude to summarize the conversation history and then replaces the full history with that summary. This lets Claude continue long-running tasks that would otherwise exceed the [context window](https://platform.claude.com/docs/en/build-with-claude/context-windows).

### How compaction works

When compaction is enabled, the SDK monitors token usage after each model response:

1. **Threshold check:** The SDK calculates total tokens as `input_tokens + cache_creation_input_tokens + cache_read_input_tokens + output_tokens` (see [Prompt caching](https://platform.claude.com/docs/en/build-with-claude/prompt-caching) for the cache token fields).
2. **Summary generation:** When the total exceeds the threshold, the SDK injects a summary prompt as a user turn, and Claude generates a structured summary wrapped in `<summary></summary>` tags.
3. **Context replacement:** The SDK extracts the summary and replaces the entire message history with it.
4. **Continuation:** Claude resumes the task from the summary.
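
The steps above can be sketched as a single check that runs after each response. This illustrates the logic only and is not the SDK’s source: `maybe_compact`, `total_tokens`, the `summarize` callback, and the prompt text are hypothetical.

```python Python
import re
from typing import Callable

# Hypothetical prompt text, not the SDK's default summary prompt
SUMMARY_PROMPT = "Summarize the work so far inside <summary></summary> tags."

USAGE_FIELDS = (
    "input_tokens",
    "cache_creation_input_tokens",
    "cache_read_input_tokens",
    "output_tokens",
)


def total_tokens(usage: dict) -> int:
    """Step 1: add the four usage fields, treating missing or null values as 0."""
    return sum(usage.get(field) or 0 for field in USAGE_FIELDS)


def maybe_compact(
    messages: list[dict],
    usage: dict,
    summarize: Callable[[list[dict]], str],  # Stand-in for a model call
    threshold: int = 100_000,
) -> list[dict]:
    """Return the history to use for the next request (step 4)."""
    if total_tokens(usage) <= threshold:
        return messages

    # Step 2: request a summary as an extra user turn
    reply = summarize(messages + [{"role": "user", "content": SUMMARY_PROMPT}])
    match = re.search(r"<summary>(.*?)</summary>", reply, re.DOTALL)

    # Step 3: replace the entire history with the summary
    return [{"role": "assistant", "content": match.group(1).strip()}]


history = [{"role": "user", "content": "Analyze all files and write a report."}]
usage = {
    "input_tokens": 2_000,
    "cache_creation_input_tokens": 8_000,
    "cache_read_input_tokens": 90_000,
    "output_tokens": 1_500,
}

print(total_tokens(usage))  # 101500
compacted = maybe_compact(history, usage, lambda _: "<summary>Read 2 files.</summary>")
print(compacted)  # [{'role': 'assistant', 'content': 'Read 2 files.'}]
```

In this example `input_tokens` is only 2,000, yet the cache fields push the total past the threshold.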

### Using compaction

Add `compaction_control` to your `tool_runner` call (in TypeScript, `compactionControl` and `toolRunner`) to summarize the conversation automatically when token usage exceeds the threshold.

<Tabs>
  <Tab title="cURL">
    <Note>
      Compaction runs client-side in the SDK `tool_runner` helpers, so it has no direct HTTP equivalent. Use [server-side compaction](https://platform.claude.com/docs/en/build-with-claude/compaction) instead, which handles compaction on Anthropic’s servers.
    </Note>
  </Tab>

  <Tab title="CLI">
    <Note>
      The CLI does not include a `tool_runner` helper. Use [server-side compaction](https://platform.claude.com/docs/en/build-with-claude/compaction) instead, which handles compaction on Anthropic’s servers without SDK-side integration.
    </Note>
  </Tab>

  <Tab title="Python">
    <Note>
      In v1.0 and later, the Python SDK’s tool runner does not support client-side `compaction_control`. Use [server-side compaction at a token threshold](https://platform.claude.com/docs/en/build-with-claude/compaction-threshold) instead: it works with the tool runner by passing the `compact_20260112` edit in the request’s `context_management` parameter.
    </Note>
  </Tab>

  <Tab title="TypeScript">
    ```typescript TypeScript
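    import Anthropic from "@anthropic-ai/sdk";

    const client = new Anthropic();

    // Assumes `readFile` is a tool you have defined for the tool runner
    const runner = client.beta.messages.toolRunner({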
      model: "claude-opus-5-6",
      max_tokens: 1024,
      tools: [readFile],
      messages: [{ role: "user", content: "What's in config.json?" }],
      compactionControl: { enabled: true, contextTokenThreshold: 100000 }
    });

    for await (const message of runner) {
      console.log(`Tokens used: ${message.usage.input_tokens}`);
    }
    ```
  </Tab>

  <Tab title="C#">
    <Note>
      The C# SDK includes a tool runner, but it does not support client-side `compaction_control`. Use [server-side compaction at a token threshold](https://platform.claude.com/docs/en/build-with-claude/compaction-threshold) instead: it works with the tool runner by passing the `compact_20260112` edit in the request’s `context_management` parameter.
    </Note>
  </Tab>

  <Tab title="Go">
    <Note>
      The Go SDK includes a tool runner, but it does not support client-side `compaction_control`. Use [server-side compaction at a token threshold](https://platform.claude.com/docs/en/build-with-claude/compaction-threshold) instead: it works with the tool runner by passing the `compact_20260112` edit in the request’s `context_management` parameter.
    </Note>
  </Tab>

  <Tab title="Java">
    <Note>
      The Java SDK includes a tool runner, but it does not support client-side `compaction_control`. Use [server-side compaction at a token threshold](https://platform.claude.com/docs/en/build-with-claude/compaction-threshold) instead: it works with the tool runner by passing the `compact_20260112` edit in the request’s `context_management` parameter.
    </Note>
  </Tab>

  <Tab title="PHP">
    <Note>
      The PHP SDK includes a tool runner, but it does not support client-side `compaction_control`. Use [server-side compaction at a token threshold](https://platform.claude.com/docs/en/build-with-claude/compaction-threshold) instead: it works with the tool runner by passing the `compact_20260112` edit in the request’s `context_management` parameter.
    </Note>
  </Tab>

  <Tab title="Ruby">
    ```ruby Ruby
    require "anthropic"

    client = Anthropic::Client.new

    # Assumes `ReadFile` is a tool class you have defined for the tool runner
    runner = client.beta.messages.tool_runner(
      model: "claude-opus-5-6",
      max_tokens: 1024,
      tools: [ReadFile.new],
      messages: [{ role: "user", content: "What's in config.json?" }],
      compaction_control: { enabled: true, context_token_threshold: 100000 }
    )

    runner.each_message do |message|
      puts "Tokens used: #{message.usage.input_tokens}"
    end
    ```
  </Tab>

  <Tab title="Rust">
    <Note>
      The Rust SDK has no tool runner, so it does not support client-side `compaction_control`. Use [server-side compaction at a token threshold](https://platform.claude.com/docs/en/build-with-claude/compaction-threshold) instead.
    </Note>
  </Tab>
</Tabs>

#### What occurs during compaction

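As the conversation grows, messages accumulate in the history. This example is simplified and omits the assistant `tool_use` blocks that precede each `tool_result`: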

**Before compaction (approaching 100k tokens):**

```json
[
  { "role": "user", "content": "Analyze all files and write a report..." },
  { "role": "assistant", "content": "I'll help. Let me start by reading..." },
  {
    "role": "user",
    "content": [{ "type": "tool_result", "tool_use_id": "...", "content": "..." }]
  },
  { "role": "assistant", "content": "Based on file1.txt, I see..." },
  {
    "role": "user",
    "content": [{ "type": "tool_result", "tool_use_id": "...", "content": "..." }]
  },
  { "role": "assistant", "content": "After analyzing file2.txt..." }
  // ... 50 more exchanges like this ...
]
```

When token usage exceeds the threshold, the SDK injects a summary request, Claude generates a summary, and the SDK replaces the entire history with it:

**After compaction (back to \~2–3k tokens):**

```json
[
  {
    "role": "assistant",
    "content": "# Task Overview\nThe user requested analysis of directory files to produce a summary report...\n\n# Current State\nAnalyzed 52 files across 3 subdirectories. Key findings documented in report.md...\n\n# Important Discoveries\n- Configuration files use YAML format\n- Found 3 deprecated dependencies\n- Test coverage at 67%\n\n# Next Steps\n1. Analyze remaining files in /src/legacy\n2. Complete final report sections...\n\n# Context to Preserve\nUser prefers markdown format with executive summary first..."
  }
]
```

Claude continues working from this summary as if it were the original conversation history.

### Configuration options

| Parameter | Type | Required | Default | Description |
| ----- | ----- | ----- | ----- | ----- |
| `enabled` | boolean | Yes | - | Whether to enable automatic compaction |
| `context_token_threshold` | number | No | 100,000 | Token count at which compaction triggers |
| `model` | string | No | Same as main model | Model to use for generating summaries |
| `summary_prompt` | string | No | See [Default summary prompt](https://platform.claude.com/docs/en/build-with-claude/context-editing#default-summary-prompt) | Custom prompt for summary generation |

#### Choosing a token threshold

The threshold determines when compaction occurs. A lower threshold compacts more often and keeps each request smaller. A higher threshold retains more history between compactions but risks reaching the model’s context window limit.

<Tabs>
  <Tab title="cURL">
    <Note>
      Compaction runs client-side in the SDK `tool_runner` helpers, so it has no direct HTTP equivalent. Use [server-side compaction](https://platform.claude.com/docs/en/build-with-claude/compaction) instead, which handles compaction on Anthropic’s servers.
    </Note>
  </Tab>

  <Tab title="CLI">
    <Note>
      The CLI does not include a `tool_runner` helper. Use [server-side compaction](https://platform.claude.com/docs/en/build-with-claude/compaction) instead, which handles compaction on Anthropic’s servers without SDK-side integration.
    </Note>
  </Tab>

  <Tab title="Python">
    <Note>
      In v1.0 and later, the Python SDK’s tool runner does not support client-side `compaction_control`. Use [server-side compaction at a token threshold](https://platform.claude.com/docs/en/build-with-claude/compaction-threshold) instead: it works with the tool runner by passing the `compact_20260112` edit in the request’s `context_management` parameter.
    </Note>
  </Tab>

  <Tab title="TypeScript">
    ```typescript TypeScript
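    import Anthropic from "@anthropic-ai/sdk";

    const client = new Anthropic();

    // Assumes `readFile` is a tool you have defined for the tool runner
    const runner = client.beta.messages.toolRunner({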
      model: "claude-opus-5-6",
      max_tokens: 1024,
      tools: [readFile],
      messages: [{ role: "user", content: "What's in config.json?" }],
      // Lower values compact more often; raise to 150000 when the task needs more context
      compactionControl: { enabled: true, contextTokenThreshold: 50000 }
    });

    for await (const message of runner) {
      console.log(`Tokens used: ${message.usage.input_tokens}`);
    }
    ```
  </Tab>

  <Tab title="C#">
    <Note>
      The C# SDK includes a tool runner, but it does not support client-side `compaction_control`. Use [server-side compaction at a token threshold](https://platform.claude.com/docs/en/build-with-claude/compaction-threshold) instead: it works with the tool runner by passing the `compact_20260112` edit in the request’s `context_management` parameter.
    </Note>
  </Tab>

  <Tab title="Go">
    <Note>
      The Go SDK includes a tool runner, but it does not support client-side `compaction_control`. Use [server-side compaction at a token threshold](https://platform.claude.com/docs/en/build-with-claude/compaction-threshold) instead: it works with the tool runner by passing the `compact_20260112` edit in the request’s `context_management` parameter.
    </Note>
  </Tab>

  <Tab title="Java">
    <Note>
      The Java SDK includes a tool runner, but it does not support client-side `compaction_control`. Use [server-side compaction at a token threshold](https://platform.claude.com/docs/en/build-with-claude/compaction-threshold) instead: it works with the tool runner by passing the `compact_20260112` edit in the request’s `context_management` parameter.
    </Note>
  </Tab>

  <Tab title="PHP">
    <Note>
      The PHP SDK includes a tool runner, but it does not support client-side `compaction_control`. Use [server-side compaction at a token threshold](https://platform.claude.com/docs/en/build-with-claude/compaction-threshold) instead: it works with the tool runner by passing the `compact_20260112` edit in the request’s `context_management` parameter.
    </Note>
  </Tab>

  <Tab title="Ruby">
    ```ruby Ruby
    require "anthropic"

    client = Anthropic::Client.new

    # Assumes `ReadFile` is a tool class you have defined for the tool runner
    runner = client.beta.messages.tool_runner(
      model: "claude-opus-5-6",
      max_tokens: 1024,
      tools: [ReadFile.new],
      messages: [{ role: "user", content: "What's in config.json?" }],
      # Lower values compact more often; raise to 150000 when the task needs more context
      compaction_control: { enabled: true, context_token_threshold: 50000 }
    )

    runner.each_message do |message|
      puts "Tokens used: #{message.usage.input_tokens}"
    end
    ```
  </Tab>

  <Tab title="Rust">
    <Note>
      The Rust SDK has no tool runner, so it does not support client-side `compaction_control`. Use [server-side compaction at a token threshold](https://platform.claude.com/docs/en/build-with-claude/compaction-threshold) instead.
    </Note>
  </Tab>
</Tabs>
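
A rough simulation can make the threshold trade-off concrete. This sketch assumes every turn adds a fixed 5,000 tokens and every summary is 3,000 tokens; those numbers and the `simulate` helper are hypothetical, and real usage varies from turn to turn.

```python Python
def simulate(
    threshold: int,
    turns: int = 60,  # Assumed task length
    tokens_per_turn: int = 5_000,  # Assumed constant growth per turn
    summary_tokens: int = 3_000,  # Assumed summary size
) -> tuple[int, int]:
    """Hypothetical helper: return (number of compactions, peak context size)."""
    context = compactions = peak = 0
    for _ in range(turns):
        context += tokens_per_turn
        peak = max(peak, context)
        # The check runs after the response, so context can overshoot the threshold
        if context > threshold:
            compactions += 1
            context = summary_tokens
    return compactions, peak


for threshold in (50_000, 100_000, 150_000):
    print(threshold, simulate(threshold))
# 50000 (5, 55000)
# 100000 (2, 105000)
# 150000 (1, 155000)
```

The peak exceeds the threshold by up to one turn, so it is safer to leave room below the context window limit for a large tool result and for the summary itself.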

#### Using a different model for summaries

Set the `model` option to generate summaries with a faster or cheaper model than the main one:

<Tabs>
  <Tab title="cURL">
    <Note>
      Compaction runs client-side in the SDK `tool_runner` helpers, so it has no direct HTTP equivalent. Use [server-side compaction](https://platform.claude.com/docs/en/build-with-claude/compaction) instead, which handles compaction on Anthropic’s servers.
    </Note>
  </Tab>

  <Tab title="CLI">
    <Note>
      The CLI does not include a `tool_runner` helper. Use [server-side compaction](https://platform.claude.com/docs/en/build-with-claude/compaction) instead, which handles compaction on Anthropic’s servers without SDK-side integration.
    </Note>
  </Tab>

  <Tab title="Python">
    <Note>
      In v1.0 and later, the Python SDK’s tool runner does not support client-side `compaction_control`. Use [server-side compaction at a token threshold](https://platform.claude.com/docs/en/build-with-claude/compaction-threshold) instead: it works with the tool runner by passing the `compact_20260112` edit in the request’s `context_management` parameter.
    </Note>
  </Tab>

  <Tab title="TypeScript">
    ```typescript TypeScript
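    import Anthropic from "@anthropic-ai/sdk";

    // Assumes readFile is a tool you have already defined for the tool runner
    const client = new Anthropic();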

    const runner = client.beta.messages.toolRunner({
      model: "claude-opus-5-6",
      max_tokens: 1024,
      tools: [readFile],
      messages: [{ role: "user", content: "What's in config.json?" }],
      compactionControl: {
        enabled: true,
        contextTokenThreshold: 100000,
        model: "claude-haiku-4-5"
      }
    });

    for await (const message of runner) {
      console.log(`Tokens used: ${message.usage.input_tokens}`);
    }
    ```
  </Tab>

  <Tab title="C#">
    <Note>
      The C# SDK includes a tool runner, but it does not support client-side `compaction_control`. Use [server-side compaction at a token threshold](https://platform.claude.com/docs/en/build-with-claude/compaction-threshold) instead: it works with the tool runner by passing the `compact_20260112` edit in the request’s `context_management` parameter.
    </Note>
  </Tab>

  <Tab title="Go">
    <Note>
      The Go SDK includes a tool runner, but it does not support client-side `compaction_control`. Use [server-side compaction at a token threshold](https://platform.claude.com/docs/en/build-with-claude/compaction-threshold) instead: it works with the tool runner by passing the `compact_20260112` edit in the request’s `context_management` parameter.
    </Note>
  </Tab>

  <Tab title="Java">
    <Note>
      The Java SDK includes a tool runner, but it does not support client-side `compaction_control`. Use [server-side compaction at a token threshold](https://platform.claude.com/docs/en/build-with-claude/compaction-threshold) instead: it works with the tool runner by passing the `compact_20260112` edit in the request’s `context_management` parameter.
    </Note>
  </Tab>

  <Tab title="PHP">
    <Note>
      The PHP SDK includes a tool runner, but it does not support client-side `compaction_control`. Use [server-side compaction at a token threshold](https://platform.claude.com/docs/en/build-with-claude/compaction-threshold) instead: it works with the tool runner by passing the `compact_20260112` edit in the request’s `context_management` parameter.
    </Note>
  </Tab>

  <Tab title="Ruby">
    ```ruby Ruby
    require "anthropic"

    # Assumes ReadFile is a tool class you have already defined
    client = Anthropic::Client.new

    runner = client.beta.messages.tool_runner(
      model: "claude-opus-5-6",
      max_tokens: 1024,
      tools: [ReadFile.new],
      messages: [{ role: "user", content: "What's in config.json?" }],
      compaction_control: {
        enabled: true,
        context_token_threshold: 100000,
        model: "claude-haiku-4-5"
      }
    )

    runner.each_message do |message|
      puts "Tokens used: #{message.usage.input_tokens}"
    end
    ```
  </Tab>

  <Tab title="Rust">
    <Note>
      The Rust SDK has no tool runner, so it does not support client-side `compaction_control`. Use [server-side compaction at a token threshold](https://platform.claude.com/docs/en/build-with-claude/compaction-threshold) instead.
    </Note>
  </Tab>
</Tabs>
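
One way to picture the override is that it applies only to the summary request, while the main conversation keeps its own model. This is a minimal sketch rather than the SDK’s code: the types and the `buildSummaryRequest` helper are hypothetical. When no override is set, the summary uses the same model as the main conversation, which is the default.

```typescript
type Turn = { role: "user" | "assistant"; content: string };
type RunnerParams = { model: string; max_tokens: number; messages: Turn[] };
type CompactionOptions = { model?: string };

// Hypothetical helper: builds the one-off request that produces the summary.
function buildSummaryRequest(
  params: RunnerParams,
  options: CompactionOptions,
  summaryPrompt: string
): RunnerParams {
  return {
    // Default: fall back to the main model when no override is set.
    model: options.model ?? params.model,
    max_tokens: params.max_tokens,
    // The summary model reads the full conversation plus the summary prompt.
    messages: [...params.messages, { role: "user", content: summaryPrompt }]
  };
}

const mainParams: RunnerParams = {
  model: "claude-opus-5-6",
  max_tokens: 1024,
  messages: [
    { role: "user", content: "What's in config.json?" },
    { role: "assistant", content: "It defines the build settings." }
  ]
};

const summaryRequest = buildSummaryRequest(
  mainParams,
  { model: "claude-haiku-4-5" },
  "Summarize the conversation."
);

console.log(summaryRequest.model); // claude-haiku-4-5
console.log(mainParams.model); // claude-opus-5-6
```

Because the summary model reads the whole conversation, choose one whose context window can hold the history at your threshold.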

#### Custom summary prompts

For domain-specific needs, provide your own prompt through `summaryPrompt` (TypeScript) or `summary_prompt` (Ruby). Your prompt should instruct Claude to wrap its summary in `<summary></summary>` tags.

<Tabs>
  <Tab title="cURL">
    <Note>
      Compaction runs client-side in the SDK `tool_runner` helpers, so it has no direct HTTP equivalent. Use [server-side compaction](https://platform.claude.com/docs/en/build-with-claude/compaction) instead, which handles compaction on Anthropic’s servers.
    </Note>
  </Tab>

  <Tab title="CLI">
    <Note>
      The CLI does not include a `tool_runner` helper. Use [server-side compaction](https://platform.claude.com/docs/en/build-with-claude/compaction) instead, which handles compaction on Anthropic’s servers without SDK-side integration.
    </Note>
  </Tab>

  <Tab title="Python">
    <Note>
      In v1.0 and later, the Python SDK’s tool runner does not support client-side `compaction_control`. Use [server-side compaction at a token threshold](https://platform.claude.com/docs/en/build-with-claude/compaction-threshold) instead: it works with the tool runner by passing the `compact_20260112` edit in the request’s `context_management` parameter.
    </Note>
  </Tab>

  <Tab title="TypeScript">
    ```typescript TypeScript
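    import Anthropic from "@anthropic-ai/sdk";

    // Assumes readFile is a tool you have already defined for the tool runner
    const client = new Anthropic();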

    const runner = client.beta.messages.toolRunner({
      model: "claude-opus-5-6",
      max_tokens: 1024,
      tools: [readFile],
      messages: [{ role: "user", content: "What's in config.json?" }],
      compactionControl: {
        enabled: true,
        contextTokenThreshold: 100000,
        summaryPrompt: `Summarize the research conducted so far, including:
    - Sources consulted and key findings
    - Questions answered and remaining unknowns
    - Recommended next steps

    Wrap your summary in <summary></summary> tags.`
      }
    });

    for await (const message of runner) {
      console.log(`Tokens used: ${message.usage.input_tokens}`);
    }
    ```
  </Tab>

  <Tab title="C#">
    <Note>
      The C# SDK includes a tool runner, but it does not support client-side `compaction_control`. Use [server-side compaction at a token threshold](https://platform.claude.com/docs/en/build-with-claude/compaction-threshold) instead: it works with the tool runner by passing the `compact_20260112` edit in the request’s `context_management` parameter.
    </Note>
  </Tab>

  <Tab title="Go">
    <Note>
      The Go SDK includes a tool runner, but it does not support client-side `compaction_control`. Use [server-side compaction at a token threshold](https://platform.claude.com/docs/en/build-with-claude/compaction-threshold) instead: it works with the tool runner by passing the `compact_20260112` edit in the request’s `context_management` parameter.
    </Note>
  </Tab>

  <Tab title="Java">
    <Note>
      The Java SDK includes a tool runner, but it does not support client-side `compaction_control`. Use [server-side compaction at a token threshold](https://platform.claude.com/docs/en/build-with-claude/compaction-threshold) instead: it works with the tool runner by passing the `compact_20260112` edit in the request’s `context_management` parameter.
    </Note>
  </Tab>

  <Tab title="PHP">
    <Note>
      The PHP SDK includes a tool runner, but it does not support client-side `compaction_control`. Use [server-side compaction at a token threshold](https://platform.claude.com/docs/en/build-with-claude/compaction-threshold) instead: it works with the tool runner by passing the `compact_20260112` edit in the request’s `context_management` parameter.
    </Note>
  </Tab>

  <Tab title="Ruby">
    ```ruby Ruby
    require "anthropic"

    # Assumes ReadFile is a tool class you have already defined
    client = Anthropic::Client.new

    runner = client.beta.messages.tool_runner(
      model: "claude-opus-5-6",
      max_tokens: 1024,
      tools: [ReadFile.new],
      messages: [{ role: "user", content: "What's in config.json?" }],
      compaction_control: {
        enabled: true,
        context_token_threshold: 100000,
        summary_prompt: <<~PROMPT
          Summarize the research conducted so far, including:
          - Sources consulted and key findings
          - Questions answered and remaining unknowns
          - Recommended next steps

          Wrap your summary in <summary></summary> tags.
        PROMPT
      }
    )

    runner.each_message do |message|
      puts "Tokens used: #{message.usage.input_tokens}"
    end
    ```
  </Tab>

  <Tab title="Rust">
    <Note>
      The Rust SDK has no tool runner, so it does not support client-side `compaction_control`. Use [server-side compaction at a token threshold](https://platform.claude.com/docs/en/build-with-claude/compaction-threshold) instead.
    </Note>
  </Tab>
</Tabs>
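
If you maintain several custom prompts, a small helper can make sure each one ends with the tag instruction. The following is a minimal sketch; `buildSummaryPrompt` and `extractSummary` are hypothetical helpers for your own code, not SDK functions.

```typescript
// Hypothetical helper: lists the topics and always appends the tag instruction.
function buildSummaryPrompt(intro: string, topics: string[]): string {
  const bullets = topics.map((topic) => `- ${topic}`).join("\n");
  return `${intro}\n${bullets}\n\nWrap your summary in <summary></summary> tags.`;
}

// Hypothetical helper: returns the text inside the first <summary> pair, or null.
function extractSummary(text: string): string | null {
  const match = /<summary>([\s\S]*?)<\/summary>/.exec(text);
  return match ? match[1].trim() : null;
}

const researchPrompt = buildSummaryPrompt(
  "Summarize the research conducted so far, including:",
  ["Sources consulted and key findings", "Recommended next steps"]
);
console.log(researchPrompt);

console.log(extractSummary("<summary>\nRead config.json\n</summary>")); // Read config.json
console.log(extractSummary("No tags here")); // null
```

A `null` result is a useful signal while testing a prompt: it means the response did not follow the tag instruction.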

### Default summary prompt

The built-in summary prompt instructs Claude to write a structured continuation summary with five sections:

1. **Task Overview:** The user’s core request, success criteria, and constraints.
2. **Current State:** What has been completed, files modified, and artifacts produced.
3. **Important Discoveries:** Technical constraints, decisions made, errors resolved, and failed approaches.
4. **Next Steps:** Specific actions needed, blockers, and priority order.
5. **Context to Preserve:** User preferences, domain-specific details, and commitments made.

This structure helps Claude resume work from the summary alone, without losing important context or repeating mistakes.

<Accordion title="View full default prompt">
  ```text wrap
  You have been working on the task described above but have not yet completed it. Write a continuation summary that will allow you (or another instance of yourself) to resume work efficiently in a future context window where the conversation history will be replaced with this summary. Your summary should be structured, concise, and actionable. Include:

  1. Task Overview
  The user's core request and success criteria
  Any clarifications or constraints they specified

  2. Current State
  What has been completed so far
  Files created, modified, or analyzed (with paths if relevant)
  Key outputs or artifacts produced

  3. Important Discoveries
  Technical constraints or requirements uncovered
  Decisions made and their rationale
  Errors encountered and how they were resolved
  What approaches were tried that didn't work (and why)

  4. Next Steps
  Specific actions needed to complete the task
  Any blockers or open questions to resolve
  Priority order if multiple steps remain

  5. Context to Preserve
  User preferences or style requirements
  Domain-specific details that aren't obvious
  Any promises made to the user

  Be concise but complete—err on the side of including information that would prevent duplicate work or repeated mistakes. Write in a way that enables immediate resumption of the task.

  Wrap your summary in <summary></summary> tags.
  ```
</Accordion>
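
To spot-check summaries produced with the default prompt, you can look for the five section names. This is a rough sketch that assumes Claude reuses those names as headings, which the prompt does not guarantee; `missingSections` is a hypothetical helper.

```typescript
// Section names taken from the default summary prompt.
const SECTIONS = [
  "Task Overview",
  "Current State",
  "Important Discoveries",
  "Next Steps",
  "Context to Preserve"
];

// Hypothetical helper: case-insensitive check for each section name.
// Assumption: the summary repeats the section names verbatim.
function missingSections(summary: string): string[] {
  const lower = summary.toLowerCase();
  return SECTIONS.filter((section) => !lower.includes(section.toLowerCase()));
}

const sampleSummary = [
  "## Task Overview",
  "Report what config.json contains.",
  "## Current State",
  "The file has been read.",
  "## Next Steps",
  "Write the answer."
].join("\n");

console.log(missingSections(sampleSummary).join(", "));
// Important Discoveries, Context to Preserve
```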

### Limitations

#### Server-side tools

<Warning>
  Take extra care with client-side compaction when your requests use server-side tools such as [web search](https://platform.claude.com/docs/en/agents-and-tools/tool-use/web-search-tool) or [web fetch](https://platform.claude.com/docs/en/agents-and-tools/tool-use/web-fetch-tool).
</Warning>

When a request uses server-side tools, the SDK might miscalculate token usage and trigger compaction at the wrong time.

For example, after a web search operation, the API response might show:

```json Output
{
  "usage": {
    "input_tokens": 63000,
    "cache_creation_input_tokens": 0,
    "cache_read_input_tokens": 270000,
    "output_tokens": 1400
  }
}
```

The SDK calculates total usage as 63,000 + 0 + 270,000 + 1,400 = 334,400 tokens. However, the `cache_read_input_tokens` value includes accumulated reads from multiple internal API calls made by the server-side tool, not your actual conversation context. Your real context length might only be the 63,000 `input_tokens`, but the SDK calculates 334k and triggers compaction prematurely.
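
The following sketch reproduces that arithmetic and shows how it flips the decision. The `sumUsage` helper is hypothetical, the 100,000-token threshold is borrowed from the earlier examples, and the simple greater-than comparison is an assumption.

```typescript
type Usage = {
  input_tokens: number;
  cache_creation_input_tokens: number;
  cache_read_input_tokens: number;
  output_tokens: number;
};

// Hypothetical helper: adds all four usage fields, as in the calculation above.
function sumUsage(usage: Usage): number {
  return (
    usage.input_tokens +
    usage.cache_creation_input_tokens +
    usage.cache_read_input_tokens +
    usage.output_tokens
  );
}

const afterWebSearch: Usage = {
  input_tokens: 63000,
  cache_creation_input_tokens: 0,
  cache_read_input_tokens: 270000,
  output_tokens: 1400
};
const threshold = 100000; // Assumed threshold

console.log(sumUsage(afterWebSearch)); // 334400
console.log(sumUsage(afterWebSearch) > threshold); // true: compaction triggers
console.log(afterWebSearch.input_tokens > threshold); // false: it might not be needed
```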

**Workarounds:**

* Use the [token counting](https://platform.claude.com/docs/en/build-with-claude/token-counting) endpoint to measure the actual context length.
* Avoid client-side compaction in workflows that rely heavily on server-side tools.
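
The token counting workaround can be sketched as follows, assuming a runtime with a global `fetch` (such as Node.js 18 or later) and plain-text messages. The `buildCountRequest` and `exceedsThreshold` helpers are hypothetical; check the token counting page for the current request format.

```typescript
type Turn = { role: "user" | "assistant"; content: string };

// Hypothetical helper: builds a request to the token counting endpoint.
function buildCountRequest(apiKey: string, model: string, messages: Turn[]) {
  return {
    url: "https://api.anthropic.com/v1/messages/count_tokens",
    init: {
      method: "POST",
      headers: {
        "x-api-key": apiKey,
        "anthropic-version": "2026-10-21",
        "content-type": "application/json"
      },
      body: JSON.stringify({ model, messages })
    }
  };
}

// Hypothetical helper: compares the counted context length, rather than the
// summed usage fields, against your threshold.
async function exceedsThreshold(
  apiKey: string,
  model: string,
  messages: Turn[],
  threshold: number
): Promise<boolean> {
  const { url, init } = buildCountRequest(apiKey, model, messages);
  const res = await fetch(url, init);
  if (!res.ok) throw new Error(`Token counting failed: ${res.status}`);
  const data = (await res.json()) as { input_tokens: number };
  return data.input_tokens > threshold;
}
```

If your requests include a system prompt or tool definitions, send them in the counting request too, so the count matches what Claude receives.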

#### Tool use edge cases

If compaction triggers while a tool call is still awaiting its result, the SDK removes the tool use block from the message history before generating the summary. After resuming from the summary, Claude reissues the tool call if it still needs the result.
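
Removing the block matters because the Messages API expects each `tool_use` block to be followed by a matching `tool_result`. The following is a minimal sketch of the idea, not the SDK’s code: the simplified types and the `dropPendingToolUse` helper are hypothetical, and dropping an assistant turn that ends up empty is an assumption.

```typescript
type ContentBlock =
  | { type: "text"; text: string }
  | { type: "tool_use"; id: string; name: string; input: unknown }
  | { type: "tool_result"; tool_use_id: string; content: string };
type Turn = { role: "user" | "assistant"; content: ContentBlock[] };

// Hypothetical helper: strips unanswered tool calls from the final assistant turn.
function dropPendingToolUse(messages: Turn[]): Turn[] {
  const last = messages[messages.length - 1];
  // A tool call is pending only when the assistant spoke last.
  if (!last || last.role !== "assistant") return messages;

  const kept = last.content.filter((block) => block.type !== "tool_use");
  const earlier = messages.slice(0, -1);
  // Assumption: drop the turn entirely if it held nothing but tool calls.
  return kept.length > 0 ? [...earlier, { ...last, content: kept }] : earlier;
}

const conversation: Turn[] = [
  { role: "user", content: [{ type: "text", text: "What's in config.json?" }] },
  {
    role: "assistant",
    content: [
      { type: "text", text: "I'll read the file." },
      // Hypothetical tool name and ID
      { type: "tool_use", id: "toolu_example", name: "read_file", input: { path: "config.json" } }
    ]
  }
];

const cleaned = dropPendingToolUse(conversation);
console.log(cleaned[1].content.map((block) => block.type).join(", ")); // text
```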

### Monitoring compaction

Knowing when compaction triggers helps you tune thresholds and confirm that it behaves as expected.

<Tabs>
  <Tab title="cURL">
    <Note>
      Compaction runs client-side in the SDK `tool_runner` helpers, so it has no direct HTTP equivalent. Use [server-side compaction](https://platform.claude.com/docs/en/build-with-claude/compaction) instead, which handles compaction on Anthropic’s servers.
    </Note>
  </Tab>

  <Tab title="CLI">
    <Note>
      The CLI does not include a `tool_runner` helper. Use [server-side compaction](https://platform.claude.com/docs/en/build-with-claude/compaction) instead, which handles compaction on Anthropic’s servers without SDK-side integration.
    </Note>
  </Tab>

  <Tab title="Python">
    <Note>
      In v1.0 and later, the Python SDK’s tool runner does not support `compaction_control`. Use [server-side compaction](https://platform.claude.com/docs/en/build-with-claude/compaction) instead.
    </Note>
  </Tab>

  <Tab title="TypeScript">
    The TypeScript SDK’s `toolRunner` supports compaction but does not log events. Detect compaction by watching `runner.params.messages.length` shrink between turns:

    ```typescript TypeScript
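    // Assumes runner is a toolRunner created with compactionControl enabled.
    // The history normally grows each turn, so a drop in length signals compaction.
    let prevMsgCount = 0;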
    for await (const message of runner) {
      const currMsgCount = runner.params.messages.length;
      if (currMsgCount < prevMsgCount) {
        console.log(`Compaction occurred: ${prevMsgCount} -> ${currMsgCount} messages`);
        console.log(`Input tokens after compaction: ${message.usage.input_tokens}`);
      }
      prevMsgCount = currMsgCount;
    }
    ```
  </Tab>

  <Tab title="C#">
    <Note>
      The C# SDK’s tool runner does not support `compaction_control`. Use [server-side compaction](https://platform.claude.com/docs/en/build-with-claude/compaction) instead.
    </Note>
  </Tab>

  <Tab title="Go">
    <Note>
      The Go SDK’s tool runner does not support `compaction_control`. Use [server-side compaction](https://platform.claude.com/docs/en/build-with-claude/compaction) instead.
    </Note>
  </Tab>

  <Tab title="Java">
    <Note>
      The Java SDK’s tool runner does not support `compaction_control`. Use [server-side compaction](https://platform.claude.com/docs/en/build-with-claude/compaction) instead.
    </Note>
  </Tab>

  <Tab title="PHP">
    <Note>
      The PHP SDK’s tool runner does not support `compaction_control`. Use [server-side compaction](https://platform.claude.com/docs/en/build-with-claude/compaction) instead.
    </Note>
  </Tab>

  <Tab title="Ruby">
    The Ruby SDK supports an `on_compact:` callback that fires when compaction occurs. Add it to your `compaction_control` configuration:

    ```ruby Ruby
    require "anthropic"

    # Assumes ReadFile is a tool class you have already defined
    client = Anthropic::Client.new

    runner = client.beta.messages.tool_runner(
      model: "claude-opus-5-6",
      max_tokens: 1024,
      tools: [ReadFile.new],
      messages: [{ role: "user", content: "What's in config.json?" }],
      compaction_control: {
        enabled: true,
        context_token_threshold: 100000,
        on_compact: ->(tokens_before, tokens_after) do
          puts "Compaction occurred: #{tokens_before} -> #{tokens_after} tokens"
        end
      }
    )

    runner.each_message do |message|
      puts "Tokens: #{message.usage.input_tokens}"
    end
    ```
  </Tab>

  <Tab title="Rust">
    <Note>
      The Rust SDK has no tool runner, so it does not support `compaction_control`. Use [server-side compaction](https://platform.claude.com/docs/en/build-with-claude/compaction) instead.
    </Note>
  </Tab>
</Tabs>

### When to use compaction

**Good use cases:**

* Long-running agent tasks that process many files or data sources
* Research workflows that accumulate large amounts of information
* Multistep tasks with clear, measurable progress
* Tasks that produce artifacts (files, reports) that persist outside the conversation

**Less suitable use cases:**

* Tasks that require precise recall of early conversation details
* Workflows that rely heavily on server-side tools
* Tasks that need to maintain exact state across many variables

## Next steps

<CardGroup cols={2}>
  <Card title="Compaction" icon="arrows-clockwise" href="https://platform.claude.com/docs/en/build-with-claude/compaction">
    Manage long conversations with server-side compaction, the recommended strategy for most use cases.
  </Card>

  <Card title="Prompt caching" icon="database" href="https://platform.claude.com/docs/en/build-with-claude/prompt-caching">
    Reduce cost and latency by caching prompt prefixes, and learn how context editing interacts with the cache.
  </Card>
</CardGroup>

## Availability

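Context editing is in beta on every model and is eligible for zero data retention, subject to restrictions on [Covered Models](https://platform.claude.com/docs/en/manage-claude/api-and-data-retention#model-specific-data-retention-requirements).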

### API support

#### Claude API, [Amazon Bedrock](https://platform.claude.com/docs/en/build-with-claude/claude-in-amazon-bedrock), [Amazon Bedrock (bedrock-runtime)](https://platform.claude.com/docs/en/build-with-claude/claude-on-amazon-bedrock-legacy), [Claude Platform on AWS](https://platform.claude.com/docs/en/build-with-claude/claude-platform-on-aws), [Claude Models on Google Cloud (Anthropic managed)](https://platform.claude.com/docs/en/build-with-claude/claude-models-on-google-cloud/anthropic-managed), [Claude Models on Google Cloud (Google managed)](https://platform.claude.com/docs/en/build-with-claude/claude-models-on-google-cloud/google-managed), [Microsoft Foundry](https://platform.claude.com/docs/en/build-with-claude/claude-in-microsoft-foundry)

| API | Status | Models |
| ----- | ----- | ----- |
| [Messages API](https://platform.claude.com/docs/en/build-with-claude/working-with-messages) | Beta | [All models](https://platform.claude.com/docs/en/models/overview) |

### Required beta headers

[Beta headers overview](https://platform.claude.com/docs/en/api/beta-headers)

Beta headers allow you to access experimental features and new model capabilities before they become part of the standard API.

* `context-management-2025-06-27`
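
Over raw HTTP, the value goes in the `anthropic-beta` header. The following is a minimal sketch of such a request; the `buildMessagesRequest` helper is hypothetical, and `clear_tool_uses_20250919` is used here as the edit type.

```typescript
// Hypothetical helper: builds a Messages API request with context editing enabled.
function buildMessagesRequest(apiKey: string, betas: string[]) {
  return {
    url: "https://api.anthropic.com/v1/messages",
    init: {
      method: "POST",
      headers: {
        "x-api-key": apiKey,
        "anthropic-version": "2026-10-21",
        // Multiple beta names are sent as one comma-separated value.
        "anthropic-beta": betas.join(","),
        "content-type": "application/json"
      },
      body: JSON.stringify({
        model: "claude-opus-5-6",
        max_tokens: 1024,
        messages: [{ role: "user", content: "What's in config.json?" }],
        // Tool result clearing edit type
        context_management: { edits: [{ type: "clear_tool_uses_20250919" }] }
      })
    }
  };
}

const messagesRequest = buildMessagesRequest("YOUR_API_KEY", ["context-management-2025-06-27"]);
console.log(messagesRequest.init.headers["anthropic-beta"]); // context-management-2025-06-27
```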

### Data handling

[Data handling overview](https://platform.claude.com/docs/en/manage-claude/api-and-data-retention#feature-eligibility)

| Item | Zero data retention | HIPAA |
| ----- | ----- | ----- |
| Status | Eligible (restrictions apply to [Covered Models](https://platform.claude.com/docs/en/manage-claude/api-and-data-retention#model-specific-data-retention-requirements)) | Not eligible |
| Details | Context edits (tool use clearing and thinking clearing) are applied in real time. | — |

Applicable endpoints:

* `/v1/messages` with `context_management`