---
title: Context windows
url: https://platform.claude.com/docs/en/build-with-claude/context-windows
description: Understand how the context window works, how extended thinking and tool use count toward it, and how to manage context as conversations grow.
---

As a conversation grows, it eventually approaches the context window limit. For long-running conversations and agentic workflows, [server-side compaction](https://platform.claude.com/docs/en/build-with-claude/compaction) is the primary strategy for context management.

## How the context window works

The “context window” is all the text a language model can reference when generating a response, including the response itself. It is distinct from the large corpus of data the model was trained on and instead acts as the model’s “working memory.” A larger context window lets the model handle longer and more complex prompts, but more context isn’t automatically better. As token count grows, accuracy and recall degrade, a phenomenon known as *context rot*. This makes curating what’s in context just as important as how much space is available.

<Tip>
  For more on why long contexts degrade and how to engineer around it, see [Effective context engineering](https://www.anthropic.com/engineering/effective-context-engineering-for-ai-agents).
</Tip>

The following diagram illustrates the standard context window behavior for API requests<sup>1</sup>:

<Frame>
  ![Diagram of turns accumulating in the context window until the conversation approaches the token limit](https://platform.claude.com/docs/images/context-window.svg)

  * 0 tokens
  * The context window starts empty; each turn's blocks fill it from here down
  * Turns
    * Turn 1
      * Turn 1 input
        * User message
      * Turn 1 output
        * Text response
      * The input and output of turn 1 become part of the input of turn 2
    * Turn 2
      * Turn 2 input
        * User message
        * Text response
        * User message
      * Turn 2 output
        * Text response
      * The input and output of turn 2 become part of the input of turn 3
    * Turn 3
      * Turn 3 input
        * User message
        * Text response
        * User message
        * Text response
        * User message
      * Turn 3 output
        * Text response
  * Context window
  * 1M (or 200k) tokens
  * The context window limit cuts off the output of turn 3
</Frame>

*<sup>1</sup> Chat interfaces such as [claude.ai](https://claude.ai/) can also manage the context window on a rolling “first in, first out” basis.*

* **Progressive token accumulation:** As the conversation advances through turns, each user message and assistant response accumulates within the context window, and previous turns are preserved completely.

* **Context window capacity:** The context window ([up to 1M tokens, depending on the model](https://platform.claude.com/docs/en/build-with-claude/context-windows#context-window-sizes-by-model)) holds the conversation history plus the new output Claude generates.

* **Input-output flow:** Each turn consists of:

  * **Input phase:** Contains all previous conversation history plus the current user message
  * **Output phase:** Generates a text response that becomes part of the input for the next turn
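
This accumulation can be sketched with plain arithmetic. The following is a minimal model, not an API call: the `simulate_turns` helper and all token counts are hypothetical, and it ignores the system prompt and tool definitions for simplicity.

```python
def simulate_turns(turns: list[tuple[int, int]]) -> list[dict[str, int]]:
    """Hypothetical helper: report window usage for each (user, response) pair."""
    history = 0  # Tokens carried forward from all previous turns
    usage = []
    for user_tokens, response_tokens in turns:
        # Input phase: full history plus the current user message
        input_tokens = history + user_tokens
        # Output phase: the response occupies the same window
        total = input_tokens + response_tokens
        usage.append({"input": input_tokens, "output": response_tokens, "total": total})
        # This turn's input and output become part of the next turn's input
        history = total
    return usage


# Assumed token counts, for illustration only
usage = simulate_turns([(200, 800), (150, 600), (300, 900)])
print([turn["input"] for turn in usage])  # [200, 1150, 2050]
print([turn["total"] for turn in usage])  # [1000, 1750, 2950]
```

In this sketch, the third user message is only 300 tokens, but the input for that turn is 2,050 tokens because both earlier turns are carried forward in full.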

Everything in the request counts toward the context window: the system prompt, every message in `messages` (including tool results, images, and documents), and your tool definitions. The output Claude generates for the turn, including its extended thinking, counts too. Every response reports what the request consumed in its `usage` field. If you use [prompt caching](https://platform.claude.com/docs/en/build-with-claude/prompt-caching), the input count is split across `input_tokens`, `cache_read_input_tokens`, and `cache_creation_input_tokens`, and all three count toward the window. To estimate a request before you send it, use the [token counting API](https://platform.claude.com/docs/en/build-with-claude/token-counting).
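
As a minimal sketch, you can total those fields to see how much of the window a turn occupied. It assumes `usage` is available as a dictionary and reports generated tokens in an `output_tokens` field. The `context_tokens_used` helper and the sample numbers are hypothetical.

```python
def context_tokens_used(usage: dict) -> int:
    """Hypothetical helper: total window occupancy for one request and its response."""
    # All three input counts occupy the window. Treat missing or null
    # cache fields as zero, for requests that don't use prompt caching.
    input_total = (
        usage["input_tokens"]
        + (usage.get("cache_read_input_tokens") or 0)
        + (usage.get("cache_creation_input_tokens") or 0)
    )
    # Assumption: output_tokens covers everything generated, including thinking
    return input_total + usage["output_tokens"]


# Assumed values, for illustration only
sample_usage = {
    "input_tokens": 1_200,
    "cache_read_input_tokens": 48_000,
    "cache_creation_input_tokens": 2_000,
    "output_tokens": 900,
}
print(context_tokens_used(sample_usage))  # 52100
```

Reading `input_tokens` alone would suggest this request used only 1,200 input tokens, while the three input fields together add up to 51,200.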

## Context window sizes by model

Most Claude models have a 1M-token context window. To find your model’s context window and output limit, see the [All models](https://platform.claude.com/docs/en/models/overview#all-models) table.

Before you send a long request, consider its price and size:

* **Price:** Long-context requests are billed at [standard pricing](https://platform.claude.com/docs/en/about-claude/pricing#long-context-pricing), except on Claude Haiku 5.5, where prompts over 100,000 tokens cost more.
* **Size:** A single request can include up to 600 images or PDF pages (100 for models with a 200k-token context window). If you send many images or large documents, you might reach [request size limits](https://platform.claude.com/docs/en/api/overview#request-size-limits) before the token limit.
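
A simple pre-send check for the image and page limit might look like the following sketch. The helper names are hypothetical. It does not check the byte-based request size limits.

```python
def max_media_items(context_window: int) -> int:
    """Hypothetical helper: per-request limit on images or PDF pages."""
    # 100 for models with a 200k-token window, 600 otherwise
    return 100 if context_window == 200_000 else 600


def within_media_limit(item_count: int, context_window: int) -> bool:
    """Hypothetical helper: check the item count only, not the request size in bytes."""
    return item_count <= max_media_items(context_window)


print(within_media_limit(170, 1_000_000))  # True
print(within_media_limit(170, 200_000))  # False
```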

## The context window with thinking

With [thinking](https://platform.claude.com/docs/en/build-with-claude/thinking), all input and output tokens, including thinking tokens, count toward the context window limit. The exception is thinking from earlier turns, which some models drop from later requests.

Thinking tokens count against your `max_tokens` limit, are billed as output tokens, and count toward rate limits. With [adaptive thinking](https://platform.claude.com/docs/en/build-with-claude/thinking), Claude determines its thinking allocation dynamically, so thinking token usage varies from request to request.
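
Because thinking and the rest of the response share `max_tokens`, more thinking leaves less room for text. This small sketch shows the arithmetic. The `tokens_left_for_text` helper and the numbers are hypothetical.

```python
def tokens_left_for_text(max_tokens: int, thinking_tokens: int) -> int:
    """Hypothetical helper: output tokens left after thinking, never below zero."""
    return max(max_tokens - thinking_tokens, 0)


MAX_TOKENS = 16_000  # Assumed request setting

# The same limit leaves different room depending on how much Claude thinks
print(tokens_left_for_text(MAX_TOKENS, 2_000))  # 14000
print(tokens_left_for_text(MAX_TOKENS, 12_000))  # 4000
```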

Whether thinking blocks from previous assistant turns stay in the context window depends on the model.

The API keeps previous thinking blocks by default on these models, where those blocks count toward the context window like any other input tokens:

* Claude Opus 4.5 and later Opus models
* Claude Sonnet 4.6 and later Sonnet models
* Claude Haiku 5.5
* Claude Fable 5.2, Claude Fable 5.1, and Claude Fable 5
* Claude Mythos 5.2, Claude Mythos 5.1, Claude Mythos 5, and Claude Mythos Preview

On earlier Opus and Sonnet models and all Haiku models through Claude Haiku 4.5, the API automatically strips previous thinking blocks from the conversation history when you pass them back. This preserves token capacity for conversation content. For the per-model defaults, see [blocks kept by model](https://platform.claude.com/docs/en/build-with-claude/thinking/reference/context-and-caching#blocks-kept-by-model). To override the default in either direction, use [thinking block clearing](https://platform.claude.com/docs/en/build-with-claude/context-editing#thinking-block-clearing).

The following diagram shows how tokens are managed when thinking is enabled on a model that strips previous thinking blocks:

<Frame>
  ![Thinking on a model that strips previous thinking: each turn's thinking is generated but not carried into later turns' input](https://platform.claude.com/docs/images/context-window-thinking.svg)

  * 0 tokens
  * The context window starts empty; each turn's blocks fill it from here down
  * Turns
    * Turn 1
      * Turn 1 input
        * System
        * User message
      * Turn 1 output
        * Thinking
        * Text response
      * The input and the text response of turn 1 become part of the input of turn 2; the thinking block does not
    * Turn 2
      * Turn 2 input
        * System
        * User message
        * Text response
        * User message
      * Turn 2 output
        * Thinking
        * Text response
      * The input and the text response of turn 2 become part of the input of turn 3; the thinking block does not
    * Turn 3
      * Turn 3 input
        * System
        * User message
        * Text response
        * User message
        * Text response
        * User message
      * Turn 3 output
        * Thinking
        * Text response
  * Context window
  * 1M (or 200k) tokens
  * The context window limit cuts off the output of turn 3
</Frame>

* **Stripping thinking blocks:** On models that strip previous thinking, each turn’s thinking block (shown in dark gray) is generated during the output phase but is not carried forward as input to later turns. You do not need to remove these blocks yourself: if you pass them back, the Claude API strips them automatically.
* **Billing:** Thinking tokens are billed as output tokens once, when they are generated. On models that keep previous thinking blocks, the kept blocks are then part of later requests’ input and are billed as input tokens, like the rest of the conversation history.
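
The effect of keeping or stripping thinking can be sketched by totaling tokens over three turns. This is a simplified model: the `Turn` type, the `billed_tokens` helper, and all counts are hypothetical, and it ignores the system prompt, tool use, and prompt caching.

```python
from dataclasses import dataclass


@dataclass
class Turn:
    """Hypothetical per-turn token counts."""

    user: int
    thinking: int
    text: int


def billed_tokens(turns: list[Turn], keeps_thinking: bool) -> tuple[int, int]:
    """Hypothetical helper: return (total input tokens, total output tokens)."""
    history = input_total = output_total = 0
    for turn in turns:
        input_total += history + turn.user
        # Thinking is billed as output once, when it is generated
        output_total += turn.thinking + turn.text
        history += turn.user + turn.text
        if keeps_thinking:
            # Kept thinking becomes part of the input of every later request
            history += turn.thinking
    return input_total, output_total


# Assumed token counts, for illustration only
turns = [Turn(100, 1_000, 400), Turn(100, 2_000, 400), Turn(100, 500, 400)]
print(billed_tokens(turns, keeps_thinking=False))  # (1800, 4700)
print(billed_tokens(turns, keeps_thinking=True))  # (5800, 4700)
```

Output totals match in both cases. The extra 4,000 input tokens come from the first turn’s thinking appearing in two later requests and the second turn’s thinking appearing in one.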

<Note>
  You can read more about the context window and thinking in the [Thinking](https://platform.claude.com/docs/en/build-with-claude/thinking) guide.
</Note>

## The context window with thinking and tool use

The following diagram illustrates how tokens are managed when you combine thinking with tool use on a model that strips previous thinking blocks:

<Frame>
  ![Thinking with tools on a model that strips previous thinking: thinking stays with its tool result until the next user turn](https://platform.claude.com/docs/images/context-window-thinking-tools.svg)

  * 0 tokens
  * The context window starts empty; each turn's blocks fill it from here down
  * Turns
    * Turn 1
      * Turn 1 input
        * Tools
        * User message
      * Turn 1 output
        * Thinking
        * Text response
        * Tool use
      * The input and output of turn 1, including the thinking block, become part of the input of turn 2
    * Turn 2
      * Turn 2 input
        * Tools
        * User message
        * Thinking
        * Text response
        * Tool use
        * Tool result
      * Turn 2 output
        * Text response
      * The input and output of turn 2, without the thinking block, become part of the input of turn 3
    * Turn 3
      * Turn 3 input
        * Tools
        * User message
        * Text response
        * Tool use
        * Tool result
        * Text response
        * User message
      * Turn 3 output
        * Thinking
        * No text response due to truncation
  * Context window
  * 1M (or 200k) tokens
  * The context window limit cuts off the output of turn 3 during its thinking block
</Frame>

<Steps>
  <Step title="First turn architecture">
    * **Input components:** Tools configuration and user message
    * **Output components:** Thinking + text response + tool use request
    * **Token calculation:** All input and output components count toward the context window, and all output components are billed as output tokens.
  </Step>

  <Step title="Tool result handling (turn 2)">
    * **Input components:** Every block from the first turn, plus the `tool_result`. Return the thinking block along with its corresponding tool results.
    * **Output components:** After tool results have been passed back to Claude, Claude responds with only text (no additional thinking until the next `user` message, unless [interleaved thinking](https://platform.claude.com/docs/en/build-with-claude/thinking/interleaved) is enabled).
    * **Token calculation:** All input and output components count toward the context window, and all output components are billed as output tokens.
  </Step>

  <Step title="New user turn (turn 3)">
    * **Input components:** The input and output of the previous turn are carried forward, followed by the next `user` message. The thinking block from the completed tool use cycle no longer has to stay in context. On models that strip previous thinking blocks, the API drops it automatically when you pass it back. On models that keep previous thinking blocks, it stays unless you clear it with [thinking block clearing](https://platform.claude.com/docs/en/build-with-claude/context-editing#thinking-block-clearing).
    * **Output components:** Because there is a new `user` turn outside the tool use cycle, Claude generates a new thinking block and continues from there.
    * **Token calculation:** On models that strip previous thinking blocks, the previous thinking tokens no longer count toward the context window. All other previous blocks still count toward the context window, as does the thinking block in the current `assistant` turn.
  </Step>
</Steps>
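
The input size for these three turns can be sketched as follows. All token counts and the `turn_inputs` helper are hypothetical, and the sketch assumes interleaved thinking is off, so turn 2 produces text only.

```python
# Assumed token counts, for illustration only
TOOLS, USER_1 = 500, 100
THINKING_1, TEXT_1, TOOL_USE = 1_000, 200, 50
TOOL_RESULT, TEXT_2, USER_2 = 2_000, 300, 100


def turn_inputs(keeps_thinking: bool) -> tuple[int, int, int]:
    """Hypothetical helper: input tokens for turns 1, 2, and 3."""
    turn_1 = TOOLS + USER_1
    # Turn 2 includes the thinking block, which stays with its tool result
    turn_2 = turn_1 + THINKING_1 + TEXT_1 + TOOL_USE + TOOL_RESULT
    # Turn 3 adds turn 2's text and the new user message
    turn_3 = turn_2 + TEXT_2 + USER_2
    if not keeps_thinking:
        # The tool use cycle is over, so the earlier thinking no longer counts
        turn_3 -= THINKING_1
    return turn_1, turn_2, turn_3


print(turn_inputs(keeps_thinking=False))  # (600, 3850, 3250)
print(turn_inputs(keeps_thinking=True))  # (600, 3850, 4250)
```

Both kinds of model count the thinking block in turn 2. They differ only once a new `user` turn starts.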

* **Considerations for tool use with thinking:**

  * When you post tool results, include the entire unmodified thinking block that accompanies that tool request, including its signature.
  * The API uses cryptographic signatures to verify thinking block authenticity.
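
One way to keep the thinking block intact is to send the assistant’s content back as a whole instead of rebuilding it. The following is a minimal sketch that assumes content blocks are plain dictionaries in the Messages API shape (`tool_use` blocks with an `id`, `tool_result` blocks with a `tool_use_id`). The `append_tool_results` helper, the `get_weather` tool, and all sample values are hypothetical.

```python
def append_tool_results(
    messages: list[dict], assistant_content: list[dict], results: dict[str, str]
) -> list[dict]:
    """Hypothetical helper: build the messages list for the tool result turn."""
    tool_results = [
        {"type": "tool_result", "tool_use_id": block["id"], "content": results[block["id"]]}
        for block in assistant_content
        if block["type"] == "tool_use"
    ]
    return [
        *messages,
        # Pass every block back unchanged, including thinking and its signature
        {"role": "assistant", "content": assistant_content},
        {"role": "user", "content": tool_results},
    ]


# Placeholder response content; real signatures and IDs come from the API
assistant_content = [
    {"type": "thinking", "thinking": "I need the weather.", "signature": "placeholder"},
    {"type": "text", "text": "Let me check."},
    {"type": "tool_use", "id": "tool_1", "name": "get_weather", "input": {"city": "Paris"}},
]
history = [{"role": "user", "content": "What is the weather in Paris?"}]
next_messages = append_tool_results(history, assistant_content, {"tool_1": "18 C, cloudy"})
print([message["role"] for message in next_messages])  # ['user', 'assistant', 'user']
```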

<Note>
  [Interleaved thinking](https://platform.claude.com/docs/en/build-with-claude/thinking/interleaved) lets Claude think between tool calls, including after it receives tool results. It is automatic when a request uses adaptive thinking. With manual extended thinking, support depends on the model: see [Interleaving by model](https://platform.claude.com/docs/en/build-with-claude/extended-thinking/reference#interleaving-by-model).
</Note>

For more information about using tools with thinking, see [Thinking with tool use](https://platform.claude.com/docs/en/build-with-claude/thinking/reference/tool-use).

To reduce the context consumed by the tool definitions themselves, see [Manage tool context](https://platform.claude.com/docs/en/agents-and-tools/tool-use/manage-tool-context), or defer tool definitions with the [tool search tool](https://platform.claude.com/docs/en/agents-and-tools/tool-use/tool-search-tool).

## Context awareness

Only Claude Sonnet 4.5 and Claude Haiku 4.5 have **context awareness**: they track their remaining context window throughout a conversation. This lets them plan long-running tasks against the space that remains rather than guess how many tokens are left. Context awareness is automatic: there is nothing to enable, and you never send the tags shown in this section yourself. The API injects them.

No other model receives these tags. To give a model an explicit budget, use [task budgets](https://platform.claude.com/docs/en/build-with-claude/task-budgets) on a [model that supports them](https://platform.claude.com/docs/en/build-with-claude/task-budgets#feature-availability). Task budgets are in beta.

Claude Sonnet 4.5 is retired on [Anthropic-operated platforms](https://platform.claude.com/docs/en/about-claude/model-deprecations#overview). For its retirement date and recommended replacement, see [Model deprecations](https://platform.claude.com/docs/en/about-claude/model-deprecations#2026-09-30-claude-sonnet-4-5-model). [Partner-operated platforms](https://platform.claude.com/docs/en/about-claude/model-deprecations#overview) set their own retirement schedules.

### How it works

In the system prompt of every request, the API gives Claude its total context window:

```xml
<budget:token_budget>200000</budget:token_budget>
```

This token budget matches the context window available to your request: 200k tokens on both models.

After each tool call, the API gives Claude an update on its remaining capacity:

```xml
<system_warning>Token usage: 35000/200000; 165000 remaining</system_warning>
```

Image tokens are included in these budgets.
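
The remaining capacity is the budget minus the tokens used. If you want a similar figure in your own logs, a minimal sketch could compute it on the client. The `budget_summary` helper and its output format are hypothetical, the result is for your logs only, and your count might not match the API’s figure exactly.

```python
TOKEN_BUDGET = 200_000  # Context window on both context-aware models


def budget_summary(used: int, budget: int = TOKEN_BUDGET) -> str:
    """Hypothetical helper: format a log line. Do not send it to the model."""
    remaining = max(budget - used, 0)
    return f"{used}/{budget} used, {remaining} remaining"


print(budget_summary(35_000))  # 35000/200000 used, 165000 remaining
```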

<Tip>
  For agents that span multiple sessions, design your state artifacts so that context recovery is fast when a new session starts. The [memory tool’s multisession pattern](https://platform.claude.com/docs/en/agents-and-tools/tool-use/memory-tool#multisession-software-development-pattern) walks through a concrete approach. See also [Effective harnesses for long-running agents](https://www.anthropic.com/engineering/effective-harnesses-for-long-running-agents).
</Tip>

For prompting guidance on using context awareness, see [Prompting best practices](https://platform.claude.com/docs/en/build-with-claude/prompt-engineering/claude-prompting-best-practices#context-awareness-and-multiwindow-workflows).

## Manage context with compaction

If your conversations regularly approach context window limits, use [server-side compaction](https://platform.claude.com/docs/en/build-with-claude/compaction). Compaction automatically summarizes earlier parts of the conversation on the server, so the conversation can continue past the context window limit. It is available in beta for Claude 4.6 and later models and [Claude Mythos Preview](https://anthropic.com/glasswing).

For more specialized needs, [context editing](https://platform.claude.com/docs/en/build-with-claude/context-editing) offers additional strategies:

* **Tool result clearing:** Clear old tool results in agentic workflows
* **Thinking block clearing:** Manage thinking blocks from earlier turns
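
As a rough sketch, a request might combine both strategies in one configuration. The `context_management` parameter, the strategy type names, the field layout, and the ordering are assumptions here, and the thresholds are arbitrary. Check the context editing page for the current names and any required beta header.

```python
# Assumption: parameter name, strategy identifiers, and field layout.
# Verify them against the context editing documentation before use.
context_management = {
    "edits": [
        {
            # Assumed to be listed first when both strategies are combined
            "type": "clear_thinking_20251015",
            # Keep thinking from the two most recent assistant turns
            "keep": {"type": "thinking_turns", "value": 2},
        },
        {
            "type": "clear_tool_uses_20250919",
            # Start clearing once input passes this arbitrary threshold
            "trigger": {"type": "input_tokens", "value": 100_000},
            # Keep the five most recent tool uses
            "keep": {"type": "tool_uses", "value": 5},
        },
    ]
}

print([edit["type"] for edit in context_management["edits"]])
```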

Cached prompt prefixes still occupy the context window: [prompt caching](https://platform.claude.com/docs/en/build-with-claude/prompt-caching) changes what you pay for those tokens, not whether they count.

## Context window overflow behavior

If the input alone already exceeds the model’s context window, the API returns a 400 `invalid_request_error` (“prompt is too long”) on every model.

On Claude 4.5 and newer models, if the input fits but the sum of input tokens and `max_tokens` exceeds the context window size, the API still accepts the request. If generation then reaches the context window limit, it stops with `stop_reason: "model_context_window_exceeded"`. On earlier models, the API returns a [validation error](https://platform.claude.com/docs/en/api/errors) instead. To opt in to the `model_context_window_exceeded` behavior on those models, use the `model-context-window-exceeded-2025-08-26` beta header. See [Stop reasons and fallback](https://platform.claude.com/docs/en/build-with-claude/handling-stop-reasons) for details.
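
These overflow rules can be summarized as a small decision function. It is a sketch of the behavior described in this section, not API code: the `expected_outcome` helper, the `allows_overflow` flag, and the returned labels are hypothetical.

```python
def expected_outcome(
    input_tokens: int, max_tokens: int, context_window: int, allows_overflow: bool
) -> str:
    """Hypothetical helper: predict how the API treats a request.

    allows_overflow is True for Claude 4.5 and newer models, or for earlier
    models that send the model-context-window-exceeded-2025-08-26 beta header.
    """
    if input_tokens > context_window:
        # Every model rejects input that does not fit on its own
        return "prompt_too_long"
    if input_tokens + max_tokens > context_window:
        # Accepted requests might stop with model_context_window_exceeded
        return "accepted_may_hit_window" if allows_overflow else "validation_error"
    return "accepted"


# Assumed token counts, for illustration only
print(expected_outcome(210_000, 8_000, 200_000, True))  # prompt_too_long
print(expected_outcome(195_000, 8_000, 200_000, True))  # accepted_may_hit_window
print(expected_outcome(195_000, 8_000, 200_000, False))  # validation_error
print(expected_outcome(50_000, 8_000, 200_000, False))  # accepted
```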

To stay within context window limits, use the [token counting API](https://platform.claude.com/docs/en/build-with-claude/token-counting) to estimate token usage before sending messages to Claude.
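
For example, you could use the estimate to cap `max_tokens` so the response fits in the remaining space. This minimal sketch assumes the Python SDK exposes token counting as `client.messages.count_tokens(...)` and returns an object with an `input_tokens` attribute. The `fit_max_tokens` helper and its safety margin are hypothetical.

```python
from typing import Any


def fit_max_tokens(
    client: Any,
    request: dict,
    context_window: int,
    desired_max_tokens: int,
    margin: int = 1_000,  # Hypothetical buffer, because the count is an estimate
) -> int:
    """Hypothetical helper: choose a max_tokens value that fits the window.

    request holds the inputs to count (model, messages, and optionally
    system and tools) and does not include max_tokens.
    """
    # Assumption: SDK method name and the input_tokens attribute on its result
    estimate = client.messages.count_tokens(**request).input_tokens
    available = context_window - estimate - margin
    if available <= 0:
        raise ValueError("No room left for output; reduce or compact the context first.")
    return min(desired_max_tokens, available)
```

Pass in your API client and the same `model`, `messages`, `system`, and `tools` values you plan to send, then use the returned value as `max_tokens`.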

## Next steps

<CardGroup cols={2}>
  <Card title="Compaction" icon="stack" href="https://platform.claude.com/docs/en/build-with-claude/compaction">
    Server-side context compaction for managing long conversations that approach context window limits.
  </Card>

  <Card title="Context editing" icon="edit" href="https://platform.claude.com/docs/en/build-with-claude/context-editing">
    Use context editing to automatically manage conversation context as it grows.
  </Card>

  <Card title="All models table" icon="scales" href="https://platform.claude.com/docs/en/models/overview#all-models">
    See the All models table for a list of context window sizes and input/output token pricing by model.
  </Card>

  <Card title="Thinking" icon="settings" href="https://platform.claude.com/docs/en/build-with-claude/thinking">
    Give Claude enhanced reasoning for complex tasks and control how thinking content is returned.
  </Card>
</CardGroup>