---
title: Message threads
url: https://platform.claude.com/docs/en/build-with-claude/message-threads
description: Give long-running agents a faster time to first token, especially in long conversations, by sending only the new messages on each request.
featureMetadata:
  status: beta
  betaHeader: message-threads-2026-08-12
  zdr:
    eligibility: not-eligible
    note: A thread's contents (the conversation, system prompt, and tools) are held in memory, encrypted under a server-managed key, never written to durable storage, and deleted no more than 1 hour after the thread's last use. Using this feature does not affect your use of other ZDR eligible features.
  supportedModels:
    - claude-fable-5-2
    - claude-mythos-5-2
    - claude-fable-5-1
    - claude-mythos-5-1
    - claude-fable-5
    - claude-mythos-5
    - claude-mythos-preview
    - claude-opus-5-6
    - claude-opus-5-5
    - claude-opus-5
    - claude-sonnet-5-6
    - claude-sonnet-5-5
    - claude-sonnet-5
    - claude-haiku-5-5
    - claude-haiku-4-5-20251001
    - claude-opus-4-8
    - claude-opus-4-7
    - claude-opus-4-6
    - claude-sonnet-4-6
    - claude-opus-4-5-20251101
  supportedPlatforms:
    Claude API: beta
    Claude Platform on AWS: beta
    Claude Models on Google Cloud (Anthropic managed): beta
    Microsoft Foundry: beta
---

With a message thread, requests are smaller, and time to first token stays lower and steadier as the conversation grows. Threads help most in long agent loops. Without a thread, every turn uploads the whole conversation again, and the API validates and tokenizes all of it again. With a thread, most of that work covers only the new turn.

A message thread keeps a conversation on the server for a short time. You send the full conversation, your system prompt, and your tools once. On each later turn, you send only the new messages and the `id` of the previous response, and the API rebuilds the full conversation before it calls the model. To use a thread, add the [`thread`](https://platform.claude.com/docs/en/api/beta/messages/create#create.thread) parameter and a beta header to a Messages API request. The response is a standard Messages API message.

<Note>
  Message threads are different from [session threads](https://platform.claude.com/docs/en/managed-agents/session-threads) in Claude Managed Agents.
</Note>

## How message threads work

* **Create.** Send your first request as you do today, with the full conversation, `system`, and `tools`. Add `"thread": {"type": "create"}` to the request. The API stores the conversation, including Claude’s reply, under the response `id`.
* **Continue.** Send only the messages since the previous response and add `"thread": {"type": "continue", "previous_message_id": "<previous id>"}`. Leave `system` and `tools` out of the request. The thread keeps the values from the create request. Use each new response `id` for the next turn.
* **Replay.** If the API can no longer continue the thread, a continue request returns a 404 error with the code `thread_not_found`. Send the full conversation, including your new messages, in a new create request with `system` and `tools`. Then, continue from the new response `id`. For the causes and the full steps, see [Recover when a thread can’t be continued](https://platform.claude.com/docs/en/build-with-claude/message-threads#recover). The SDK thread helper does this replay for you (see [How the SDK helper behaves](https://platform.claude.com/docs/en/build-with-claude/message-threads#sdk-helper-handles)).

Your application stays the source of truth for the conversation. Keep your own copy of every message and build the [replay path](https://platform.claude.com/docs/en/build-with-claude/message-threads#recover) from the start. The response to a create or continue request doesn’t say whether the API stored that turn. You find out on the next continue request. The SDK thread helper keeps a copy of the conversation, but only in memory and only while the helper object exists. If the conversation has to outlive your process, save your own copy.
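
The following is a minimal sketch of how a local copy could produce create, continue, and replay request bodies. The `Conversation` class and the `msg_1` response are hypothetical, and the sketch leaves out `tools` and the HTTP call.

```python
from dataclasses import dataclass, field
from typing import Optional


@dataclass
class Conversation:
    """Hypothetical helper that holds the local copy and builds request bodies."""

    model: str
    system: str
    max_tokens: int = 1024
    messages: list = field(default_factory=list)  # your own copy of every message
    last_id: Optional[str] = None  # id of the latest response

    def create_body(self, new_messages: list) -> dict:
        # Create and replay share one shape: full history plus system.
        return {
            "model": self.model,
            "max_tokens": self.max_tokens,
            "system": self.system,
            "messages": self.messages + new_messages,
            "thread": {"type": "create"},
        }

    def continue_body(self, new_messages: list) -> dict:
        # Only the new messages, and no system.
        return {
            "model": self.model,
            "max_tokens": self.max_tokens,
            "messages": new_messages,
            "thread": {"type": "continue", "previous_message_id": self.last_id},
        }

    def record(self, new_messages: list, response: dict) -> None:
        # Save both sides of the turn so a later replay has the full history.
        self.messages.extend(new_messages)
        self.messages.append({"role": "assistant", "content": response["content"]})
        self.last_id = response["id"]


convo = Conversation(model="claude-opus-5-6", system="You are a support agent for Acme.")
turn_1 = [{"role": "user", "content": "Hi! I have a question about an order."}]
first_body = convo.create_body(turn_1)

# Hypothetical response to first_body, standing in for a real API call.
convo.record(turn_1, {"id": "msg_1", "content": [{"type": "text", "text": "Sure."}]})

turn_2 = [{"role": "user", "content": "How long does standard shipping usually take?"}]
print(len(convo.continue_body(turn_2)["messages"]))  # 1
print(len(convo.create_body(turn_2)["messages"]))  # 3
```

Because `record` runs only after a response arrives, a failed continue request leaves the copy unchanged, and `create_body` can replay the same new messages.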

### How long a thread lasts

A thread is best-effort and short-lived. Each time the API stores a response, it sets how long to keep the thread. You can’t set that time yourself.

* **Plan for 5 minutes.** Expect a thread to expire 5 minutes after the last response that the API stored.
* **Don’t rely on more.** The API might set a longer time. That time is at most 1 hour, and it might differ from one response to the next.
* **Be ready for less.** A thread might end within the 5 minutes.

You don’t need a timer. Send the continue request. If it returns `thread_not_found`, replay the conversation (see [Recover when a thread can’t be continued](https://platform.claude.com/docs/en/build-with-claude/message-threads#recover)).
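
One way to sketch this try-then-replay step is shown here. The `post` callable is an assumption: it sends a request body with the beta header and returns the HTTP status and the parsed JSON. The function and parameter names are hypothetical. The error code is read from `error.details.error_code`.

```python
from typing import Callable, Optional


def error_code(payload: dict) -> Optional[str]:
    # Return error.details.error_code, or None if any level is missing.
    details = payload.get("error", {}).get("details") or {}
    return details.get("error_code")


def send_turn(
    post: Callable,  # assumption: post(body) returns (status, parsed_json)
    shared: dict,  # fields sent on every request, such as model and max_tokens
    create_only: dict,  # system and tools
    history: list,  # your own copy of the earlier messages
    new_messages: list,
    previous_id: Optional[str],
) -> dict:
    if previous_id is not None:
        thread = {"type": "continue", "previous_message_id": previous_id}
        status, payload = post({**shared, "messages": new_messages, "thread": thread})
        if status == 200:
            return payload
        if status != 404 or error_code(payload) != "thread_not_found":
            raise RuntimeError(f"request failed with status {status}: {payload}")

    # First turn, or the thread can't be continued: send everything again.
    status, payload = post({
        **shared,
        **create_only,
        "messages": history + new_messages,
        "thread": {"type": "create"},
    })
    if status != 200:
        raise RuntimeError(f"request failed with status {status}: {payload}")
    return payload
```

The first turn and the replay use the same code path, so the replay logic runs on every conversation instead of only after an expiry.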

Whatever time the API sets, it deletes every thread no more than 1 hour after its last use. See [Data retention](https://platform.claude.com/docs/en/build-with-claude/message-threads#data-retention).

## Use a thread with the SDK

The SDK has a thread helper that builds each request for you. Create the helper with the same fields as a Messages request. Then send one turn at a time. The helper keeps the full conversation in memory.

This example has two turns. The helper creates a thread on the first turn and continues it on the second, and it adds the beta header for you. The top-level `cache_control` is optional. It asks for prompt caching on each turn (see [Prompt caching on a thread](https://platform.claude.com/docs/en/build-with-claude/message-threads#prompt-caching)). Without it, each later turn still sends only the new messages, but nothing is cached unless you add cache breakpoints yourself.

<CodeGroup exclude="shell">
  ```python Python
  import anthropic

  client = anthropic.Anthropic()

  # Create the helper. This call sends no request.
  thread = client.beta.messages.thread(
      model="claude-opus-5-6",
      max_tokens=1024,
      cache_control={"type": "ephemeral"},
      system="You are a support agent for Acme. Keep replies short.",
  )

  # Turn 1: the helper creates a thread and sends the full conversation
  thread.send({"role": "user", "content": "Hi! I have a question about an order."})

  # Turn 2: the helper continues the thread and sends only the new message
  second = thread.send(
      {"role": "user", "content": "How long does standard shipping usually take?"}
  )

  for block in second.content:
      if block.type == "text":
          print(block.text)
  ```

  ```typescript TypeScript
  import Anthropic from "@anthropic-ai/sdk";

  const client = new Anthropic();

  // Create the helper. This call sends no request.
  const thread = client.beta.messages.thread({
    model: "claude-opus-5-6",
    max_tokens: 1024,
    cache_control: { type: "ephemeral" },
    system: "You are a support agent for Acme. Keep replies short."
  });

  // Turn 1: the helper creates a thread and sends the full conversation
  await thread.send({ role: "user", content: "Hi! I have a question about an order." });

  // Turn 2: the helper continues the thread and sends only the new message
  const second = await thread.send({
    role: "user",
    content: "How long does standard shipping usually take?"
  });

  for (const block of second.content) {
    if (block.type === "text") {
      console.log(block.text);
    }
  }
  ```

  ```csharp C#
  using Anthropic.Helpers.Beta;

  AnthropicClient client = new();

  // Create the helper. This call sends no request.
  var thread = client.Beta.Messages.Thread(
      new ThreadCreateParams
      {
          Model = Messages::Model.ClaudeOpus5_6,
          MaxTokens = 1024,
          Messages = [],
          CacheControl = new(),
          System = "You are a support agent for Acme. Keep replies short.",
      }
  );

  // Turn 1: the helper creates a thread and sends the full conversation
  await thread.Send(
      new BetaUserMessageParam { Content = "Hi! I have a question about an order." }
  );

  // Turn 2: the helper continues the thread and sends only the new message
  var second = await thread.Send(
      new BetaUserMessageParam { Content = "How long does standard shipping usually take?" }
  );

  foreach (var block in second.Content)
  {
      if (block.TryPickText(out var textBlock))
      {
          Console.WriteLine(textBlock.Text);
      }
  }
  ```

  ```go Go
  client := anthropic.NewClient()
  ctx := context.Background()

  // Create the helper. This call sends no request.
  thread := client.Beta.Messages.NewThread(anthropic.BetaMessageThreadCreateParams{
  	Model:        anthropic.ModelClaudeOpus5_6,
  	MaxTokens:    1024,
  	CacheControl: anthropic.NewBetaCacheControlEphemeralParam(),
  	System: []anthropic.BetaTextBlockParam{
  		{Text: "You are a support agent for Acme. Keep replies short."},
  	},
  })

  // Turn 1: the helper creates a thread and sends the full conversation
  _, err := thread.Send(ctx, anthropic.BetaMessageThreadSendParams{
  	Messages: []anthropic.BetaMessageParam{
  		anthropic.NewBetaUserMessage(anthropic.NewBetaTextBlock("Hi! I have a question about an order.")),
  	},
  })
  if err != nil {
  	panic(err)
  }

  // Turn 2: the helper continues the thread and sends only the new message
  second, err := thread.Send(ctx, anthropic.BetaMessageThreadSendParams{
  	Messages: []anthropic.BetaMessageParam{
  		anthropic.NewBetaUserMessage(anthropic.NewBetaTextBlock("How long does standard shipping usually take?")),
  	},
  })
  if err != nil {
  	panic(err)
  }

  for _, block := range second.Content {
  	if textBlock, ok := block.AsAny().(anthropic.BetaTextBlock); ok {
  		fmt.Println(textBlock.Text)
  	}
  }
  ```

  ```java Java
  var client = AnthropicOkHttpClient.fromEnv();

  // Create the helper. This call sends no request.
  var thread = client.beta().messages().thread(
      ThreadCreateParams.builder()
          .model(Model.CLAUDE_OPUS_5_6)
          .maxTokens(1024)
          .cacheControl(BetaCacheControlEphemeral.builder().build())
          .system("You are a support agent for Acme. Keep replies short.")
          .build()
  );

  // Turn 1: the helper creates a thread and sends the full conversation
  thread.send("Hi! I have a question about an order.");

  // Turn 2: the helper continues the thread and sends only the new message
  var second = thread.send("How long does standard shipping usually take?");

  second.content().stream()
      .flatMap(block -> block.text().stream())
      .forEach(textBlock -> IO.println(textBlock.text()));
  ```

  ```php PHP
  $client = new Client();

  // Create the helper. This call sends no request.
  $thread = $client->beta->messages->thread(
      maxTokens: 1024,
      model: Model::CLAUDE_OPUS_5_6,
      cacheControl: new BetaCacheControlEphemeral(),
      system: 'You are a support agent for Acme. Keep replies short.',
  );

  // Turn 1: the helper creates a thread and sends the full conversation
  $thread->send(['role' => 'user', 'content' => 'Hi! I have a question about an order.']);

  // Turn 2: the helper continues the thread and sends only the new message
  $second = $thread->send(['role' => 'user', 'content' => 'How long does standard shipping usually take?']);

  foreach ($second->content as $block) {
      if ($block instanceof \Anthropic\Beta\Messages\BetaTextBlock) {
          echo $block->text, PHP_EOL;
      }
  }
  ```

  ```ruby Ruby
  require "anthropic"

  client = Anthropic::Client.new

  # Create the helper. This call sends no request.
  thread = client.beta.messages.thread(
    model: Anthropic::Model::CLAUDE_OPUS_5_6,
    max_tokens: 1024,
    cache_control: {type: "ephemeral"},
    system_: "You are a support agent for Acme. Keep replies short."
  )

  # Turn 1: the helper creates a thread and sends the full conversation
  thread.send_message({role: "user", content: "Hi! I have a question about an order."})

  # Turn 2: the helper continues the thread and sends only the new message
  second = thread.send_message({role: "user", content: "How long does standard shipping usually take?"})

  second.content.each do |block|
    puts block.text if block.type == :text
  end
  ```

  <CodeGroupItem language="Rust">
    The Rust SDK doesn’t have a thread helper. [Send the `thread` field yourself](https://platform.claude.com/docs/en/build-with-claude/message-threads#send-the-thread-field-yourself) instead.
  </CodeGroupItem>
</CodeGroup>

## Send the `thread` field yourself

If you don’t use the SDK thread helper, add the `thread` field to each request yourself. This works with cURL, with the CLI, or with an ordinary SDK request.

Send the `message-threads-2026-08-12` beta header on every request of a thread.

This example creates a thread on the first turn and continues it on the second. The top-level `cache_control` asks for prompt caching on each turn. Nothing is cached until the full conversation, together with `system` and `tools`, reaches the [minimum cacheable length](https://platform.claude.com/docs/en/build-with-claude/prompt-caching#cache-limitations).

<CodeGroup>
  ```bash cURL
  # Turn 1: send the full conversation and create a thread
  first=$(curl -sS --fail-with-body https://api.anthropic.com/v1/messages \
    -H "x-api-key: $ANTHROPIC_API_KEY" \
    -H "anthropic-version: 2026-10-21" \
    -H "anthropic-beta: message-threads-2026-08-12" \
    -H "content-type: application/json" \
    -d '{
      "model": "claude-opus-5-6",
      "max_tokens": 1024,
      "cache_control": {"type": "ephemeral"},
      "system": "You are a support agent for Acme. Keep replies short.",
      "messages": [{"role": "user", "content": "Hi! I have a question about an order."}],
      "thread": {"type": "create"}
    }')

  # Read the id of the turn 1 response (assumes jq is installed)
  message_id=$(jq -r '.id' <<<"$first")

  # Turn 2: send only the new message and the id of the turn 1 response.
  # Leave out system and tools: the thread keeps them.
  curl -sS --fail-with-body https://api.anthropic.com/v1/messages \
    -H "x-api-key: $ANTHROPIC_API_KEY" \
    -H "anthropic-version: 2026-10-21" \
    -H "anthropic-beta: message-threads-2026-08-12" \
    -H "content-type: application/json" \
    -d '{
      "model": "claude-opus-5-6",
      "max_tokens": 1024,
      "cache_control": {"type": "ephemeral"},
      "messages": [{"role": "user", "content": "How long does standard shipping usually take?"}],
      "thread": {"type": "continue", "previous_message_id": "'"$message_id"'"}
    }'
  ```

  ```bash CLI
  # Turn 1: send the full conversation and create a thread
  ant beta:messages create --beta message-threads-2026-08-12 <<'YAML'
  model: claude-opus-5-6
  max_tokens: 1024
  cache_control:
    type: ephemeral
  system: "You are a support agent for Acme. Keep replies short."
  messages:
    - role: user
      content: "Hi! I have a question about an order."
  thread:
    type: create
  YAML

  # Turn 2: send only the new message. Set message_id to the id of the turn 1 response.
  # Leave out system and tools: the thread keeps them.
  ant beta:messages create --beta message-threads-2026-08-12 <<YAML
  model: claude-opus-5-6
  max_tokens: 1024
  cache_control:
    type: ephemeral
  messages:
    - role: user
      content: "How long does standard shipping usually take?"
  thread:
    type: continue
    previous_message_id: $message_id
  YAML
  ```

  ```python Python
  import anthropic

  client = anthropic.Anthropic()

  # Turn 1: send the full conversation and create a thread
  first = client.beta.messages.create(
      model="claude-opus-5-6",
      max_tokens=1024,
      cache_control={"type": "ephemeral"},
      system="You are a support agent for Acme. Keep replies short.",
      messages=[{"role": "user", "content": "Hi! I have a question about an order."}],
      thread={"type": "create"},
      betas=["message-threads-2026-08-12"],
  )

  # Turn 2: send only the new message and the id of the turn 1 response.
  # Leave out system and tools: the thread keeps them.
  second = client.beta.messages.create(
      model="claude-opus-5-6",
      max_tokens=1024,
      cache_control={"type": "ephemeral"},
      messages=[
          {"role": "user", "content": "How long does standard shipping usually take?"}
      ],
      thread={"type": "continue", "previous_message_id": first.id},
      betas=["message-threads-2026-08-12"],
  )

  for block in second.content:
      if block.type == "text":
          print(block.text)
  ```

  ```typescript TypeScript
  import Anthropic from "@anthropic-ai/sdk";

  const client = new Anthropic();

  // Turn 1: send the full conversation and create a thread
  const first = await client.beta.messages.create({
    model: "claude-opus-5-6",
    max_tokens: 1024,
    cache_control: { type: "ephemeral" },
    system: "You are a support agent for Acme. Keep replies short.",
    messages: [{ role: "user", content: "Hi! I have a question about an order." }],
    thread: { type: "create" },
    betas: ["message-threads-2026-08-12"]
  });

  // Turn 2: send only the new message and the id of the turn 1 response.
  // Leave out system and tools: the thread keeps them.
  const second = await client.beta.messages.create({
    model: "claude-opus-5-6",
    max_tokens: 1024,
    cache_control: { type: "ephemeral" },
    messages: [{ role: "user", content: "How long does standard shipping usually take?" }],
    thread: { type: "continue", previous_message_id: first.id },
    betas: ["message-threads-2026-08-12"]
  });

  for (const block of second.content) {
    if (block.type === "text") {
      console.log(block.text);
    }
  }
  ```

  ```csharp C#
  AnthropicClient client = new();

  // Turn 1: send the full conversation and create a thread
  var first = await client.Beta.Messages.Create(
      new()
      {
          Model = Messages::Model.ClaudeOpus5_6,
          MaxTokens = 1024,
          CacheControl = new(),
          System = "You are a support agent for Acme. Keep replies short.",
          Messages =
          [
              new BetaUserMessageParam { Content = "Hi! I have a question about an order." },
          ],
          Thread = new BetaThreadCreateParams(),
          Betas = [AnthropicBeta.MessageThreads2026_08_12],
      }
  );

  // Turn 2: send only the new message and the id of the turn 1 response.
  // Leave out System and Tools: the thread keeps them.
  var second = await client.Beta.Messages.Create(
      new()
      {
          Model = Messages::Model.ClaudeOpus5_6,
          MaxTokens = 1024,
          CacheControl = new(),
          Messages =
          [
              new BetaUserMessageParam { Content = "How long does standard shipping usually take?" },
          ],
          Thread = new BetaThreadContinueParams(first.ID),
          Betas = [AnthropicBeta.MessageThreads2026_08_12],
      }
  );

  foreach (var block in second.Content)
  {
      if (block.TryPickText(out var textBlock))
      {
          Console.WriteLine(textBlock.Text);
      }
  }
  ```

  ```go Go
  client := anthropic.NewClient()
  ctx := context.Background()

  // Turn 1: send the full conversation and create a thread
  threadCreate := anthropic.NewBetaThreadCreateParams()
  first, err := client.Beta.Messages.New(ctx, anthropic.BetaMessageNewParams{
  	Model:        anthropic.ModelClaudeOpus5_6,
  	MaxTokens:    1024,
  	CacheControl: anthropic.NewBetaCacheControlEphemeralParam(),
  	System: []anthropic.BetaTextBlockParam{
  		{Text: "You are a support agent for Acme. Keep replies short."},
  	},
  	Messages: []anthropic.BetaMessageParam{
  		anthropic.NewBetaUserMessage(anthropic.NewBetaTextBlock("Hi! I have a question about an order.")),
  	},
  	Thread: anthropic.BetaMessageThreadParamUnion{OfCreate: &threadCreate},
  	Betas:  []anthropic.AnthropicBeta{anthropic.AnthropicBetaMessageThreads2026_08_12},
  })
  if err != nil {
  	panic(err)
  }

  // Turn 2: send only the new message and the id of the turn 1 response.
  // Leave out System and Tools: the thread keeps them.
  second, err := client.Beta.Messages.New(ctx, anthropic.BetaMessageNewParams{
  	Model:        anthropic.ModelClaudeOpus5_6,
  	MaxTokens:    1024,
  	CacheControl: anthropic.NewBetaCacheControlEphemeralParam(),
  	Messages: []anthropic.BetaMessageParam{
  		anthropic.NewBetaUserMessage(anthropic.NewBetaTextBlock("How long does standard shipping usually take?")),
  	},
  	Thread: anthropic.BetaMessageThreadParamOfContinue(first.ID),
  	Betas:  []anthropic.AnthropicBeta{anthropic.AnthropicBetaMessageThreads2026_08_12},
  })
  if err != nil {
  	panic(err)
  }

  for _, block := range second.Content {
  	if textBlock, ok := block.AsAny().(anthropic.BetaTextBlock); ok {
  		fmt.Println(textBlock.Text)
  	}
  }
  ```

  ```java Java
  var client = AnthropicOkHttpClient.fromEnv();

  // Turn 1: send the full conversation and create a thread
  var first = client.beta().messages().create(
      MessageCreateParams.builder()
          .model(Model.CLAUDE_OPUS_5_6)
          .maxTokens(1024)
          .cacheControl(BetaCacheControlEphemeral.builder().build())
          .system("You are a support agent for Acme. Keep replies short.")
          .addUserMessage("Hi! I have a question about an order.")
          .thread(BetaThreadCreateParams.builder().build())
          .addBeta(AnthropicBeta.MESSAGE_THREADS_2026_08_12)
          .build()
  );

  // Turn 2: send only the new message and the id of the turn 1 response.
  // Leave out system and tools: the thread keeps them.
  var second = client.beta().messages().create(
      MessageCreateParams.builder()
          .model(Model.CLAUDE_OPUS_5_6)
          .maxTokens(1024)
          .cacheControl(BetaCacheControlEphemeral.builder().build())
          .addUserMessage("How long does standard shipping usually take?")
          .continueThread(first.id())
          .addBeta(AnthropicBeta.MESSAGE_THREADS_2026_08_12)
          .build()
  );

  second.content().stream()
      .flatMap(block -> block.text().stream())
      .forEach(textBlock -> IO.println(textBlock.text()));
  ```

  ```php PHP
  $client = new Client();

  // Turn 1: send the full conversation and create a thread
  $first = $client->beta->messages->create(
      model: Model::CLAUDE_OPUS_5_6,
      maxTokens: 1024,
      cacheControl: new BetaCacheControlEphemeral(),
      system: 'You are a support agent for Acme. Keep replies short.',
      messages: [
          ['role' => 'user', 'content' => 'Hi! I have a question about an order.'],
      ],
      thread: BetaThreadCreateParams::with(),
      betas: ['message-threads-2026-08-12'],
  );

  // Turn 2: send only the new message and the id of the turn 1 response.
  // Leave out system and tools: the thread keeps them.
  $second = $client->beta->messages->create(
      model: Model::CLAUDE_OPUS_5_6,
      maxTokens: 1024,
      cacheControl: new BetaCacheControlEphemeral(),
      messages: [
          ['role' => 'user', 'content' => 'How long does standard shipping usually take?'],
      ],
      thread: BetaThreadContinueParams::with(previousMessageID: $first->id),
      betas: ['message-threads-2026-08-12'],
  );

  foreach ($second->content as $block) {
      if ($block instanceof \Anthropic\Beta\Messages\BetaTextBlock) {
          echo $block->text, PHP_EOL;
      }
  }
  ```

  ```ruby Ruby
  require "anthropic"

  client = Anthropic::Client.new

  # Turn 1: send the full conversation and create a thread
  first = client.beta.messages.create(
    model: Anthropic::Model::CLAUDE_OPUS_5_6,
    max_tokens: 1024,
    cache_control: {type: "ephemeral"},
    system_: "You are a support agent for Acme. Keep replies short.",
    messages: [{role: "user", content: "Hi! I have a question about an order."}],
    thread: {type: "create"},
    betas: ["message-threads-2026-08-12"]
  )

  # Turn 2: send only the new message and the id of the turn 1 response.
  # Leave out system_ and tools: the thread keeps them.
  second = client.beta.messages.create(
    model: Anthropic::Model::CLAUDE_OPUS_5_6,
    max_tokens: 1024,
    cache_control: {type: "ephemeral"},
    messages: [{role: "user", content: "How long does standard shipping usually take?"}],
    thread: {type: "continue", previous_message_id: first.id},
    betas: ["message-threads-2026-08-12"]
  )

  second.content.each do |block|
    puts block.text if block.type == :text
  end
  ```

  ```rust Rust
  let client = Client::from_env()?;

  // Turn 1: send the full conversation and create a thread
  let greeting = BetaMessageParam::user("Hi! I have a question about an order.");
  let params = MessageCreateParams::builder()
      .model(Model::ClaudeOpus5_6)
      .max_tokens(1024)
      .messages([greeting])
      .cache_control(BetaCacheControl::ephemeral())
      .system("You are a support agent for Acme. Keep replies short.")
      .thread(BetaMessageThreadParam::create())
      .add_beta(AnthropicBeta::MessageThreads2026_08_12)
      .build();
  let first = client.beta().messages().create(params).await?;

  // Turn 2: send only the new message and the id of the turn 1 response.
  // Leave out system and tools: the thread keeps them.
  let question = BetaMessageParam::user("How long does standard shipping usually take?");
  let params = MessageCreateParams::builder()
      .model(Model::ClaudeOpus5_6)
      .max_tokens(1024)
      .messages([question])
      .cache_control(BetaCacheControl::ephemeral())
      .thread(BetaMessageThreadParam::continue_from(first.id))
      .add_beta(AnthropicBeta::MessageThreads2026_08_12)
      .build();
  let second = client.beta().messages().create(params).await?;
  println!("{}", second.text());
  ```
</CodeGroup>

## What to send on each request

Request fields fall into three groups. A field’s group determines when you send it and whether it can change:

| Group | Fields | Rule |
| ----- | ----- | ----- |
| Create-only | `system`, `tools` | Send them on the create request only, with any `cache_control` breakpoints on them. Sending either one on a continue request, even as `null`, returns a 400 error. |
| Fixed | `model`, `tool_choice`, `thinking`, `mcp_servers` (apart from each server’s authorization token), `context_management`, `output_config`, the `skills` in `container`, the top-level `cache_control`, and the set of betas in the `anthropic-beta` header | Send them on every request of the thread, with the same values as on the create request. A different value returns a 400 error with the code `thread_fingerprint_mismatch`, and the error message names the fields that differ. |
| Free | `max_tokens`, `stop_sequences`, `stream`, `metadata`, `service_tier`, and other fields not named on this page | These can change from turn to turn. |
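
The rules in this table can be checked locally before you send a continue request, as in the following sketch. The function names are hypothetical. The sketch assumes that the MCP token is stored under the `authorization_token` key and that plain equality approximates the comparison the API makes, so treat the API’s error message as the final word.

```python
CREATE_ONLY = ("system", "tools")
SIMPLE_FIXED = (
    "model", "tool_choice", "thinking",
    "context_management", "output_config", "cache_control",
)


def fixed_view(body: dict, betas: list) -> dict:
    # Collect the values that must match the create request.
    view = {name: body.get(name) for name in SIMPLE_FIXED}
    # Assumption: the token key is authorization_token. It can change, so skip it.
    view["mcp_servers"] = [
        {key: value for key, value in server.items() if key != "authorization_token"}
        for server in body.get("mcp_servers") or []
    ]
    container = body.get("container")
    view["container.skills"] = container.get("skills") if isinstance(container, dict) else None
    view["betas"] = frozenset(betas)  # compared as a set, so order is ignored
    return view


def continue_problems(create: dict, create_betas: list, body: dict, betas: list) -> list:
    # A create-only field is a problem whenever its key is present, even as None.
    problems = [name for name in CREATE_ONLY if name in body]
    expected, actual = fixed_view(create, create_betas), fixed_view(body, betas)
    problems += [name for name in expected if expected[name] != actual[name]]
    return problems


betas = ["message-threads-2026-08-12"]
create = {"model": "claude-opus-5-6", "max_tokens": 1024, "system": "Be brief."}
follow_up = {"model": "claude-sonnet-5-6", "max_tokens": 2048, "system": None}
print(continue_problems(create, betas, follow_up, betas))  # ['system', 'model']
```

The new `max_tokens` value isn’t reported because it is a free field.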

The API does not store MCP server URLs, MCP authorization tokens, or the container `id`. Send `mcp_servers` and `container` on every request that uses them. An MCP authorization token can change between requests.

The SDK thread helper leaves `system` and `tools` out of continue requests for you and sends the fixed fields again on every turn.

If you use [server-side fallback](https://platform.claude.com/docs/en/build-with-claude/refusals-and-fallback/server-side-fallback), send the `fallbacks` field on every request of a thread or on none. See [Use fallbacks with a thread](https://platform.claude.com/docs/en/build-with-claude/message-threads#fallbacks).

### Send only the new messages

On a continue request, send only the new messages. They usually start with a `user` message, which holds your next user turn or the `tool_result` blocks that answer a `tool_use` in the previous response.

The API doesn’t check your messages against the ones it already has. A message you send again can appear twice in the conversation, or the request can return an error. For example, a continue request that starts with the previous response returns an error.
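
As a rough sketch, a tool turn could be built like this: the continue request carries only the `tool_result` blocks and doesn’t repeat the response that asked for them. The `get_order_status` tool, the IDs, and the function names are hypothetical.

```python
def tool_result_messages(response: dict, handlers: dict) -> list:
    # Run each requested tool and answer it with a matching tool_result block.
    results = [
        {
            "type": "tool_result",
            "tool_use_id": block["id"],
            "content": handlers[block["name"]](**block["input"]),
        }
        for block in response["content"]
        if block["type"] == "tool_use"
    ]
    return [{"role": "user", "content": results}]


def get_order_status(order_id: str) -> str:
    # Hypothetical tool implementation.
    return f"Order {order_id} has shipped."


# Hypothetical previous response that ends in a tool call.
previous = {
    "id": "msg_1",
    "content": [
        {"type": "text", "text": "Let me check."},
        {
            "type": "tool_use",
            "id": "toolu_1",
            "name": "get_order_status",
            "input": {"order_id": "A100"},
        },
    ],
}

# The thread already holds the previous response, so it isn't sent again.
body = {
    "model": "claude-opus-5-6",
    "max_tokens": 1024,
    "messages": tool_result_messages(previous, {"get_order_status": get_order_status}),
    "thread": {"type": "continue", "previous_message_id": previous["id"]},
}
```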

A thread is append-only, and each response `id` can be continued once. Always continue from the latest response `id` of the thread. To edit or branch an earlier message, start a new thread with a create request. To replace earlier turns with a summary, see [Compact a conversation](https://platform.claude.com/docs/en/build-with-claude/message-threads#compaction).
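
A minimal sketch of an edit, assuming you want to replace an earlier `user` message and drop everything after it. The `branch_body` function and its parameters are hypothetical.

```python
def branch_body(shared: dict, create_only: dict, history: list, index: int, text: str) -> dict:
    # Hypothetical helper: start a new thread from an edited user message.
    if history[index]["role"] != "user":
        raise ValueError("only user messages can be edited with this helper")
    # Keep the messages before the edit and drop the ones after it.
    messages = history[:index] + [{"role": "user", "content": text}]
    return {**shared, **create_only, "messages": messages, "thread": {"type": "create"}}


history = [
    {"role": "user", "content": "Hi! I have a question about an order."},
    {"role": "assistant", "content": "Sure, what would you like to know?"},
    {"role": "user", "content": "How long does standard shipping usually take?"},
    {"role": "assistant", "content": "It depends on the destination."},
]
branch = branch_body(
    {"model": "claude-opus-5-6", "max_tokens": 1024},
    {"system": "You are a support agent for Acme. Keep replies short."},
    history,
    index=2,
    text="How long does express shipping usually take?",
)
```

The slice builds a new list, so `history` stays unchanged and still matches the original thread.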

If a response stops with [`stop_reason: "pause_turn"`](https://platform.claude.com/docs/en/build-with-claude/handling-stop-reasons#pause-turn), resume it with a continue request from that response’s `id` and an empty `messages` list (`"messages": []`). If that request returns a 404 error, replay the full conversation, including the paused response, in a new create request. Don’t send a new `user` message while the turn is paused: the API rejects it. With the SDK thread helper, call `send()` (`Send()` in Go and C#, `send_message()` in Ruby) with no messages. The helper sends this request and replays on a 404 error.
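
Without the helper, one resume step might look like this sketch. It assumes that the request doesn’t enable Resumable Messages and that `post` sends a request body and returns the HTTP status and the parsed JSON. The function and parameter names are hypothetical.

```python
from typing import Callable


def resume_paused(
    post: Callable,  # assumption: post(body) returns (status, parsed_json)
    shared: dict,  # fields sent on every request, such as model and max_tokens
    create_only: dict,  # system and tools
    history: list,  # messages before the paused response
    paused: dict,  # the response with stop_reason "pause_turn"
) -> dict:
    # Resume with an empty messages list and no new user message.
    thread = {"type": "continue", "previous_message_id": paused["id"]}
    status, payload = post({**shared, "messages": [], "thread": thread})

    if status == 404:
        # Replay the full conversation, ending with the paused response.
        replay = history + [{"role": "assistant", "content": paused["content"]}]
        status, payload = post({
            **shared,
            **create_only,
            "messages": replay,
            "thread": {"type": "create"},
        })

    if status != 200:
        raise RuntimeError(f"request failed with status {status}: {payload}")
    return payload
```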

If the request enables Resumable Messages (beta), different steps apply after a `max_tokens`, `server_timeout`, or `pause_turn` stop. Follow the [Message threads](https://platform.claude.com/docs/en/build-with-claude/resumption-special-cases#message-threads) section of Resumable Messages with other features.

### Change a create-only or fixed field

To change a create-only or fixed field, start a new thread: send the full conversation in a create request with the new values.

If you [change `system` or `tools`](https://platform.claude.com/docs/en/build-with-claude/preserved-thinking/prefix-checks#what-counts-as-an-edit) on a [model with preserved thinking](https://platform.claude.com/docs/en/build-with-claude/preserved-thinking/prefix-checks#outcomes), the conversation’s existing `thinking` and `redacted_thinking` blocks become invalid. Sending them can return a [“bound to a different conversation” 400 error](https://platform.claude.com/docs/en/api/errors#thinking-block-conversation-mismatch), so leave them out of the create request and any later replay. The model then answers without that earlier reasoning.
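
The following sketch removes those blocks from your copy before you start the new thread. The `without_thinking` function is hypothetical, and dropping a message that has no blocks left is an assumption made for this example.

```python
THINKING_TYPES = {"thinking", "redacted_thinking"}


def without_thinking(messages: list) -> list:
    # Return a new list of messages without thinking or redacted_thinking blocks.
    cleaned = []
    for message in messages:
        content = message["content"]
        if isinstance(content, list):
            content = [block for block in content if block["type"] not in THINKING_TYPES]
            if not content:
                continue  # assumption: drop a message that has no blocks left
        cleaned.append({**message, "content": content})
    return cleaned


history = [
    {"role": "user", "content": "How long does standard shipping usually take?"},
    {
        "role": "assistant",
        "content": [
            {"type": "thinking", "thinking": "placeholder", "signature": "placeholder"},
            {"type": "text", "text": "It depends on the destination."},
        ],
    },
]

# Overwrite the local copy once, at the point where system or tools change.
history = without_thinking(history)
```

Cleaning the saved copy once, rather than on every replay, removes only the blocks from before the change and keeps the ones the new thread produces.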

## Prompt caching on a thread

A thread does not cache your prompt for you. [Prompt caching](https://platform.claude.com/docs/en/build-with-claude/prompt-caching) works as it does without a thread: you choose where the cache breakpoints go.

To cache each turn, send a top-level `cache_control` on every request of the thread, as in the earlier examples. The API applies it to the last cacheable block of each request’s `messages`. Each turn then reads the earlier conversation from the cache and writes the new turn to it. The top-level `cache_control` is a fixed field: send the same value on every request.

You can also place `cache_control` breakpoints on blocks yourself:

* Breakpoints that you send on the create request keep working on every later turn if they are on `tools`, on `system`, or on a message block before the last one. A breakpoint on the last block of a request’s `messages` writes the cache on that request. To cache each new turn, send a breakpoint on every request. A request without a breakpoint might still read part of the conversation from the cache.
* You can’t move or remove a breakpoint after you send it, because a continue request can’t send an earlier message again.
* A request with `thread` can carry at most 4 `cache_control` breakpoints. The top-level `cache_control` counts as one. Breakpoints on the `system` and `tools` of the create request count again on every continue request. Breakpoints on earlier stored messages do not count. A request over the limit returns a 400 error with the code `thread_unsupported_request`.
* If you place breakpoints on message blocks yourself, remove them from earlier messages and keep one on the last block when you replay the conversation in a new create request. The request then stays within the limit of 4.
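
The counting and replay rules above can be sketched as follows. The function names are hypothetical. The sketch assumes that breakpoints sit on top-level blocks (not on blocks nested inside other blocks) and that the last block of the conversation can be cached.

```python
import copy


def marked(blocks) -> int:
    # Count blocks with a breakpoint. A plain string has none.
    if not isinstance(blocks, list):
        return 0
    return sum(1 for block in blocks if "cache_control" in block)


def breakpoint_count(body: dict, create: dict) -> int:
    # For the create request itself, pass the same dict as both arguments.
    total = 1 if "cache_control" in body else 0
    total += marked(create.get("system")) + marked(create.get("tools"))
    # Only the messages in this request count, not the stored ones.
    total += sum(marked(message["content"]) for message in body["messages"])
    return total


def prepare_replay(messages: list) -> list:
    # Copy the history, clear its breakpoints, and mark only the last block.
    result = copy.deepcopy(messages)
    for message in result:
        if isinstance(message["content"], list):
            for block in message["content"]:
                block.pop("cache_control", None)
    last = result[-1]
    if isinstance(last["content"], str):
        last["content"] = [{"type": "text", "text": last["content"]}]
    # Assumption: the last block can be cached.
    last["content"][-1]["cache_control"] = {"type": "ephemeral"}
    return result


def text(value: str) -> dict:
    return {"type": "text", "text": value, "cache_control": {"type": "ephemeral"}}


# Four turns that each added a breakpoint, plus one breakpoint on system.
history = [{"role": "user", "content": [text(f"turn {n}")]} for n in range(4)]
replay = {"system": [text("Be brief.")], "messages": history}
print(breakpoint_count(replay, replay))  # 5, over the limit

replay["messages"] = prepare_replay(history)
print(breakpoint_count(replay, replay))  # 2
```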

## Streaming

Threads work with [streaming](https://platform.claude.com/docs/en/build-with-claude/streaming). The response `id` arrives in the `message_start` event, but continue from it only after you receive the `message_stop` event. A continue request sent earlier can return a 404 error.
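
A small sketch of this rule, assuming the stream events are already parsed into dictionaries. The `completed_message_id` function and the `msg_1` ID are hypothetical.

```python
from typing import Iterable, Optional


def completed_message_id(events: Iterable[dict]) -> Optional[str]:
    # Hold the id from message_start until message_stop arrives.
    message_id = None
    for event in events:
        if event["type"] == "message_start":
            message_id = event["message"]["id"]
        elif event["type"] == "message_stop":
            return message_id
    return None  # the stream ended early, so don't continue from this id


start = {"type": "message_start", "message": {"id": "msg_1"}}
print(completed_message_id([start, {"type": "message_stop"}]))  # msg_1
print(completed_message_id([start]))  # None
```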

If the stream of a continue request drops before `message_stop`, send the same continue request again. If that request returns a `thread_already_continued` or `thread_continue_in_flight` error, replay the full conversation in a new create request.

The API can reject the retry because your connection might have dropped while the server was still generating the response, or after the server saved it. In either case, replaying your exact copy of the conversation is safe.
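
The retry-then-replay steps could be sketched like this. The `stream` callable and both exception classes are hypothetical: `stream` is assumed to read a response through `message_stop`, raise `StreamDropped` if the stream ends early, and raise `ThreadError` with the API’s error code. Retrying only once is a choice made for this example.

```python
from typing import Callable


class StreamDropped(Exception):
    """Hypothetical: the stream ended before message_stop."""


class ThreadError(Exception):
    """Hypothetical: the API returned an error with this code."""

    def __init__(self, code: str):
        super().__init__(code)
        self.code = code


# thread_not_found is included because it also calls for a replay.
REPLAY_CODES = {"thread_already_continued", "thread_continue_in_flight", "thread_not_found"}


def stream_turn(stream: Callable, continue_body: dict, replay_body: dict) -> dict:
    try:
        try:
            return stream(continue_body)
        except StreamDropped:
            # Send the same continue request once more. A second drop propagates.
            return stream(continue_body)
    except ThreadError as error:
        if error.code not in REPLAY_CODES:
            raise
        # Send the full conversation in a new create request.
        return stream(replay_body)
```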

The SDK thread helper doesn’t retry the continue request after a dropped stream. See [How the SDK helper behaves](https://platform.claude.com/docs/en/build-with-claude/message-threads#sdk-helper-handles).

## Recover when a thread can’t be continued

A continue request returns a 404 error with `error.details.error_code` set to `thread_not_found` when the API can’t continue the thread. The response does not say why. The causes include the following:

* The thread expired.
* The API served the previous turn but did not store it. For example, the API does not store a response that ends in a tool call cut off by `max_tokens`.
* A fallback model wrote the previous response. See [Use fallbacks with a thread](https://platform.claude.com/docs/en/build-with-claude/message-threads#fallbacks).
* The previous response is still generating.
* The request comes from a different organization or workspace.
* The request comes from a different user or service account from the one that created the thread. A thread created with a [workspace key (legacy)](https://platform.claude.com/docs/en/manage-claude/api-keys#key-types) stays with that key, so use the same key for the whole thread.
* The request adds, changes, or leaves out a `passthrough` user profile ID compared with the create request. If that was a mistake, correct the ID and retry, because a replay [can lose earlier thinking blocks](https://platform.claude.com/docs/en/manage-claude/user-profiles/attribute-requests#if-the-id-changes-during-a-conversation).
* The new messages add something that the stored conversation can’t take. For example, the first image in a conversation that had none can return this error. With [async tools](https://platform.claude.com/docs/en/agents-and-tools/tool-use/async-tools), a `tool_result` block with `status: "running"` or a later `tool_result` block for such a call can also return it. [Async tools on a message thread](https://platform.claude.com/docs/en/agents-and-tools/tool-use/async-tools-with-other-features#async-tools-on-a-message-thread) lists the cases.
* The previous response contains a `compaction` block, or the new messages contain one that has a summary. See [Message threads in Compaction at a token threshold](https://platform.claude.com/docs/en/build-with-claude/compaction-threshold#message-threads).

To recover, follow these steps:

1. If earlier messages in your own copy of the conversation carry `cache_control` breakpoints, remove them (see [Prompt caching on a thread](https://platform.claude.com/docs/en/build-with-claude/message-threads#prompt-caching)).
2. Send the full conversation from your copy in a new create request with `system` and `tools`. Leave out a response that stopped with `schema_enforcement_failed`.
3. Continue from the new response `id`.
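
Steps 1 and 2 can be sketched as a function that builds the replay request. It assumes that you kept the original create request as a dictionary, that `history` is your own copy of the earlier messages, and that `history` already leaves out any response that stopped with `schema_enforcement_failed`. The function names are hypothetical.

```python
import copy


def strip_breakpoints(message):
    """Hypothetical helper: return a copy without `cache_control` breakpoints."""
    message = copy.deepcopy(message)
    # Assumption: only top-level content blocks carry breakpoints.
    if isinstance(message["content"], list):
        for block in message["content"]:
            block.pop("cache_control", None)
    return message


def build_replay(create_request, history, new_messages):
    """Hypothetical helper: build a new create request from your own copy."""
    # Reusing the first create request keeps `thread`, `system`, and `tools`.
    request = copy.deepcopy(create_request)
    earlier = [strip_breakpoints(message) for message in history]
    # The new messages keep their breakpoints so that this request is cached.
    request["messages"] = earlier + copy.deepcopy(new_messages)
    return request
```

The function works on copies, so your stored conversation stays unchanged if the replay fails.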

The SDK thread helper sends this create request automatically, one time, and leaves out the `cache_control` breakpoints of earlier turns. The request can include a response that stopped with `schema_enforcement_failed`, so read [After output that doesn’t match](https://platform.claude.com/docs/en/build-with-claude/message-threads#after-output-that-does-not-match) first.

If a fallback model wrote the previous response, see [Use fallbacks with a thread](https://platform.claude.com/docs/en/build-with-claude/message-threads#fallbacks).

With async tools, the new messages might have a `tool_result` block with `status: "running"` or a later block for such a call. If so, send them with the conversation in step 2, because a create request accepts every result that a request without `thread` accepts. Such a block in a later continue request can return the error again, even right after a replay. That doesn’t always mean that the API couldn’t store the conversation: [Async tools on a message thread](https://platform.claude.com/docs/en/agents-and-tools/tool-use/async-tools-with-other-features#async-tools-on-a-message-thread) lists the cases.

Some of these causes depend on who sends the request. To rule them out, use the same workspace and the same API key, user, or service account for every request of a thread. Send the same `passthrough` user profile ID on all of those requests or on none. On Claude Platform on AWS, sign every request of a thread with credentials for the IAM role or IAM user that created the thread.

A request for a model that does not exist also returns a 404 error, so check `error.details.error_code` before you replay.

If a continue request still returns a 404 error right after you replay, the API might be unable to store that conversation (for example, a very large one). Send it without `thread`. The SDK thread helper does this when you create it with `unsupported_request_behavior` (typescript, java, php: `unsupportedRequestBehavior`; go, csharp: `UnsupportedRequestBehavior`) set to `continue_unthreaded` (ruby: `:continue_unthreaded`; java: `CONTINUE_UNTHREADED`; csharp: `ContinueUnthreaded`; go: `BetaMessageThreadUnsupportedRequestBehaviorContinueUnthreaded`). Otherwise, the helper replays on every turn.
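
If you don’t use the helper, the same decision might look like the following sketch. The function name, the `just_replayed` flag, and the returned labels are assumptions for illustration. The sketch also ignores the async tool cases, where a second 404 error doesn’t always mean that the API couldn’t store the conversation.

```python
def action_after_error(status, body, just_replayed):
    """Hypothetical helper: pick the next step after a failed continue request."""
    details = body.get("error", {}).get("details") or {}
    # A 404 error for a model that doesn't exist isn't fixed by a replay.
    if status != 404 or details.get("error_code") != "thread_not_found":
        return "raise"
    # `just_replayed` is your own flag: the previous request was a replay.
    if just_replayed:
        return "send_without_thread"
    return "replay"


not_found = {"error": {"details": {"error_code": "thread_not_found"}}}
print(action_after_error(404, not_found, just_replayed=False))  # replay
print(action_after_error(404, not_found, just_replayed=True))  # send_without_thread
```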

### After a refusal

When a response has `stop_reason: "refusal"`, do not continue the thread. The API might already hold the refused turn, and a continue request can’t remove it. Start a new thread with a create request that leaves out or rephrases the turn that led to the refusal. See [Refusals and fallback](https://platform.claude.com/docs/en/build-with-claude/refusals-and-fallback). The SDK thread helper does this for you: it doesn’t keep the refused turn, and its next turn starts a new thread.

If the response contains a `compaction` block, the summary was refused and the API stored nothing, so this section doesn’t apply. See [When a thread gets no summary](https://platform.claude.com/docs/en/build-with-claude/compaction-threshold#when-a-thread-gets-no-summary).
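
A minimal sketch of this bookkeeping, assuming that you keep the conversation as a list of message dictionaries and read the response as a dictionary. `record_turn` and `SummaryRefused` are hypothetical names, and the sketch handles only refusals, not other stop reasons or fallbacks.

```python
class SummaryRefused(Exception):
    """Hypothetical: the refusal applies to a compaction summary."""


def record_turn(history, new_messages, response):
    """Return the conversation to keep and the `id` to continue from.

    An `id` of None means that the next request must be a create request.
    """
    if response["stop_reason"] == "refusal":
        if any(block["type"] == "compaction" for block in response["content"]):
            # The API stored nothing, so this case needs separate handling.
            raise SummaryRefused()
        # Leave out the refused turn and give up the current thread.
        return list(history), None
    reply = {"role": "assistant", "content": response["content"]}
    return [*history, *new_messages, reply], response["id"]
```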

### After output that doesn’t match

In rare cases, a response might not match your schema. On models later than Claude 5.5, it can stop with [`schema_enforcement_failed`](https://platform.claude.com/docs/en/build-with-claude/structured-outputs/troubleshooting#schema-enforcement-failed), or with an `error` event if a stream has already sent part of a strict tool call. Don’t run the response’s tool calls, and don’t continue the thread, even if the API stored the response. The same applies when a stream drops on a request that uses a strict tool or a JSON output format.

Start a new thread with a create request that leaves out the response and ends with your last message. The SDK thread helper might have kept the response. If the `messages` in its params end with that `assistant` message, remove it before you create the new thread. See [Other helper methods](https://platform.claude.com/docs/en/build-with-claude/message-threads#sdk-helper-more).
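
Removing the kept response can be as small as the following sketch. It assumes that `messages` is a list of dictionaries and that you call the function only right after a failed response. The function name is hypothetical.

```python
def without_failed_response(messages):
    """Hypothetical helper: make the conversation end with your last message."""
    # Assumption: a trailing `assistant` message is the failed response.
    if messages and messages[-1]["role"] == "assistant":
        return messages[:-1]
    return list(messages)


messages = [
    {"role": "user", "content": "Return the order as JSON."},
    {"role": "assistant", "content": '{"order":'},
]
print(without_failed_response(messages)[-1]["role"])  # user
```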

### Use fallbacks with a thread

[Server-side fallback](https://platform.claude.com/docs/en/build-with-claude/refusals-and-fallback/server-side-fallback) is available with threads on the Claude API. Decide when you create the thread: send `fallbacks` on every request of the thread or on none. The value of `fallbacks` can change between requests. A continue request that adds or drops `fallbacks` returns a 400 error with the code `thread_fingerprint_mismatch`.

A thread keeps one model, so the API doesn’t store a turn that a fallback model wrote. You get the response as usual, but you can’t continue from its `id`. After each response, follow these steps:

1. If `stop_reason` is `"refusal"`, follow [After a refusal](https://platform.claude.com/docs/en/build-with-claude/message-threads#after-a-refusal). If it’s `"schema_enforcement_failed"`, follow [After output that doesn’t match](https://platform.claude.com/docs/en/build-with-claude/message-threads#after-output-that-does-not-match).

2. Otherwise, look for a `fallback_message` entry in `usage.iterations`. On a stream, read it from the final `message_delta` event. If there is none, continue the thread as usual.

3. If there is one, a fallback model wrote the response. Send the full conversation, including that response and your next message, in a new create request. Keep the `server-side-fallback-2026-07-01` beta header on it. Choose one of these two requests:

   * **The same request again.** Keep `model`, `fallbacks`, and your other parameters unchanged, as the SDK thread helper does. If the model you requested answers, the API stores the new thread. If a fallback model answers, repeat this step on the next turn. With [sticky routing](https://platform.claude.com/docs/en/build-with-claude/refusals-and-fallback/server-side-fallback/responses#sticky-routing), you might send the full conversation on every turn.
   * **A new thread on the fallback model.** Set `model` to the `model` in that `fallback_message` entry, leave `fallbacks` out, and use parameters that this model accepts. The API stores this thread at once, and it stays on the fallback model. The fallback attempt might have run with different settings from the ones you sent, so the API might reject values copied from your first request.

4. Go back to step 1 with the response to that request. When it has no `fallback_message` entry, continue the new thread from its `id`.
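
The steps above can be sketched as follows. The sketch assumes that responses and requests are dictionaries and that each entry in `usage.iterations` names its kind in a `type` field. The function names and returned labels are hypothetical, and beta headers are left to your HTTP code.

```python
import copy


def find_fallback_entry(response):
    """Return the `fallback_message` entry, or None if there is none."""
    iterations = response.get("usage", {}).get("iterations") or []
    # Assumption: each entry identifies itself with a `type` field.
    return next((e for e in iterations if e.get("type") == "fallback_message"), None)


def next_step(response):
    """Hypothetical helper for steps 1 and 2."""
    if response["stop_reason"] == "refusal":
        return "after_refusal"
    if response["stop_reason"] == "schema_enforcement_failed":
        return "after_schema_mismatch"
    if find_fallback_entry(response) is None:
        return "continue_thread"
    return "new_create_request"


def build_create_request(create_request, messages, move_to=None):
    """Hypothetical helper for step 3.

    `messages` is the full conversation, including the fallback response and
    your next message. Pass the fallback entry as `move_to` to switch models.
    """
    request = copy.deepcopy(create_request)
    request["messages"] = copy.deepcopy(messages)
    if move_to is not None:
        request["model"] = move_to["model"]
        request.pop("fallbacks", None)
    return request
```

When you pass `move_to`, check the remaining parameters yourself, because the function copies them without knowing what the fallback model accepts.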

[Sticky routing](https://platform.claude.com/docs/en/build-with-claude/refusals-and-fallback/server-side-fallback/responses#sticky-routing) starts after a create request or a request without `thread` falls back. For about an hour, it might send later create requests for the same conversation that include `fallbacks` straight to the fallback model without trying the model you requested. The API stores none of those turns, and each one that gets an answer restarts the hour. A continue request never starts this routing and never uses it. Sticky routing doesn’t apply if your organization or workspace uses zero data retention or customer-managed encryption keys.

If the API can’t rebuild a thread’s conversation for a fallback model, it skips that model without an error. For example, it might skip Claude Opus 5.5 on a Claude Opus 5.6 thread or Claude Sonnet 5.5 on a Claude Sonnet 5.6 thread. If the model you requested refuses and no fallback model is left, you get that refusal. To fall back to a skipped model, send the full conversation without a thread.

## Compact a conversation

A thread is append-only, so you can’t replace its earlier turns with a summary. To compact a conversation, start a new thread from the summary. You can write the summary in your code, or the API can write it when the conversation reaches a token threshold:

* **Write your own summary.** Write the summary in your code and send it as an ordinary message in a new create request with `system` and `tools`. This approach needs no extra beta header. It works on every model and platform that supports threads.
* **Use compaction at a token threshold.** On the Claude API, Claude Platform on AWS, and Claude in Microsoft Foundry, a thread accepts one form of the `compact_20260112` edit. For the steps and the limits, see [Message threads in Compaction at a token threshold](https://platform.claude.com/docs/en/build-with-claude/compaction-threshold#message-threads).
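
The first option might look like the following sketch. It assumes that `summarize` is your own function that turns the earlier messages into text, and that you kept the original create request as a dictionary. The function name, the label text, and the choice to put the summary and the next message in one `user` message are assumptions for illustration.

```python
import copy


def build_compacted_request(create_request, history, next_text, summarize):
    """Hypothetical helper: start a new thread from your own summary."""
    # Reusing the first create request keeps `thread`, `system`, and `tools`.
    request = copy.deepcopy(create_request)
    summary = summarize(history)  # Assumption: returns a string.
    # The summary replaces the earlier turns as an ordinary message.
    request["messages"] = [
        {
            "role": "user",
            "content": [
                {"type": "text", "text": f"Summary so far:\n{summary}"},
                {"type": "text", "text": next_text},
            ],
        }
    ]
    return request
```

After the API answers, continue from the new response `id` and treat the compacted messages as the start of your copy of the conversation.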

[Compaction on demand](https://platform.claude.com/docs/en/build-with-claude/compaction-on-demand) is not available with threads (see [Features that threads don’t support](https://platform.claude.com/docs/en/build-with-claude/message-threads#unsupported)).

## How the SDK helper behaves

What the helper does for you:

* Adds the `message-threads-2026-08-12` beta header to every request that uses the thread.
* Creates a thread on the first turn and continues it after that, sending only the new messages and leaving out `system` and `tools`.
* Replays the full conversation once in a new create request when a continue request returns `thread_not_found`, `thread_already_continued`, or `thread_continue_in_flight`.
* Resumes a `pause_turn` response when you call `send()` (go, csharp: `Send()`; ruby: `send_message()`) with no messages.
* Starts a new thread after a refusal. You get the `stop_reason: "refusal"` response as usual, but the helper doesn’t keep that turn: it takes back the messages you gave to that call. Messages that you added with `thread.append(...)` (csharp, go: `thread.Append(...)`; php: `$thread->append(...)`) or gave when you created the helper stay staged. Your next turn sends them in a new create request with the conversation from before the refused turn. Send a rephrased message or, if a staged message led to the refusal, start a new thread from the params without that message.
* Sends a new create request after a response from a fallback model. When a response has a `fallback_message` entry in `usage.iterations`, the helper keeps the response and sends the full conversation in a new create request on the next turn. It doesn’t wait for a 404 error. That request keeps the `model` and `fallbacks` that you set.
* Leaves out the `cache_control` breakpoints of earlier turns whenever it sends those turns again (for example, in a replay or in the first turn of a fork). Your newest messages, `system`, `tools`, and the top-level `cache_control` go out as you gave them.

What you handle yourself:

* **Fallbacks.** While the API keeps answering from a fallback model, the helper sends the full conversation in a new create request on every turn because the API stores none of those turns. The helper goes back to continue requests after a response from the model that you requested. To move the conversation to the fallback model instead, start a new thread from the params with that `model` and without `fallbacks` as in [Use fallbacks with a thread](https://platform.claude.com/docs/en/build-with-claude/message-threads#fallbacks).
* **Dropped streams.** If a stream ends partway through a response, the helper keeps the finished blocks and any text that arrived, and the next turn sends the full conversation in a new create request. The helper doesn’t retry by itself: to resend the interrupted turn instead, call `send()` (go, csharp: `Send()`; ruby: `send_message()`) with no messages. If the kept part ends in tool calls, answer them in your next message. With a strict tool or a JSON output format, don’t run those calls. Follow [After output that doesn’t match](https://platform.claude.com/docs/en/build-with-claude/message-threads#after-output-that-does-not-match) instead. If you stop reading a stream after it shows `stop_reason: "refusal"`, the helper treats that turn as a refusal.
* **Compaction at a token threshold.** After a response with `stop_reason: "compaction"`, the helper’s next turn gets a 404 error. It then replays the full conversation, including the block, in a new create request, or stops using `thread` (see **Other errors**). A replay has messages before the block, so the API might not store it. If it doesn’t, the helper replays on every turn or stops using `thread`. To send only the summary, start a new thread from the params, with `messages` set to an `assistant` message that contains only the block. First, check that the block’s `content` is not `null`. If `stop_reason` is `"refusal"`, the helper takes back the messages that you gave to that call, so include them in your next request. See [Message threads in Compaction at a token threshold](https://platform.claude.com/docs/en/build-with-claude/compaction-threshold#message-threads).
* **Other errors.** `thread_fingerprint_mismatch` and `thread_unsupported_request` errors reach your code. To carry on without `thread` after a `thread_unsupported_request` error, create the helper with `unsupported_request_behavior` (typescript, java, php: `unsupportedRequestBehavior`; go, csharp: `UnsupportedRequestBehavior`) set to `continue_unthreaded` (ruby: `:continue_unthreaded`; java: `CONTINUE_UNTHREADED`; csharp: `ContinueUnthreaded`; go: `BetaMessageThreadUnsupportedRequestBehaviorContinueUnthreaded`). With that setting, the helper also stops using `thread` when the first continue request after a replay returns `thread_not_found` again. The API might be unable to store that conversation. Without that setting, the helper replays on every turn. A tool runner that creates its own thread uses that setting by default.
* **Async tools.** The helper’s replay resends two kinds of block as you sent them: a `tool_result` block with `status: "running"` and a later block for such a call. A call to the helper can fail before a response starts, for example, with an API error. The helper then drops the messages you gave to that call, so send them again.
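
For the compaction case in this list, the following sketch builds the `messages` value for a thread that starts from the summary alone. It assumes that you read the response as a dictionary, and the function name is hypothetical.

```python
def summary_only_messages(response):
    """Hypothetical helper: return `messages` for a new thread, or None."""
    if response["stop_reason"] != "compaction":
        return None
    block = next((b for b in response["content"] if b["type"] == "compaction"), None)
    # A block whose `content` is null has no summary to start from.
    if block is None or block.get("content") is None:
        return None
    # The `assistant` message contains only the compaction block.
    return [{"role": "assistant", "content": [block]}]
```

If the function returns a list, set it as `messages` in the params and create a new helper from them.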

The SDK’s beta tool runner also uses a thread by default. You can turn off this default when you create the runner.

### Other helper methods

| To do this | Use |
| ----- | ----- |
| Stream a turn | `thread.stream(...)` (csharp: `thread.SendStreaming(...)`; go: `thread.SendStreaming(ctx, params)`; java: `thread.sendStreaming(...)`; php: `$thread->sendStream(...)`) |
| Get the finished response of a streamed turn | `stream.get_final_message()` (typescript: `stream.finalMessage()`; csharp: `thread.LastMessage`; go: `thread.LastMessage()`; java: `thread.lastMessage()`; php: `$thread->lastMessage()`; ruby: `stream.accumulated_message`) |
| Get the full conversation | `thread.messages` (csharp: `thread.Messages`; go: `thread.Messages()`; java: `thread.messages()`; php: `$thread->messages()`) |
| Get the response `id` that the next turn continues from | `thread.previous_message_id` (typescript: `thread.previousMessageId`; csharp: `thread.PreviousMessageID`; go: `thread.PreviousMessageID()`; java: `thread.previousMessageId()`; php: `$thread->previousMessageId()`) |
| Add messages without sending | `thread.append(...)` (csharp, go: `thread.Append(...)`; php: `$thread->append(...)`) |
| Change fields for later turns | `thread.update(...)` (csharp: `thread.Update(p => p with { ... })`; go: `thread.Params.MaxTokens = ...`; java: `thread.update(b -> ...)`; php: `$thread->update([...])`) |
| Copy the thread | `thread.fork()` (csharp, go: `thread.Fork()`; php: `$thread->fork()`; ruby: `thread.fork`) |
| Get the fields and conversation to start a new thread | `thread.params` (csharp, go: `thread.Params`; java: `thread.params()`; php: `$thread->params()`) |
| Create a tool runner on this thread | `thread.tool_runner()` (typescript, java: `thread.toolRunner()`; csharp: `thread.ToolRunner(tools)`; go: `thread.NewToolRunner(tools)`; php: `$thread->toolRunner()`; ruby: `thread.tool_runner`) |
| Create a tool runner without a thread | `tool_runner(..., thread=False)` (typescript: `toolRunner({ ..., thread: false })`; csharp: `ToolRunner(parameters, tools, thread: false)`; go: `BetaToolRunnerParams{DisableThread: true}`; java: `ToolRunnerCreateParams.builder().thread(false)`; php: `toolRunner(..., thread: false)`; ruby: `tool_runner(..., thread: false)`) |

**Streaming.** The helper records the response when the stream reaches `message_stop`, so read the stream to its end. If you stop reading early, end the stream so that the thread is free for the next turn:

* Python: leave the `with` block.
* TypeScript: leave the loop or call `abort()`.
* Go: call `Close`.
* Java and Ruby: call `close()`.
* C#: dispose of the enumerator. Leaving `await foreach` does this.
* PHP: call `close()`.

In C#, the request goes out when you start to read the stream.

In C#, Go, Java, and PHP, after a refusal, `thread.LastMessage` (go: `thread.LastMessage()`; java: `thread.lastMessage()`; php: `$thread->lastMessage()`) still returns the previous turn’s response, or nothing if the refused turn was the first. Read the refusal from the stream’s events.

**Changing fields.** An update sends nothing and applies to every later turn. Once a thread has a response, the helper refuses a turn that changes `system` or `tools`, and the API rejects a change to any fixed field (see [What to send on each request](https://platform.claude.com/docs/en/build-with-claude/message-threads#what-to-send)). To change one of these fields, start a new thread from the params, or fork the thread and update the fork before its first turn. A fork keeps the thinking blocks. If you change `system` or `tools` on a model with preserved thinking, use the params and [leave out the thinking blocks](https://platform.claude.com/docs/en/build-with-claude/message-threads#change-a-field).

**Forking.** A fork copies the conversation, the fields, and the request options, and it sends nothing. Its first turn sends the full conversation in a new create request, and the two threads are independent after that. A fork always starts from the whole conversation, not from an earlier response.

**Params.** The params hold the helper’s fields and the full conversation. Pass them to the method that creates a helper to start a new thread. For example, start one with a different `system` (see [Change a create-only or fixed field](https://platform.claude.com/docs/en/build-with-claude/message-threads#change-a-field)) or with `messages` cut back to drop later turns. A thread that you start from the params sends every message as you gave it, `cache_control` breakpoints included, so keep within the limit of 4 (see [Prompt caching on a thread](https://platform.claude.com/docs/en/build-with-claude/message-threads#prompt-caching)). Except in Ruby, the params leave out the request options, so pass those again.
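
One way to cut `messages` back is to cut only where a new turn starts, so that no tool call loses its result. This is a minimal sketch, assuming that the messages are dictionaries and that a `user` message without a `tool_result` block starts a turn. The function names are hypothetical.

```python
def starts_turn(message):
    """Assumption: a `user` message without tool results starts a turn."""
    if message["role"] != "user":
        return False
    content = message["content"]
    if isinstance(content, str):
        return True
    return not any(block["type"] == "tool_result" for block in content)


def keep_turns(messages, count):
    """Hypothetical helper: keep the first `count` turns and drop the rest."""
    starts = [i for i, message in enumerate(messages) if starts_turn(message)]
    if count >= len(starts):
        return list(messages)
    # Cut just before the first message of the first dropped turn.
    return messages[: starts[count]]
```

Set the result as `messages` in the params, then send your next message on the new thread.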

**Structured output.** Give the output format when you create the helper. A later turn can’t change it. How you get the parsed result depends on the SDK:

* Python and TypeScript: call `thread.parse(...)`.
* C#: create the helper with `client.Beta.Messages.Thread<T>(...)`.
* Go: `Send` unmarshals into the struct that `Params.OutputConfig.Format.Schema` points to.
* Java: create the helper with `thread(...)` and `outputConfig(MyClass.class)`.
* PHP: `send()` sets `parsed` on the text blocks when `outputConfig` names a model class.
* Ruby: pass `output_config: {format: MyModel}` to `thread(...)`, then read `reply.parsed_output`.

## Errors

The API returns the errors in this table before the model runs. The request uses no tokens, and the thread and its expiry time do not change. `error.type` is `invalid_request_error` for the 400 errors and `not_found_error` for the 404 error.

| Status | `error_code` | Meaning | What to do |
| ----- | ----- | ----- | ----- |
| 404 | `thread_not_found` | The API can’t continue the thread. | Send the full conversation in a new create request. |
| 400 | `thread_fingerprint_mismatch` | A fixed field differs from the value stored with the thread. The error message names the fields. | Keep the fixed fields the same or start a new thread to change one. |
| 400 | `thread_already_continued` | An earlier request already continued from this response `id`. Each response `id` can be continued only once. | Continue from the latest response `id` of the thread. If your client never received that response, replay. |
| 400 | `thread_continue_in_flight` | Another continue request from this response `id` is still running. This is usually your own earlier attempt. | Let it finish and continue from its response `id`, or replay. |
| 400 | `thread_unsupported_request` | The request uses a feature or an organization setting that threads don’t support. `error.details.unsupported` names it when present. | Remove that feature from the request or send the full conversation without `thread`. |

Some requests with `thread` return a 400 error with no `error_code`. For example, a continue request returns this error if it has no `previous_message_id` or if it includes `system` or `tools`.

The following example shows an error body:

```json
{
  "type": "error",
  "error": {
    "type": "invalid_request_error",
    "message": "thread: a maximum of 4 blocks with cache_control may be provided when `thread` is set. Found 5.",
    "details": {
      "error_code": "thread_unsupported_request",
      "unsupported": ["cache_control"]
    }
  },
  "request_id": "req_011CSHoEeqs5C35K2UUqR7Fy"
}
```
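
The following sketch reads the code from an error body like this one and maps it to one of the actions in the table. The action labels and the function name are assumptions for illustration, and where the table offers two actions, the sketch picks one.

```python
import json

# Hypothetical labels: one action per code from the table.
ACTIONS = {
    "thread_not_found": "replay",
    "thread_fingerprint_mismatch": "start_new_thread",
    "thread_already_continued": "continue_from_latest_or_replay",
    "thread_continue_in_flight": "wait_or_replay",
    "thread_unsupported_request": "send_without_thread",
}


def action_for(error_json):
    """Hypothetical helper: return the action for a raw error body."""
    error = json.loads(error_json)["error"]
    # Some 400 errors have no `error_code`, so `details` might be missing.
    code = (error.get("details") or {}).get("error_code")
    return ACTIONS.get(code, "raise")


body = '{"error": {"details": {"error_code": "thread_unsupported_request"}}}'
print(action_for(body))  # send_without_thread
```

An error without a known code falls through to `raise`, because a replay doesn’t fix a malformed request.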

## Features that threads don’t support

Threads don’t support these features and organization settings:

* [Message Batches](https://platform.claude.com/docs/en/build-with-claude/batch-processing). A request item that includes `thread` ends with an `invalid_request_error` in the batch results.
* [Token counting](https://platform.claude.com/docs/en/build-with-claude/token-counting). A token counting request that includes `thread` returns a 400 error. Count the full conversation instead, with `system` and `tools`.
* [Compaction on demand](https://platform.claude.com/docs/en/build-with-claude/compaction-on-demand). A request that includes `thread` returns a 400 error if it sets the `compaction` parameter or sends a `compaction` block with a `signature`. Only compaction on demand adds a `signature`. You can still send that feature’s `compact-2026-09-04` beta header on a thread. See [Compact a conversation](https://platform.claude.com/docs/en/build-with-claude/message-threads#compaction).
* [Compaction at a token threshold](https://platform.claude.com/docs/en/build-with-claude/compaction-threshold), except one form: the `compact_20260112` edit with `pause_after_compaction` set to `true` (the default is `false`) and no `instructions`. That form is available on the Claude API, Claude Platform on AWS, and Claude in Microsoft Foundry. Any other form returns a 400 error. See [Message threads in Compaction at a token threshold](https://platform.claude.com/docs/en/build-with-claude/compaction-threshold#message-threads).
* [Context editing](https://platform.claude.com/docs/en/build-with-claude/context-editing), except `clear_thinking_20251015` with `keep: "all"`. A request that includes `thread` returns a 400 error if it uses `clear_tool_uses_20250919`, or if it uses `clear_thinking_20251015` with another `keep` value or without `keep`.
* Organizations that have [HIPAA readiness](https://platform.claude.com/docs/en/manage-claude/api-and-data-retention#hipaa-readiness) enabled.
* Organizations that have [Inference hooks](https://platform.claude.com/docs/en/manage-claude/inference-hooks) turned on.
* [Async tools](https://platform.claude.com/docs/en/agents-and-tools/tool-use/async-tools) in some cases. A continue request that sends a `tool_result` block with `status: "running"` or a later block for such a call can return a 404 error. [Async tools on a message thread](https://platform.claude.com/docs/en/agents-and-tools/tool-use/async-tools-with-other-features#async-tools-on-a-message-thread) lists the cases.
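
You can check the compaction and context editing rules in this list before you add `thread` to a request. This is a minimal sketch, assuming that the request is a dictionary with the edits under `context_management.edits` and that any edit type not named above is unsupported. The function names are hypothetical, and the check can’t see organization settings or platform availability.

```python
def edit_is_supported(edit):
    """Hypothetical helper: check one context management edit."""
    if edit["type"] == "compact_20260112":
        paused = edit.get("pause_after_compaction") is True
        return paused and "instructions" not in edit
    if edit["type"] == "clear_thinking_20251015":
        return edit.get("keep") == "all"
    return False  # Assumption: every other edit type is unsupported.


def thread_conflicts(request):
    """Hypothetical helper: list the parts that conflict with `thread`."""
    conflicts = []
    if "compaction" in request:
        conflicts.append("compaction parameter")
    for message in request["messages"]:
        if isinstance(message["content"], str):
            continue
        for block in message["content"]:
            # Only compaction on demand adds a `signature` to the block.
            if block["type"] == "compaction" and "signature" in block:
                conflicts.append("signed compaction block")
    # Assumption: edits live under `context_management.edits`.
    edits = request.get("context_management", {}).get("edits", [])
    conflicts += [edit["type"] for edit in edits if not edit_is_supported(edit)]
    return conflicts
```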

The API rejects most requests that threads don’t support with a 400 error and the code `thread_unsupported_request`. When `error.details.unsupported` is present, it holds one of these values:

| Value | Meaning |
| ----- | ----- |
| `context_management` | The request uses context management or compaction that threads don’t support. |
| `cache_control` | The request has more than 4 `cache_control` breakpoints. See [Prompt caching on a thread](https://platform.claude.com/docs/en/build-with-claude/message-threads#prompt-caching). |
| `fallbacks` | The request sets `fallbacks`, and your organization can’t use `fallbacks` with threads. |
| `hipaa` | Your organization has HIPAA readiness enabled. |
| `inference_hooks` | Your organization has Inference hooks turned on. |

The API can add values to this list. If you get a value that you don’t recognize, send the full conversation without `thread`. A request that meets several of these conditions gets an error that names only one.
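
A minimal sketch of that rule, assuming that you parsed the error body into a dictionary. The split into values that you can fix by changing the request and values that you can’t is one reading of the table, and the names are hypothetical.

```python
# Assumption: these values describe the request, so you can change it and retry.
FIXABLE_IN_REQUEST = {"context_management", "cache_control", "fallbacks"}


def can_keep_thread(body):
    """Hypothetical helper: True if changing the request might keep `thread`."""
    details = body["error"].get("details") or {}
    values = details.get("unsupported") or []
    # Organization settings, unknown values, and a missing list return False.
    return bool(values) and all(value in FIXABLE_IN_REQUEST for value in values)


print(can_keep_thread({"error": {"details": {"unsupported": ["hipaa"]}}}))  # False
```

Because each error names only one condition, a corrected request can still fail with a different value, so run the check on every such error.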

## Limitations

* There is no API to list, read, or delete a thread.
* Threads are available on the Claude API, [Claude Platform on AWS](https://platform.claude.com/docs/en/build-with-claude/claude-platform-on-aws), Claude Models on Google Cloud (Anthropic managed), and [Claude in Microsoft Foundry](https://platform.claude.com/docs/en/build-with-claude/claude-in-microsoft-foundry).

## Pricing and rate limits

Threads do not change pricing or [rate limits](https://platform.claude.com/docs/en/api/rate-limits).

## Data retention

Message threads are not ZDR eligible. Using this feature does not affect your use of other ZDR eligible features. The API holds a thread in memory, encrypted under a server-managed key, never writes it to durable storage, and deletes it no more than 1 hour after its last use.

A thread holds the conversation that the API sends to the model, the `system` and `tools` from the create request, and a fingerprint of the fixed fields that the API uses to check later requests. A thread holds files by reference, so keep every file that the conversation uses available while you use the thread.

For ZDR eligibility across all features, see [API and data retention](https://platform.claude.com/docs/en/manage-claude/api-and-data-retention).

## See also

* [Prompt caching](https://platform.claude.com/docs/en/build-with-claude/prompt-caching)
* [Streaming messages](https://platform.claude.com/docs/en/build-with-claude/streaming)
* [Claude API errors](https://platform.claude.com/docs/en/api/errors)

## Availability

Message threads are in beta on every model.

### API support

#### Claude API, [Claude Platform on AWS](https://platform.claude.com/docs/en/build-with-claude/claude-platform-on-aws), [Claude Models on Google Cloud (Anthropic managed)](https://platform.claude.com/docs/en/build-with-claude/claude-models-on-google-cloud/anthropic-managed), [Microsoft Foundry](https://platform.claude.com/docs/en/build-with-claude/claude-in-microsoft-foundry)

| API | Status | Models |
| ----- | ----- | ----- |
| [Messages API](https://platform.claude.com/docs/en/build-with-claude/working-with-messages) | Beta | [All models](https://platform.claude.com/docs/en/models/overview) |

### Required beta headers

[Beta headers overview](https://platform.claude.com/docs/en/api/beta-headers)

Beta headers allow you to access experimental features and new model capabilities before they become part of the standard API.

* `message-threads-2026-08-12`

### Data handling

[Data handling overview](https://platform.claude.com/docs/en/manage-claude/api-and-data-retention#feature-eligibility)

| Item | Zero data retention | HIPAA |
| ----- | ----- | ----- |
| Status | Not eligible | Not eligible |
| Details | A thread’s contents (the conversation, system prompt, and tools) are held in memory, encrypted under a server-managed key, never written to durable storage, and deleted no more than 1 hour after the thread’s last use. Using this feature does not affect your use of other ZDR eligible features. [Learn more](https://platform.claude.com/docs/en/build-with-claude/message-threads#data-retention) | — |

Applicable endpoints:

* `/v1/messages` with `thread`