---
title: Prompt caching
url: https://platform.claude.com/docs/en/build-with-claude/prompt-caching
description: Cache prompt prefixes with `cache_control` to cut costs and latency, using automatic caching or explicit breakpoints with 5-minute or 1-hour TTLs.
featureMetadata:
  zdr:
    eligibility: eligible
    note: Restrictions apply to [Covered Models](https://platform.claude.com/docs/en/manage-claude/api-and-data-retention#model-specific-data-retention-requirements). Your prompts and Claude's outputs are not stored. KV cache representations and cryptographic hashes are held in memory for the cache TTL and promptly deleted after expiry.
  supportedModels:
    - claude-fable-5-2
    - claude-mythos-5-2
    - claude-fable-5-1
    - claude-mythos-5-1
    - claude-fable-5
    - claude-mythos-5
    - claude-mythos-preview
    - claude-opus-5-6
    - claude-opus-5-5
    - claude-opus-5
    - claude-sonnet-5-6
    - claude-sonnet-5-5
    - claude-sonnet-5
    - claude-haiku-5-5
    - claude-haiku-4-5-20251001
    - claude-opus-4-8
    - claude-opus-4-7
    - claude-opus-4-6
    - claude-sonnet-4-6
    - claude-opus-4-5-20251101
  supportedPlatforms:
    Claude API: stable
    Amazon Bedrock: stable
    Amazon Bedrock (bedrock-runtime): stable
    Claude Platform on AWS: stable
    Claude Models on Google Cloud (Anthropic managed): stable
    Claude Models on Google Cloud (Google managed): stable
    Microsoft Foundry: stable
---

**API support**: Usage differs by product.

* **Messages API**: Opt in with `cache_control`, at the top level or on blocks.
* **Managed Agents**: Always on. Cache entries use a 5-minute lifetime by default, and cache reads and writes show up in the session’s usage.

Prompt caching lets the API resume from a previously cached prefix of your prompt instead of processing that prefix again. This significantly reduces processing time and cost for repetitive tasks and for prompts that share consistent content.

There are two ways to enable prompt caching:

* **[Automatic caching](https://platform.claude.com/docs/en/build-with-claude/prompt-caching#automatic-caching):** Add a single `cache_control` field at the top level of your request. The system applies the cache breakpoint to the last cacheable block and moves it forward as the conversation grows. Best for multi-turn conversations where you want the growing message history cached.
* **[Explicit cache breakpoints](https://platform.claude.com/docs/en/build-with-claude/prompt-caching#explicit-cache-breakpoints):** Place `cache_control` directly on individual content blocks for fine-grained control over exactly what gets cached.

One way to start is with automatic caching:

<CodeGroup>
  ```bash cURL
  curl https://api.anthropic.com/v1/messages \
    -H "content-type: application/json" \
    -H "x-api-key: $ANTHROPIC_API_KEY" \
    -H "anthropic-version: 2026-10-21" \
    -d '{
      "model": "claude-opus-5-6",
      "max_tokens": 1024,
      "cache_control": {"type": "ephemeral"},
      "system": "You are an AI assistant tasked with analyzing literary works. Your goal is to provide insightful commentary on themes, characters, and writing style.",
      "messages": [
        {
          "role": "user",
          "content": "Analyze the major themes in Pride and Prejudice."
        }
      ]
    }'
  ```

  ```bash CLI
  ant messages create <<'YAML'
  model: claude-opus-5-6
  max_tokens: 1024
  cache_control:
    type: ephemeral
  system: >-
    You are an AI assistant tasked with analyzing literary works. Your goal is
    to provide insightful commentary on themes, characters, and writing style.
  messages:
    - role: user
      content: Analyze the major themes in Pride and Prejudice.
  YAML
  ```

  ```python Python
  import anthropic

  client = anthropic.Anthropic()

  response = client.messages.create(
      model="claude-opus-5-6",
      max_tokens=1024,
      cache_control={"type": "ephemeral"},
      system="You are an AI assistant tasked with analyzing literary works. Your goal is to provide insightful commentary on themes, characters, and writing style.",
      messages=[
          {
              "role": "user",
              "content": "Analyze the major themes in 'Pride and Prejudice'.",
          }
      ],
  )
  print(response.usage.model_dump_json())
  ```

  ```typescript TypeScript
  import Anthropic from "@anthropic-ai/sdk";

  const client = new Anthropic();

  const response = await client.messages.create({
    model: "claude-opus-5-6",
    max_tokens: 1024,
    cache_control: { type: "ephemeral" },
    system:
      "You are an AI assistant tasked with analyzing literary works. Your goal is to provide insightful commentary on themes, characters, and writing style.",
    messages: [
      {
        role: "user",
        content: "Analyze the major themes in 'Pride and Prejudice'."
      }
    ]
  });
  console.log(response.usage);
  ```

  ```csharp C#
  using Anthropic;
  using Anthropic.Models.Messages;

  AnthropicClient client = new();

  var parameters = new MessageCreateParams
  {
      Model = Model.ClaudeOpus5_6,
      MaxTokens = 1024,
      CacheControl = new CacheControlEphemeral(),
      System = "You are an AI assistant tasked with analyzing literary works. Your goal is to provide insightful commentary on themes, characters, and writing style.",
      Messages =
      [
          new UserMessageParam { Content = "Analyze the major themes in 'Pride and Prejudice'." }
      ]
  };

  var message = await client.Messages.Create(parameters);
  Console.WriteLine(message.Usage);
  ```

  ```go Go
  package main

  import (
  	"context"
  	"fmt"
  	"log"

  	"github.com/anthropics/anthropic-sdk-go/v2"
  )

  func main() {
  	client := anthropic.NewClient()

  	response, err := client.Messages.New(context.TODO(), anthropic.MessageNewParams{
  		Model:        anthropic.ModelClaudeOpus5_6,
  		MaxTokens:    1024,
  		CacheControl: anthropic.NewCacheControlEphemeralParam(),
  		System: []anthropic.TextBlockParam{
  			{Text: "You are an AI assistant tasked with analyzing literary works. Your goal is to provide insightful commentary on themes, characters, and writing style."},
  		},
  		Messages: []anthropic.MessageParam{
  			anthropic.NewUserMessage(anthropic.NewTextBlock("Analyze the major themes in 'Pride and Prejudice'.")),
  		},
  	})
  	if err != nil {
  		log.Fatal(err)
  	}
  	fmt.Println(response.Usage.RawJSON())
  }
  ```

  ```java Java
  import com.anthropic.models.messages.CacheControlEphemeral;
  // ...
  void main() {
      AnthropicClient client = AnthropicOkHttpClient.fromEnv();

      MessageCreateParams params = MessageCreateParams.builder()
          .model(Model.CLAUDE_OPUS_5_6)
          .maxTokens(1024)
          .cacheControl(CacheControlEphemeral.builder().build())
          .system("You are an AI assistant tasked with analyzing literary works. Your goal is to provide insightful commentary on themes, characters, and writing style.")
          .addUserMessage("Analyze the major themes in 'Pride and Prejudice'.")
          .build();

      Message message = client.messages().create(params);
      IO.println(message.usage());
  }
  ```

  ```php PHP
  use Anthropic\Messages\CacheControlEphemeral;
  use Anthropic\Messages\Model;
  // ...
  $client = new Client();

  $response = $client->messages->create(
      maxTokens: 1024,
      messages: [
          ['role' => 'user', 'content' => "Analyze the major themes in 'Pride and Prejudice'."]
      ],
      model: Model::CLAUDE_OPUS_5_6,
      cacheControl: CacheControlEphemeral::with(),
      system: 'You are an AI assistant tasked with analyzing literary works. Your goal is to provide insightful commentary on themes, characters, and writing style.',
  );
  echo json_encode($response->usage);
  ```

  ```ruby Ruby
  require "anthropic"

  client = Anthropic::Client.new

  response = client.messages.create(
    model: Anthropic::Model::CLAUDE_OPUS_5_6,
    max_tokens: 1024,
    cache_control: {type: "ephemeral"},
    system_: "You are an AI assistant tasked with analyzing literary works. Your goal is to provide insightful commentary on themes, characters, and writing style.",
    messages: [
      {
        role: "user",
        content: "Analyze the major themes in 'Pride and Prejudice'."
      }
    ]
  )
  puts response.usage
  ```

  ```rust Rust
  let client = Client::from_env()?;

  let system = "You are an AI assistant tasked with analyzing literary works. Your goal is to \
      provide insightful commentary on themes, characters, and writing style.";
  let question = MessageParam::user("Analyze the major themes in 'Pride and Prejudice'.");
  let params = MessageCreateParams::builder()
      .model(Model::ClaudeOpus5_6)
      .max_tokens(1024)
      .messages([question])
      .cache_control(CacheControl::ephemeral())
      .system(system)
      .build();
  let response = client.messages().create(params).await?;
  println!("{}", serde_json::to_string(&response.usage)?);
  ```
</CodeGroup>

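With automatic caching, the system caches all content up to and including the last cacheable block, and subsequent requests with the same prefix reuse it. The prompt in this example is shorter than the [minimum cacheable prompt length](https://platform.claude.com/docs/en/build-with-claude/prompt-caching#cache-limitations), so use a longer prompt to see cache writes and reads in the usage output.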

***

## How prompt caching works

When you send a request with prompt caching enabled:

1. The system checks whether a prompt prefix, up to a specified cache breakpoint, is already cached from a recent request.
2. If it finds a match, it uses the cached version, reducing processing time and cost.
3. Otherwise, it processes the full prompt and caches the prefix once the response starts.

Prompt caching is especially useful for:

* Prompts with many examples
* Large amounts of context or background information
* Repetitive tasks with consistent instructions
* Long multi-turn conversations
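
The check, read, and write steps can be modeled locally. This is a minimal sketch, not the service's implementation: the in-memory `cache`, the `process` and `count_tokens` helpers, the SHA-256 key, and counting words as tokens are all illustrative assumptions, and the sketch ignores expiry, minimum prompt lengths, and lookback.

```python
import hashlib
import json

# Hypothetical stand-in for the server-side cache: a set of prefix hashes.
cache: set[str] = set()


def count_tokens(blocks: list[str]) -> int:
    # Assumption: one word counts as one token, for illustration only.
    return sum(len(block.split()) for block in blocks)


def process(blocks: list[str], breakpoint_index: int) -> dict[str, int]:
    """Hypothetical helper: simulate token accounting for one request."""
    prefix = blocks[: breakpoint_index + 1]
    suffix = blocks[breakpoint_index + 1 :]
    key = hashlib.sha256(json.dumps(prefix).encode()).hexdigest()

    hit = key in cache  # Step 1: is this prefix already cached?
    cache.add(key)  # Step 3: on a miss, store the prefix for later requests.
    return {
        "read": count_tokens(prefix) if hit else 0,  # Step 2: reuse on a hit.
        "written": 0 if hit else count_tokens(prefix),
        "uncached": count_tokens(suffix),
    }


instructions = "Answer questions about the attached contract"
first = process([instructions, "Who are the parties?"], breakpoint_index=0)
second = process([instructions, "When does it expire?"], breakpoint_index=0)
print(first)  # {'read': 0, 'written': 6, 'uncached': 4}
print(second)  # {'read': 6, 'written': 0, 'uncached': 4}
```

The second request asks a different question but still reads the shared prefix, because only content up to the breakpoint contributes to the key.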

By default, a cache entry has a 5-minute lifetime. The lifetime is refreshed at no additional cost each time the cached content is used.

The lifetime is measured from the start of the request that writes or reads the cache entry, not from the end of its response. Time spent generating a response counts against the lifetime: if a response takes 4 minutes to stream, a follow-up request that reuses the same cached prefix must start within about 1 minute of that response completing.
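
The following sketch works through this timing rule for requests that share one prefix. The `cache_hits` helper and the timestamps are hypothetical.

```python
def cache_hits(request_starts: list[int], ttl_seconds: int = 300) -> list[bool]:
    """Hypothetical helper: report which requests start before the entry expires."""
    expires_at = None
    hits = []
    for start in request_starts:
        hits.append(expires_at is not None and start < expires_at)
        # Both a write and a read restart the clock from the request's start time.
        expires_at = start + ttl_seconds
    return hits


response_done = 240  # The first response streams for 4 minutes.
print(cache_hits([0, response_done + 45]))  # [False, True]
print(cache_hits([0, response_done + 90]))  # [False, False]

# The read at 285 s extends the entry to 585 s, so a request at 560 s also hits.
print(cache_hits([0, 285, 560]))  # [False, True, True]
```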

If 5 minutes is too short, you can use a [1-hour cache duration](https://platform.claude.com/docs/en/build-with-claude/prompt-caching#1-hour-cache-duration) at additional cost (see [Pricing](https://platform.claude.com/docs/en/build-with-claude/prompt-caching#pricing)).

Prompt caching covers the full prefix: `tools`, `system`, and `messages` (in that order), up to and including the block designated with `cache_control`.
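
To see which blocks a breakpoint covers, you can flatten a request body in that order. This is a minimal sketch, assuming `system` and each message's `content` are lists of blocks rather than strings. The `cached_prefix` helper and the `lookup_book` tool are hypothetical.

```python
def cached_prefix(request: dict) -> list[dict]:
    """Hypothetical helper: return every block up to the last explicit breakpoint."""
    # The order is fixed (tools, system, messages) regardless of JSON key order.
    blocks = [*request.get("tools", []), *request.get("system", [])]
    for message in request["messages"]:
        blocks.extend(message["content"])  # Assumes content is a list of blocks.
    marked = [i for i, block in enumerate(blocks) if "cache_control" in block]
    return blocks[: marked[-1] + 1] if marked else []


request = {
    "messages": [
        {"role": "user", "content": [{"type": "text", "text": "Summarize chapter 1."}]}
    ],
    "system": [
        {
            "type": "text",
            "text": "You analyze literary works.",
            "cache_control": {"type": "ephemeral"},
        }
    ],
    # Hypothetical tool definition.
    "tools": [{"name": "lookup_book", "input_schema": {"type": "object"}}],
}

prefix = cached_prefix(request)
print(len(prefix))  # 2: the tool definition and the system block
```

The tool definition has no `cache_control` of its own, but it is part of the prefix because it precedes the marked system block.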

***

## Pricing

Prompt caching has its own pricing. The following table shows the price per million tokens for each supported model:

| Model | Base input tokens | 5m cache writes | 1h cache writes | Cache hits and refreshes | Output tokens |
| :---- | :---- | :---- | :---- | :---- | :---- |
| Claude Fable 5.2 | $8 / MTok | $10 / MTok | $16 / MTok | $0.20 / MTok<sup>1</sup> | $40 / MTok |
| Claude Mythos 5.2 ([limited availability](https://support.claude.com/articles/14604842)) | $8 / MTok | $10 / MTok | $16 / MTok | $0.20 / MTok<sup>1</sup> | $40 / MTok |
| Claude Fable 5.1 | $10 / MTok | $12.50 / MTok | $20 / MTok | $0.25 / MTok<sup>1</sup> | $50 / MTok |
| Claude Mythos 5.1 ([limited availability](https://support.claude.com/articles/14604842)) | $10 / MTok | $12.50 / MTok | $20 / MTok | $0.25 / MTok<sup>1</sup> | $50 / MTok |
| Claude Fable 5 | $10 / MTok | $12.50 / MTok | $20 / MTok | $1 / MTok | $50 / MTok |
| Claude Mythos 5 ([limited availability](https://support.claude.com/articles/14604842)) | $10 / MTok | $12.50 / MTok | $20 / MTok | $1 / MTok | $50 / MTok |
| Claude Opus 5.6 | $4 / MTok | $5 / MTok | $8 / MTok | $0.20 / MTok<sup>2</sup> | $20 / MTok |
| Claude Opus 5.5 | $4 / MTok | $5 / MTok | $8 / MTok | $0.20 / MTok<sup>2</sup> | $20 / MTok |
| Claude Opus 5 | $5 / MTok | $6.25 / MTok | $10 / MTok | $0.50 / MTok | $25 / MTok |
| Claude Opus 4.8 | $5 / MTok | $6.25 / MTok | $10 / MTok | $0.50 / MTok | $25 / MTok |
| Claude Opus 4.7 | $5 / MTok | $6.25 / MTok | $10 / MTok | $0.50 / MTok | $25 / MTok |
| Claude Opus 4.6 | $5 / MTok | $6.25 / MTok | $10 / MTok | $0.50 / MTok | $25 / MTok |
| Claude Opus 4.5 | $5 / MTok | $6.25 / MTok | $10 / MTok | $0.50 / MTok | $25 / MTok |
| Claude Opus 4.1 ([retired, except on Claude Models on Google Cloud (Google managed) and Bedrock](https://platform.claude.com/docs/en/about-claude/model-deprecations)) | $15 / MTok | $18.75 / MTok | $30 / MTok | $1.50 / MTok | $75 / MTok |
| Claude Opus 4 ([retired, except on Claude Models on Google Cloud (Google managed)](https://platform.claude.com/docs/en/about-claude/model-deprecations)) | $15 / MTok | $18.75 / MTok | $30 / MTok | $1.50 / MTok | $75 / MTok |
| Claude Sonnet 5.6 | $2 / MTok | $2.50 / MTok | $4 / MTok | $0.10 / MTok<sup>2</sup> | $10 / MTok |
| Claude Sonnet 5.5 | $2 / MTok | $2.50 / MTok | $4 / MTok | $0.10 / MTok<sup>2</sup> | $10 / MTok |
| Claude Sonnet 5 | $2 / MTok | $2.50 / MTok | $4 / MTok | $0.20 / MTok | $10 / MTok |
| Claude Sonnet 4.6 | $3 / MTok | $3.75 / MTok | $6 / MTok | $0.30 / MTok | $15 / MTok |
| Claude Sonnet 4.5 ([retired, except on Amazon Bedrock (bedrock-runtime)](https://platform.claude.com/docs/en/about-claude/model-deprecations)) | $3 / MTok | $3.75 / MTok | $6 / MTok | $0.30 / MTok | $15 / MTok |
| Claude Sonnet 4 ([retired, except on Claude Models on Google Cloud (Google managed)](https://platform.claude.com/docs/en/about-claude/model-deprecations)) | $3 / MTok | $3.75 / MTok | $6 / MTok | $0.30 / MTok | $15 / MTok |
| Claude Haiku 5.5 (for prompts up to 100,000 tokens) | $0.10 / MTok | $0.125 / MTok | $0.20 / MTok | $0.01 / MTok | $0.50 / MTok |
| Claude Haiku 5.5 (for prompts over 100,000 tokens) | $0.50 / MTok | $0.625 / MTok | $1 / MTok | $0.05 / MTok | $2.50 / MTok |
| Claude Haiku 4.5 | $1 / MTok | $1.25 / MTok | $2 / MTok | $0.10 / MTok | $5 / MTok |

*<sup>1 Cache hits and refreshes on Claude Fable 5.2, Claude Mythos 5.2, Claude Fable 5.1, and Claude Mythos 5.1 are priced at 0.025x the base input price.</sup>*

*<sup>2 Cache hits and refreshes on Claude Opus 5.6, Claude Opus 5.5, Claude Sonnet 5.6, and Claude Sonnet 5.5 are priced at 0.05x the base input price.</sup>*

*<sup>All other models use the standard 0.1x multiplier.</sup>*

<Note>
  The preceding table reflects the following pricing multipliers for prompt caching:

  * Cache write tokens with a 5-minute TTL cost 1.25 times the base input token price.
  * Cache write tokens with a 1-hour TTL cost 2 times the base input token price.
  * Cache read tokens cost 0.1 times the base input token price (see the table footnotes for per-model exceptions).

  These multipliers stack with other pricing modifiers such as the Batch API discount, [long context pricing](https://platform.claude.com/docs/en/about-claude/pricing#long-context-pricing), and data residency. On a model priced by prompt length, cache reads and cache writes count toward a request’s prompt length. See [Pricing](https://platform.claude.com/docs/en/about-claude/pricing) for full details.
</Note>
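
The multipliers let you derive a table row from the base price and estimate how many cache reads recover the extra cost of a write. This is a minimal sketch: both helper functions are hypothetical, every read is assumed to land within the TTL, and other pricing modifiers are ignored.

```python
from decimal import Decimal


def cache_prices(base: str, read_multiplier: str = "0.1") -> dict[str, Decimal]:
    """Hypothetical helper: derive cache prices per MTok from the base input price."""
    base_price = Decimal(base)
    return {
        "write_5m": base_price * Decimal("1.25"),
        "write_1h": base_price * 2,
        "read": base_price * Decimal(read_multiplier),
    }


def reads_to_break_even(write_multiplier: str, read_multiplier: str) -> int:
    """Hypothetical helper: fewest reads after which caching beats not caching."""
    write, read = Decimal(write_multiplier), Decimal(read_multiplier)
    reads = 1
    # Assumption: every follow-up request is a cache hit.
    # Cached cost is one write plus the reads; uncached cost is 1x per request.
    while write + reads * read >= 1 + reads:
        reads += 1
    return reads


# Claude Opus 5.6: $4 / MTok base input price, 0.05x read multiplier.
print(cache_prices("4", "0.05"))
# {'write_5m': Decimal('5.00'), 'write_1h': Decimal('8'), 'read': Decimal('0.20')}
print(reads_to_break_even("1.25", "0.1"))  # 1
print(reads_to_break_even("2", "0.1"))  # 2
```

Under these assumptions, a 5-minute write pays for itself after one read and a 1-hour write after two.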

***

## Supported models

Prompt caching (both automatic and explicit) is supported on all [active Claude models](https://platform.claude.com/docs/en/models/overview).

***

## Automatic caching

Automatic caching enables prompt caching with one field. Instead of placing `cache_control` on individual content blocks, add a single `cache_control` field at the top level of your request body. The system automatically applies the cache breakpoint to the last cacheable block.

<CodeGroup>
  ```bash cURL
  curl https://api.anthropic.com/v1/messages \
    -H "content-type: application/json" \
    -H "x-api-key: $ANTHROPIC_API_KEY" \
    -H "anthropic-version: 2026-10-21" \
    -d '{
      "model": "claude-opus-5-6",
      "max_tokens": 1024,
      "cache_control": {"type": "ephemeral"},
      "system": "You are a helpful assistant that remembers our conversation.",
      "messages": [
        {"role": "user", "content": "My name is Alex. I work on machine learning."},
        {"role": "assistant", "content": "Nice to meet you, Alex! How can I help with your ML work today?"},
        {"role": "user", "content": "What did I say I work on?"}
      ]
    }'
  ```

  ```bash CLI
  ant messages create <<'YAML'
  model: claude-opus-5-6
  max_tokens: 1024
  cache_control:
    type: ephemeral
  system: You are a helpful assistant that remembers our conversation.
  messages:
    - role: user
      content: My name is Alex. I work on machine learning.
    - role: assistant
      content: Nice to meet you, Alex! How can I help with your ML work today?
    - role: user
      content: What did I say I work on?
  YAML
  ```

  ```python Python
  import anthropic

  client = anthropic.Anthropic()

  response = client.messages.create(
      model="claude-opus-5-6",
      max_tokens=1024,
      cache_control={"type": "ephemeral"},
      system="You are a helpful assistant that remembers our conversation.",
      messages=[
          {"role": "user", "content": "My name is Alex. I work on machine learning."},
          {
              "role": "assistant",
              "content": "Nice to meet you, Alex! How can I help with your ML work today?",
          },
          {"role": "user", "content": "What did I say I work on?"},
      ],
  )
  print(response.usage.model_dump_json())
  ```

  ```typescript TypeScript
  import Anthropic from "@anthropic-ai/sdk";

  const client = new Anthropic();

  const response = await client.messages.create({
    model: "claude-opus-5-6",
    max_tokens: 1024,
    cache_control: { type: "ephemeral" },
    system: "You are a helpful assistant that remembers our conversation.",
    messages: [
      { role: "user", content: "My name is Alex. I work on machine learning." },
      {
        role: "assistant",
        content: "Nice to meet you, Alex! How can I help with your ML work today?"
      },
      { role: "user", content: "What did I say I work on?" }
    ]
  });
  console.log(response.usage);
  ```

  ```csharp C#
  using Anthropic;
  using Anthropic.Models.Messages;

  AnthropicClient client = new();

  var parameters = new MessageCreateParams
  {
      Model = Model.ClaudeOpus5_6,
      MaxTokens = 1024,
      CacheControl = new CacheControlEphemeral(),
      System = "You are a helpful assistant that remembers our conversation.",
      Messages =
      [
          new UserMessageParam { Content = "My name is Alex. I work on machine learning." },
          new AssistantMessageParam
          {
              Content = "Nice to meet you, Alex! How can I help with your ML work today?"
          },
          new UserMessageParam { Content = "What did I say I work on?" }
      ]
  };

  var message = await client.Messages.Create(parameters);
  Console.WriteLine(message.Usage);
  ```

  ```go Go
  package main

  import (
  	"context"
  	"fmt"
  	"log"

  	"github.com/anthropics/anthropic-sdk-go/v2"
  )

  func main() {
  	client := anthropic.NewClient()

  	response, err := client.Messages.New(context.TODO(), anthropic.MessageNewParams{
  		Model:        anthropic.ModelClaudeOpus5_6,
  		MaxTokens:    1024,
  		CacheControl: anthropic.NewCacheControlEphemeralParam(),
  		System: []anthropic.TextBlockParam{
  			{Text: "You are a helpful assistant that remembers our conversation."},
  		},
  		Messages: []anthropic.MessageParam{
  			anthropic.NewUserMessage(anthropic.NewTextBlock("My name is Alex. I work on machine learning.")),
  			anthropic.NewAssistantMessage(anthropic.NewTextBlock("Nice to meet you, Alex! How can I help with your ML work today?")),
  			anthropic.NewUserMessage(anthropic.NewTextBlock("What did I say I work on?")),
  		},
  	})
  	if err != nil {
  		log.Fatal(err)
  	}
  	fmt.Println(response.Usage.RawJSON())
  }
  ```

  ```java Java
  import com.anthropic.models.messages.CacheControlEphemeral;
  // ...
  void main() {
      AnthropicClient client = AnthropicOkHttpClient.fromEnv();

      MessageCreateParams params = MessageCreateParams.builder()
          .model(Model.CLAUDE_OPUS_5_6)
          .maxTokens(1024)
          .cacheControl(CacheControlEphemeral.builder().build())
          .system("You are a helpful assistant that remembers our conversation.")
          .addUserMessage("My name is Alex. I work on machine learning.")
          .addAssistantMessage("Nice to meet you, Alex! How can I help with your ML work today?")
          .addUserMessage("What did I say I work on?")
          .build();

      Message message = client.messages().create(params);
      IO.println(message.usage());
  }
  ```

  ```php PHP
  use Anthropic\Messages\CacheControlEphemeral;
  use Anthropic\Messages\Model;
  // ...
  $client = new Client();

  $response = $client->messages->create(
      maxTokens: 1024,
      messages: [
          ['role' => 'user', 'content' => 'My name is Alex. I work on machine learning.'],
          ['role' => 'assistant', 'content' => 'Nice to meet you, Alex! How can I help with your ML work today?'],
          ['role' => 'user', 'content' => 'What did I say I work on?'],
      ],
      model: Model::CLAUDE_OPUS_5_6,
      cacheControl: CacheControlEphemeral::with(),
      system: 'You are a helpful assistant that remembers our conversation.',
  );
  echo json_encode($response->usage);
  ```

  ```ruby Ruby
  require "anthropic"

  client = Anthropic::Client.new

  response = client.messages.create(
    model: Anthropic::Model::CLAUDE_OPUS_5_6,
    max_tokens: 1024,
    cache_control: {type: "ephemeral"},
    system_: "You are a helpful assistant that remembers our conversation.",
    messages: [
      {role: "user", content: "My name is Alex. I work on machine learning."},
      {role: "assistant", content: "Nice to meet you, Alex! How can I help with your ML work today?"},
      {role: "user", content: "What did I say I work on?"}
    ]
  )
  puts response.usage
  ```

  ```rust Rust
  let client = Client::from_env()?;

  let messages = [
      MessageParam::user("My name is Alex. I work on machine learning."),
      MessageParam::assistant("Nice to meet you, Alex! How can I help with your ML work today?"),
      MessageParam::user("What did I say I work on?"),
  ];
  let params = MessageCreateParams::builder()
      .model(Model::ClaudeOpus5_6)
      .max_tokens(1024)
      .messages(messages)
      .cache_control(CacheControl::ephemeral())
      .system("You are a helpful assistant that remembers our conversation.")
      .build();
  let response = client.messages().create(params).await?;
  println!("{}", serde_json::to_string(&response.usage)?);
  ```
</CodeGroup>

### How automatic caching works in multi-turn conversations

With automatic caching, the cache breakpoint moves forward as the conversation grows. Each new request reads previously cached content from the cache and writes the new content, up to the last cacheable block.

| Request | Content | Cache behavior |
| ----- | ----- | ----- |
| Request 1 | System<br />+ User(1) + Asst(1)<br />+ **User(2)** ◀ cache | Everything written to cache |
| Request 2 | System<br />+ User(1) + Asst(1)<br />+ User(2) + Asst(2)<br />+ **User(3)** ◀ cache | System through User(2) read from cache;<br />Asst(2) + User(3) written to cache |
| Request 3 | System<br />+ User(1) + Asst(1)<br />+ User(2) + Asst(2)<br />+ User(3) + Asst(3)<br />+ **User(4)** ◀ cache | System through User(3) read from cache;<br />Asst(3) + User(4) written to cache |

Because the breakpoint lands on the last cacheable block of each request, you don’t need to update any `cache_control` markers as the conversation grows.
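
In code, this pattern can be a turn function that only appends to the history. This is a minimal sketch, assuming `client` is an `anthropic.Anthropic()` instance. The `chat_turn` helper is hypothetical, and the conversation must reach the model's minimum cacheable length before any caching occurs.

```python
SYSTEM = "You are a helpful assistant that remembers our conversation."


def chat_turn(client, messages: list[dict], user_text: str):
    """Hypothetical helper: send one turn and extend the history in place."""
    messages.append({"role": "user", "content": user_text})
    # Assumption: client is an anthropic.Anthropic() instance.
    response = client.messages.create(
        model="claude-opus-5-6",
        max_tokens=1024,
        cache_control={"type": "ephemeral"},  # Same field on every turn.
        system=SYSTEM,
        messages=messages,
    )
    # Append the reply unchanged so the next request shares this prefix.
    messages.append({"role": "assistant", "content": response.content})
    return response.usage
```

Call `chat_turn(client, history, text)` with the same `history` list on each turn. Editing an earlier message changes the prefix from that point on, so keep the history append-only.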

### TTL support

By default, automatic caching uses a 5-minute TTL. You can specify a 1-hour TTL at 2x the base input token price:

```json
{ "cache_control": { "type": "ephemeral", "ttl": "1h" } }
```

### Combining with block-level caching

Automatic caching is compatible with [explicit cache breakpoints](https://platform.claude.com/docs/en/build-with-claude/prompt-caching#explicit-cache-breakpoints). When used together, the automatic cache breakpoint uses one of the 4 available breakpoint slots.

For example, use an explicit breakpoint to cache your system prompt while automatic caching handles the conversation:

```json
{
  "model": "claude-opus-5-6",
  "max_tokens": 1024,
  "cache_control": { "type": "ephemeral" },
  "system": [
    {
      "type": "text",
      "text": "You are a helpful assistant.",
      "cache_control": { "type": "ephemeral" }
    }
  ],
  "messages": [{ "role": "user", "content": "What are the key terms?" }]
}
```

### What stays the same

Automatic caching uses the same underlying infrastructure as explicit breakpoints. Pricing, minimum token thresholds, context ordering requirements, and the 20-block lookback window apply in the same way.

### Edge cases

* If the last block already has an explicit `cache_control` with the same TTL, automatic caching is a no-op.
* If the last block has an explicit `cache_control` with a different TTL, the API returns a 400 error.
* If 4 explicit block-level breakpoints already exist, the API returns a 400 error (no slots left for automatic caching).
* If the last block is not eligible as an automatic cache breakpoint target, the system silently walks backward to find the nearest eligible block. If none is found, caching is skipped.
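
These edge cases can be sketched as a decision function. It is a local model, not the API's logic: the `resolve_auto_breakpoint` helper and the `eligible` flag are hypothetical, and `ValueError` stands in for a 400 error.

```python
MAX_BREAKPOINTS = 4


def resolve_auto_breakpoint(blocks: list[dict], ttl: str = "5m"):
    """Hypothetical helper: index of the automatic breakpoint, or None if none is added."""
    if blocks and "cache_control" in blocks[-1]:
        if blocks[-1]["cache_control"].get("ttl", "5m") == ttl:
            return None  # Same TTL: automatic caching is a no-op.
        raise ValueError("400: TTL conflicts with the last block's cache_control")

    if sum("cache_control" in block for block in blocks) >= MAX_BREAKPOINTS:
        raise ValueError("400: no breakpoint slot left for automatic caching")

    # Walk backward to the nearest eligible block.
    for index in range(len(blocks) - 1, -1, -1):
        if blocks[index].get("eligible", True):  # Hypothetical flag, not an API field.
            return index
    return None  # No eligible block: caching is skipped.


print(resolve_auto_breakpoint([{}, {}, {"eligible": False}]))  # 1
print(resolve_auto_breakpoint([{"cache_control": {"type": "ephemeral"}}]))  # None
```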

<Note>
  Automatic caching is available on every platform except [Amazon Bedrock (`bedrock-runtime`)](https://platform.claude.com/docs/en/build-with-claude/claude-on-amazon-bedrock-legacy). There, the API returns a 400 error for a top-level `cache_control` field, so use [explicit cache breakpoints](https://platform.claude.com/docs/en/build-with-claude/prompt-caching#explicit-cache-breakpoints) instead.
</Note>

***

## Explicit cache breakpoints

You can also place `cache_control` directly on individual content blocks. This is useful when sections of your prompt change at different frequencies, or when you need fine-grained control over exactly what gets cached.

### Structuring your prompt

Place static content (tool definitions, system instructions, context, examples) at the beginning of your prompt. Mark the end of the reusable content for caching using the `cache_control` parameter.

Cache prefixes are created in the following order: `tools`, `system`, then `messages`. This order forms a hierarchy where each level builds upon the previous ones.
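
A running hash is one way to picture this hierarchy. The following sketch assumes SHA-256 over JSON as a stand-in for the real prefix hash, and the helper names and sample content are hypothetical.

```python
import hashlib
import json


def level_hashes(tools: list, system: str, messages: list) -> dict[str, str]:
    """Hypothetical helper: cumulative hash at the end of each level."""
    digest = hashlib.sha256()  # Assumption: illustrative hash function.
    hashes = {}
    for name, content in (("tools", tools), ("system", system), ("messages", messages)):
        digest.update(json.dumps(content).encode())
        hashes[name] = digest.hexdigest()  # Covers this level and all earlier ones.
    return hashes


def unchanged_levels(before: dict[str, str], after: dict[str, str]) -> list[str]:
    return [name for name in before if before[name] == after[name]]


base = level_hashes(["search"], "Be concise.", ["Hello"])
new_message = level_hashes(["search"], "Be concise.", ["Goodbye"])
new_system = level_hashes(["search"], "Be detailed.", ["Hello"])
new_tools = level_hashes(["search", "fetch"], "Be concise.", ["Hello"])

print(unchanged_levels(base, new_message))  # ['tools', 'system']
print(unchanged_levels(base, new_system))  # ['tools']
print(unchanged_levels(base, new_tools))  # []
```

A change at one level alters the hash for that level and every later one, which is why the most stable content belongs first.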

#### How automatic prefix checking works

You can place a single cache breakpoint at the end of your static content, and the system finds the longest prefix within the lookback window that a prior request already wrote to the cache. Understanding how this works helps you decide where to place breakpoints.

**Three core principles:**

1. **Cache writes occur only at your breakpoint.** Marking a block with `cache_control` writes exactly one cache entry: a hash of the prefix ending at that block. The system does not write entries for any earlier position. Because the hash is cumulative, covering everything up to and including the breakpoint, changing any block at or before the breakpoint produces a different hash on the next request.

2. **Cache reads look backward for entries that prior requests wrote.** On each request the system computes the prefix hash at your breakpoint and checks for a matching cache entry. If none exists, it walks backward one block at a time, checking whether the prefix hash at each earlier position matches something already in the cache. It is looking for prior writes, not for stable content.

3. **The lookback window is 20 blocks.** The system checks at most 20 positions for each breakpoint, counting the breakpoint itself as the first. If the system finds no matching entry in that window, checking stops (or resumes from the next explicit breakpoint, if any). On the Claude API, a run of consecutive `tool_use` blocks counts as one position, and so does a run of consecutive `tool_result` blocks, so a turn with many parallel tool calls doesn’t push the previous request’s entry out of the window on its own.
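
To estimate how much of the window a turn uses on the Claude API, count positions rather than blocks. This is a minimal sketch: the `count_positions` helper and the sample turn are hypothetical, and every other block type is assumed to count as one position.

```python
from itertools import groupby

COLLAPSED_TYPES = {"tool_use", "tool_result"}


def count_positions(block_types: list[str]) -> int:
    """Hypothetical helper: lookback positions used by a sequence of blocks."""
    positions = 0
    for block_type, run in groupby(block_types):
        # A run of tool_use or tool_result blocks counts once.
        # Assumption: all other blocks count individually.
        positions += 1 if block_type in COLLAPSED_TYPES else len(list(run))
    return positions


# Hypothetical turn with 12 parallel tool calls.
turn = ["text"] + ["tool_use"] * 12 + ["tool_result"] * 12 + ["text"]
print(len(turn), count_positions(turn))  # 26 4
```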

**Example: Lookback in a growing conversation**

You append new blocks each turn and set `cache_control` on the final block of each request:

* **Turn 1:** 10 blocks, breakpoint on block 10. No prior cache entries exist. The system writes an entry at block 10.
* **Turn 2:** 15 blocks, breakpoint on block 15. Block 15 has no entry, so the system walks back to block 10 and finds the turn-1 entry. Cache hit at block 10. The system processes only blocks 11 through 15 fresh and writes a new entry at block 15.
* **Turn 3:** 35 blocks, breakpoint on block 35. The system checks 20 positions (blocks 35 through 16) and finds nothing. The turn-2 entry at block 15 is one position outside the window, so there is no cache hit. Adding a second breakpoint at block 15 starts a second lookback window there, which finds the turn-2 entry.
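
The three turns can be reproduced with a small simulation of the write and lookback rules. This is a sketch rather than the service's implementation: the helper names, the SHA-256 hash, and the in-memory set are assumptions, each block counts as one position, and expiry is ignored.

```python
import hashlib
import json

LOOKBACK = 20


def prefix_hash(blocks: list[str], end: int) -> str:
    # Assumption: illustrative hash of blocks 1 through `end`.
    return hashlib.sha256(json.dumps(blocks[:end]).encode()).hexdigest()


def send(cache: set[str], blocks: list[str], breakpoints: list[int]):
    """Hypothetical helper: return the block number of the cache hit, or None."""
    hit = None
    for point in sorted(breakpoints, reverse=True):
        # The breakpoint itself is the first of at most 20 positions checked.
        window = range(point, max(point - LOOKBACK, 0), -1)
        hit = next((p for p in window if prefix_hash(blocks, p) in cache), None)
        if hit is not None:
            break
    # Entries are written only at breakpoints.
    cache.update(prefix_hash(blocks, point) for point in breakpoints)
    return hit


conversation = [f"block {n}" for n in range(1, 36)]
cache: set[str] = set()
turn_1 = send(cache, conversation[:10], [10])
turn_2 = send(cache, conversation[:15], [15])
# Copy the cache so both turn-3 variants start from the same state.
turn_3_single = send(set(cache), conversation, [35])
turn_3_double = send(set(cache), conversation, [15, 35])
print(turn_1, turn_2, turn_3_single, turn_3_double)  # None 10 None 15
```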

**Common mistake: Breakpoint on content that changes every request**

Your prompt has a large static system context (blocks 1 through 5) followed by a per-request block containing a timestamp and the user message (block 6). You set `cache_control` on block 6:

* **Request 1:** Cache write at block 6. The hash includes the timestamp.
* **Request 2:** The timestamp differs, so the prefix hash at block 6 differs. The lookback walks through blocks 5, 4, 3, 2, and 1, but the system never wrote an entry at any of those positions. No cache hit. You pay for a fresh cache write on every request and never get a read.

The lookback does not find stable content behind your breakpoint and cache it. It finds entries that prior requests already wrote, and writes occur only at breakpoints. Move `cache_control` to block 5, the last block that stays the same across requests, and every subsequent request reads the cached prefix. [Automatic caching](https://platform.claude.com/docs/en/build-with-claude/prompt-caching#automatic-caching) has the same problem: it places the breakpoint on the last cacheable block, which in this structure is the one that changes every request, so use an explicit breakpoint on block 5 instead.

**Key takeaway:** Place `cache_control` on the last block whose prefix is identical across the requests you want to share a cache. In a growing conversation the final block works as long as each turn adds fewer than 20 blocks: earlier content never changes, so the next request’s lookback finds the prior write. For a prompt with a varying suffix (timestamps, per-request context, the incoming message), place the breakpoint at the end of the static prefix, not on the varying block.
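
For a prompt with a varying suffix, the request body might look like the following sketch. The `build_request` helper, the placeholder context, and the sample questions are hypothetical, and the real context must meet the model's minimum cacheable length.

```python
# Hypothetical placeholder for a large, unchanging system context.
STATIC_CONTEXT = "Product manual and support policies go here."


def build_request(question: str, timestamp: str) -> dict:
    """Hypothetical helper: cache the static prefix, leave the suffix uncached."""
    return {
        "model": "claude-opus-5-6",
        "max_tokens": 1024,
        "system": [
            {
                "type": "text",
                "text": STATIC_CONTEXT,
                # Breakpoint on the last block that never changes.
                "cache_control": {"type": "ephemeral"},
            }
        ],
        # The timestamp comes after the breakpoint, so it is outside the cached prefix.
        "messages": [
            {"role": "user", "content": f"Current time: {timestamp}\n\n{question}"}
        ],
    }


first = build_request("How do I reset it?", "09:00")
second = build_request("Is it waterproof?", "09:02")
print(first["system"] == second["system"])  # True
print(first["messages"] == second["messages"])  # False
```

You can pass the result to the Python SDK as `client.messages.create(**first)`.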

#### When to use multiple breakpoints

You can define up to 4 cache breakpoints if you want to:

* Cache different sections that change at different frequencies (for example, tools rarely change, but context updates daily)
* Have more control over exactly what gets cached
* Ensure a cache hit when a growing conversation pushes your breakpoint 20 or more blocks past the last cache write

<Note>
  **Important limitation:** The lookback can only find entries that earlier requests already wrote. If a growing conversation pushes your breakpoint 20 or more blocks past the last write, the lookback window misses that entry. To avoid this, add a second breakpoint at an earlier position from the start, so an entry already exists there when you need it.
</Note>
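
One possible layout gives each section that changes at a different rate its own breakpoint. This is a minimal sketch: the helpers, the `search_docs` tool, and the sample text are hypothetical, and `tools` is assumed to be non-empty.

```python
def mark(block: dict) -> dict:
    """Hypothetical helper: copy a block and add a cache breakpoint."""
    return {**block, "cache_control": {"type": "ephemeral"}}


def text(value: str) -> dict:
    return {"type": "text", "text": value}


def build_request(tools, instructions, daily_context, history, question) -> dict:
    return {
        "model": "claude-opus-5-6",
        "max_tokens": 1024,
        # Breakpoint 1: tools, which rarely change. Assumes tools is non-empty.
        "tools": tools[:-1] + [mark(tools[-1])],
        "system": [
            mark(text(instructions)),  # Breakpoint 2: stable instructions.
            mark(text(daily_context)),  # Breakpoint 3: context updated daily.
        ],
        # Breakpoint 4: the end of the growing conversation.
        "messages": history + [{"role": "user", "content": [mark(text(question))]}],
    }


request = build_request(
    tools=[{"name": "search_docs", "input_schema": {"type": "object"}}],  # Hypothetical.
    instructions="Answer from the provided documents.",
    daily_context="Today's documents go here.",
    history=[],
    question="What changed today?",
)
```

When the daily context changes, the entries for the tools and instructions can still be read. This layout uses all 4 slots, leaving none for automatic caching.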

### Understanding cache breakpoint costs

**Cache breakpoints themselves don’t add any cost.** You are only charged for:

* **Cache writes:** When new content is written to the cache (25 percent more than the base input token price for the 5-minute TTL, 100 percent more for the 1-hour TTL)
* **Cache reads:** When cached content is used (10 percent of base input token price, with [per-model exceptions](https://platform.claude.com/docs/en/build-with-claude/prompt-caching#pricing))
* **Regular input tokens:** For any uncached content

Adding more `cache_control` breakpoints doesn’t increase your costs, because charges depend only on which content is written, read, or left uncached. Breakpoints control which sections can be cached independently.
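
The three charges add up to a request's input cost. This is a minimal sketch, assuming `input_tokens` in the usage object counts only uncached tokens and that all writes use one TTL. The `input_cost` helper and the token counts are hypothetical.

```python
def input_cost(
    usage: dict[str, int],
    base_price_per_mtok: float,
    write_multiplier: float = 1.25,  # 5-minute TTL; use 2.0 for 1 hour.
    read_multiplier: float = 0.1,  # Lower on some models; see Pricing.
) -> float:
    """Hypothetical helper: input cost of one request in dollars."""
    weighted_tokens = (
        usage["input_tokens"]  # Assumption: uncached tokens only.
        + write_multiplier * usage["cache_creation_input_tokens"]
        + read_multiplier * usage["cache_read_input_tokens"]
    )
    return weighted_tokens * base_price_per_mtok / 1_000_000


# Hypothetical 10,000-token prefix and 200-token suffix on Claude Sonnet 4.6 ($3 / MTok).
write = {"input_tokens": 200, "cache_creation_input_tokens": 10_000, "cache_read_input_tokens": 0}
read = {"input_tokens": 200, "cache_creation_input_tokens": 0, "cache_read_input_tokens": 10_000}
print(f"{input_cost(write, 3):.4f}")  # 0.0381
print(f"{input_cost(read, 3):.4f}")  # 0.0036
```

The number of breakpoints does not appear in the formula, only the token counts do.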

***

## Caching strategies and considerations

### Cache limitations

Each model has a minimum cacheable prompt length. These minimums apply wherever the model is available on the Claude API, [Claude Platform on AWS](https://platform.claude.com/docs/en/build-with-claude/claude-platform-on-aws), [Claude Models on Google Cloud (Google managed)](https://platform.claude.com/docs/en/build-with-claude/claude-models-on-google-cloud/google-managed), and [Claude in Microsoft Foundry](https://platform.claude.com/docs/en/build-with-claude/claude-in-microsoft-foundry):

| Minimum prompt length | Models |
| ----- | ----- |
| 512 tokens | Claude Fable 5.2, Claude Fable 5.1, Claude Fable 5<br />[Claude Mythos 5.2](https://platform.claude.com/docs/en/models/mythos-5-2/overview), [Claude Mythos 5.1](https://platform.claude.com/docs/en/models/mythos-5-1/overview), [Claude Mythos 5](https://platform.claude.com/docs/en/models/mythos-5/overview)<br />Claude Opus 5.6, Claude Opus 5.5, Claude Opus 5<br />Claude Sonnet 5.6, Claude Sonnet 5.5<br />Claude Haiku 5.5 |
| 1,024 tokens | Claude Opus 4.8, Claude Opus 4.1<br />Claude Sonnet 5, Claude Sonnet 4.6 |
| 2,048 tokens | [Claude Mythos Preview](https://anthropic.com/glasswing)<br />Claude Opus 4.7 |
| 4,096 tokens | Claude Opus 4.6, Claude Opus 4.5<br />Claude Haiku 4.5 |

Claude Opus 4.5 is deprecated on the Claude API and the other [Anthropic-operated platforms](https://platform.claude.com/docs/en/about-claude/model-deprecations#overview). Claude Opus 4.1 is retired on those platforms. Claude Models on Google Cloud (Google managed) and Amazon Bedrock set their own retirement schedules.

AWS operates [Amazon Bedrock (`bedrock-mantle`)](https://platform.claude.com/docs/en/build-with-claude/claude-in-amazon-bedrock). For the minimums, failure behavior, and usage field names on Amazon Bedrock, see the [Bedrock prompt caching documentation](https://docs.aws.amazon.com/bedrock/latest/userguide/prompt-caching.html).

#### Prompts below the minimum

The API processes a prompt below the minimum without caching it, even if you mark it for caching, and returns no error. To check, read the [response usage fields](https://platform.claude.com/docs/en/build-with-claude/prompt-caching#tracking-cache-performance). If `cache_creation_input_tokens` (java, php: `cacheCreationInputTokens`; csharp, go: `CacheCreationInputTokens`) and `cache_read_input_tokens` (java, php: `cacheReadInputTokens`; csharp, go: `CacheReadInputTokens`) are both 0, the prompt wasn’t cached, likely because it’s too short.
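Because there is no error to catch, a small check on the usage fields can surface this case. This minimal sketch assumes `usage` is available as a plain dictionary; the `cache_status` helper, its labels, and the sample counts are hypothetical.

```python
def cache_status(usage: dict) -> str:
    """Hypothetical helper: classify a response by its cache usage fields."""
    written = usage.get("cache_creation_input_tokens") or 0
    read = usage.get("cache_read_input_tokens") or 0
    if written == 0 and read == 0:
        return "not cached"  # Likely below the model's minimum length
    if read == 0:
        return "write"
    return "read and write" if written else "read"


# Assumption: illustrative usage for a prompt that was too short to cache.
short_usage = {"cache_creation_input_tokens": 0, "cache_read_input_tokens": 0}
print(cache_status(short_usage))  # not cached
```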

If a prompt that you reuse often is slightly too short, consider expanding it to reach the minimum. Cache reads cost much less than uncached input tokens, so the longer prompt can cost less overall.
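One way to estimate whether expanding pays off is to count how many requests it takes for the cached version to become cheaper. This sketch assumes the 5-minute rates (1.25 times base for the write, 0.10 times base for reads) and that every request after the first is a hit; `break_even_requests` and the token counts are hypothetical.

```python
from typing import Optional


def break_even_requests(short_len: int, minimum: int, limit: int = 1000) -> Optional[int]:
    """Hypothetical helper: first request count at which the expanded prompt is cheaper."""
    for n in range(1, limit + 1):
        uncached_cost = n * short_len
        # Assumption: one cache write, then n - 1 cache reads within the TTL.
        cached_cost = 1.25 * minimum + (n - 1) * 0.10 * minimum
        if cached_cost < uncached_cost:
            return n
    return None  # Never cheaper within the limit


print(break_even_requests(short_len=900, minimum=1024))  # 2
print(break_even_requests(short_len=400, minimum=1024))  # 4
```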

#### When a cache entry is available

A cache entry becomes available only after the first response starts. To get cache hits on parallel requests, wait for the first response before you send the rest.
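A minimal sketch of that ordering, assuming an async function that sends one request: `fan_out` is a hypothetical helper, and `fake_send` is a stand-in that imitates the cache instead of calling the API.

```python
import asyncio


async def fan_out(send, questions: list[str]) -> list:
    """Hypothetical helper: send one request first, then the rest in parallel."""
    first, *rest = questions
    first_result = await send(first)  # Creates the cache entry
    rest_results = await asyncio.gather(*(send(q) for q in rest))
    return [first_result, *rest_results]


cache: set[str] = set()


async def fake_send(question: str) -> str:
    """Stand-in for an API call (assumption): the entry appears after a short delay."""
    hit = "shared-prefix" in cache
    await asyncio.sleep(0.01)
    cache.add("shared-prefix")
    return "hit" if hit else "miss"


results = asyncio.run(fan_out(fake_send, ["q1", "q2", "q3"]))
print(results)  # ['miss', 'hit', 'hit']
```

This version waits for the first response to finish, which is simpler than strictly necessary. With streaming, you could release the remaining requests as soon as the first response starts.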

An entry has a 5-minute lifetime unless you set the [1-hour duration](https://platform.claude.com/docs/en/build-with-claude/prompt-caching#1-hour-cache-duration). The only supported cache type is `ephemeral`.

### What can be cached

Most blocks in the request can be cached. This includes:

* Tools: Tool definitions in the `tools` array
* System messages: Content blocks in the `system` array
* Text messages: Content blocks in the `messages.content` array, for both user and assistant turns
* Images and documents: Content blocks in the `messages.content` array, in user turns
* Tool use and tool results: Content blocks in the `messages.content` array, in both user and assistant turns

Each of these elements can be cached, either automatically or by marking them with `cache_control`.
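For example, a request body might mark a tool definition, a system block, and a user text block. The `get_weather` tool and the placeholder text are hypothetical, and real content must meet the model’s minimum length before anything is cached.

```python
EPHEMERAL = {"type": "ephemeral"}

request = {
    "model": "claude-opus-5-6",
    "max_tokens": 1024,
    "tools": [
        {
            "name": "get_weather",  # Hypothetical tool
            "description": "Get the current weather for a city.",
            "input_schema": {
                "type": "object",
                "properties": {"city": {"type": "string"}},
                "required": ["city"],
            },
            "cache_control": EPHEMERAL,
        }
    ],
    "system": [
        {"type": "text", "text": "<long instructions>", "cache_control": EPHEMERAL}
    ],
    "messages": [
        {
            "role": "user",
            "content": [
                {"type": "text", "text": "<long context>", "cache_control": EPHEMERAL},
                {"type": "text", "text": "What's the weather in Paris?"},
            ],
        }
    ],
}

# Count the marked blocks; a request can have up to 4 breakpoints.
message_blocks = [block for m in request["messages"] for block in m["content"]]
blocks = request["tools"] + request["system"] + message_blocks
breakpoints = sum("cache_control" in block for block in blocks)
print(breakpoints)  # 3
```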

### What cannot be cached

Although most request blocks can be cached, there are some exceptions:

* Thinking blocks cannot be marked directly with `cache_control`. However, they can be cached alongside other content when they appear in previous assistant turns, and they count as input tokens when read from the cache.

* Sub-content blocks (such as [citations](https://platform.claude.com/docs/en/build-with-claude/citations)) cannot be cached directly. Instead, cache the top-level block.

  For citations, cache the top-level document content blocks that serve as the source material. This lets you use prompt caching and citations together.

* Empty text blocks cannot be cached.
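For citations, the marker goes on the top-level document block, roughly as follows. The `cached_document` helper and the placeholder text are hypothetical, and the plain-text `source` shape is assumed here; check the citations documentation for other document types.

```python
def cached_document(text: str) -> dict:
    """Hypothetical helper: a citable document block with a cache breakpoint."""
    return {
        "type": "document",
        # Assumption: a plain-text document source.
        "source": {"type": "text", "media_type": "text/plain", "data": text},
        "citations": {"enabled": True},
        # The breakpoint sits on the top-level block, not on any citation.
        "cache_control": {"type": "ephemeral"},
    }


message = {
    "role": "user",
    "content": [
        cached_document("<long source document>"),
        {"type": "text", "text": "Summarize the document with citations."},
    ],
}
```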

### What invalidates the cache

Modifications to cached content can invalidate some or all of the cache.

As described in [Structuring your prompt](https://platform.claude.com/docs/en/build-with-claude/prompt-caching#structuring-your-prompt), the cache follows the hierarchy: `tools` → `system` → `messages`. Changes at each level invalidate that level and all subsequent levels.
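One way to picture the hierarchy is as a running hash, where each level’s key also covers every level before it. This is a conceptual model only: the use of SHA-256 over JSON and the helper names are assumptions, not the API’s actual keying scheme.

```python
import hashlib
import json

LEVELS = ("tools", "system", "messages")


def prefix_hashes(request: dict) -> dict:
    """Hypothetical model: one cumulative hash per level."""
    digest = hashlib.sha256()  # Assumption: any cumulative hash shows the same effect
    hashes = {}
    for level in LEVELS:
        digest.update(json.dumps(request[level]).encode())
        hashes[level] = digest.hexdigest()
    return hashes


def invalidated(before: dict, after: dict) -> list[str]:
    """Levels whose cumulative hash changed between two requests."""
    old, new = prefix_hashes(before), prefix_hashes(after)
    return [level for level in LEVELS if old[level] != new[level]]


base = {"tools": ["search"], "system": ["Be brief."], "messages": ["Hi"]}
print(invalidated(base, {**base, "system": ["Be detailed."]}))  # ['system', 'messages']
```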

The following table shows which parts of the cache are invalidated by different types of changes. ✘ indicates that the cache is invalidated, whereas ✓ indicates that the cache remains valid.

| What changes | Tools cache | System cache | Messages cache | Impact |
| ----- | ----- | ----- | ----- | ----- |
| **Tool definitions** | ✘ | ✘ | ✘ | Modifying tool definitions (names, descriptions, parameters) invalidates the entire cache |
| **Web search toggle** | ✓ | ✘ | ✘ | Enabling or disabling web search modifies the system prompt |
| **Citations toggle** | ✓ | ✘ | ✘ | Enabling or disabling citations modifies the system prompt |
| **Speed setting** | ✓ | ✘ | ✘ | Switching between [`speed: "fast"` and standard speed](https://platform.claude.com/docs/en/build-with-claude/fast-mode) invalidates system and message caches |
| **Tool choice** | ✓ | ✓ | ✘ | Changes to the `tool_choice` parameter only affect message blocks |
| **Images** | ✓ | ✓ | ✘ | Adding or removing images anywhere in the prompt affects message blocks |
| **Thinking parameters** | Model-specific | Model-specific | ✘ | The thinking configuration (mode, and `budget_tokens` in extended mode) is rendered into the prompt, so changing it always invalidates message blocks; tool and system caches are also invalidated on models that render the configuration ahead of them. See [Thinking context and caching](https://platform.claude.com/docs/en/build-with-claude/thinking/reference/context-and-caching#prompt-caching). |
| **Effort setting** | Model-specific | Model-specific | ✘ | Changing the [`output_config.effort`](https://platform.claude.com/docs/en/build-with-claude/effort) value can invalidate message blocks, and on some models tool and system caches too (see [Thinking context and caching](https://platform.claude.com/docs/en/build-with-claude/thinking/reference/context-and-caching#prompt-caching)). Setting effort explicitly to the model’s default is equivalent to omitting it and does not invalidate. On models that support [per-message effort](https://platform.claude.com/docs/en/build-with-claude/effort-per-message), an effort change carried in a `role: "system"` message inside `messages` leaves the cached prefix intact. |
| **Non-tool results passed to requests with thinking** | ✓ | ✓ | Model-specific | On Claude Opus 4.5 and later Opus models, Claude Sonnet 4.6 and later Sonnet models, Claude Haiku 5.5, and every Claude Fable and Claude Mythos model, thinking blocks are preserved by default, so the cache remains valid (✓). On other models, all previously cached thinking blocks are stripped from context, and any messages that follow those thinking blocks are removed from the cache (✘). For more details, see [Caching with thinking blocks](https://platform.claude.com/docs/en/build-with-claude/prompt-caching#caching-with-thinking-blocks). |
| **Dropped thinking blocks** | ✓ | ✓ | ✘ | When the API drops a thinking block that isn’t [preserved](https://platform.claude.com/docs/en/build-with-claude/preserved-thinking) on that request, the cached prefix changes from that block’s position onward on that request. Blocks the receiving model can read, passed back unchanged, keep the cache intact. |

#### Change instructions or tools and keep the cache

During a conversation, leave the tools and top-level system prompt as you first sent them, so the cached prefix still matches. To make a change on a [supported model](https://platform.claude.com/docs/en/build-with-claude/mid-conversation-system-messages#feature-availability), append a [mid-conversation system message](https://platform.claude.com/docs/en/build-with-claude/mid-conversation-system-messages) (`{"role": "system"}`):

* **To add an instruction:** Send it as the message’s text.
* **To add a tool or change its definition:** Send the definition in a `tool_addition` block. This needs the `inline-tools-2026-09-15` beta header and a [platform that accepts it](https://platform.claude.com/docs/en/build-with-claude/mid-conversation-system-messages#mid-conversation-tool-changes). [Define tools in a message](https://platform.claude.com/docs/en/build-with-claude/mid-conversation-system-messages#define-tools-in-a-message-beta) has the rules, including when this causes a cache miss.
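A minimal sketch of the first case: the instruction is appended, and everything already sent stays as it was. The `add_instruction` helper and the conversation are hypothetical, and the string `content` and the position after a user turn are assumptions; the mid-conversation system messages page has the exact rules.

```python
import copy


def add_instruction(request: dict, text: str) -> dict:
    """Hypothetical helper: append a system message without editing the prefix."""
    updated = copy.deepcopy(request)
    # Assumption: string content is accepted for a mid-conversation system message.
    updated["messages"].append({"role": "system", "content": text})
    return updated


request = {
    "system": [
        {
            "type": "text",
            "text": "<long instructions>",
            "cache_control": {"type": "ephemeral"},
        }
    ],
    "messages": [
        {"role": "user", "content": "Review this function."},
        {"role": "assistant", "content": "It looks correct."},
        {"role": "user", "content": "Now review the tests."},
    ],
}

updated = add_instruction(request, "Keep answers under 100 words.")
```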

On [models with preserved thinking](https://platform.claude.com/docs/en/build-with-claude/preserved-thinking/prefix-checks#outcomes), editing risks more than a cache miss. If you edit the tools, the system prompt, or an earlier message, a request that sends thinking blocks back can get a 400 error.

Mid-conversation system messages are not available on Claude Sonnet 5. If your model isn’t among the [models that support them](https://platform.claude.com/docs/en/build-with-claude/mid-conversation-system-messages#feature-availability), you can [migrate to one of those models](https://platform.claude.com/docs/en/about-claude/models/migration-guide). Otherwise, edit the system prompt or tools, which invalidates the cache from that level on.

### Tracking cache performance

Monitor cache performance with these fields, found in the response’s `usage` object (or in the `message_start` event if you are [streaming](https://platform.claude.com/docs/en/build-with-claude/streaming)):

* `cache_creation_input_tokens`: Number of tokens written to the cache when creating a new entry
* `cache_read_input_tokens`: Number of tokens retrieved from the cache for this request
* `input_tokens`: Number of input tokens that were not read from or used to create a cache (that is, tokens after the last cache breakpoint)

<Note>
  **Understanding the token breakdown**

  The `input_tokens` field represents only the tokens that come **after the last cache breakpoint** in your request, not all the input tokens you sent.

  To calculate total input tokens:

  ```text wrap
  total_input_tokens = cache_read_input_tokens + cache_creation_input_tokens + input_tokens
  ```

  **By position in the prompt:**

  * `cache_read_input_tokens` = tokens before breakpoint already cached (reads)
  * `cache_creation_input_tokens` = tokens before breakpoint being cached now (writes)
  * `input_tokens` = tokens after your last breakpoint (not eligible for cache)

  **Example:** If you have a request with 100,000 tokens of cached content (read from cache), 0 tokens of new content being cached, and 50 tokens in your user message (after the cache breakpoint):

  * `cache_read_input_tokens`: 100,000
  * `cache_creation_input_tokens`: 0
  * `input_tokens`: 50
  * **Total input tokens processed:** 100,050 tokens

  This is important for understanding both costs and rate limits, as `input_tokens` is typically much smaller than your total input when using caching effectively.
</Note>
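The formula translates directly into code. This sketch reuses the numbers from the example in the note and assumes `usage` is a plain dictionary; the helper names and the definition of hit rate (cache reads divided by total input) are assumptions for illustration.

```python
def total_input_tokens(usage: dict) -> int:
    """Sum the three input categories reported in `usage`."""
    return (
        usage["cache_read_input_tokens"]
        + usage["cache_creation_input_tokens"]
        + usage["input_tokens"]
    )


def cache_hit_rate(usage: dict) -> float:
    """Assumption: hit rate is the share of all input tokens read from the cache."""
    total = total_input_tokens(usage)
    return usage["cache_read_input_tokens"] / total if total else 0.0


usage = {
    "cache_read_input_tokens": 100_000,
    "cache_creation_input_tokens": 0,
    "input_tokens": 50,
}
print(total_input_tokens(usage))  # 100050
print(f"{cache_hit_rate(usage):.2%}")  # 99.95%
```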

### Caching with thinking blocks

When using [thinking](https://platform.claude.com/docs/en/build-with-claude/thinking) with prompt caching, thinking blocks have special behavior:

**Automatic caching alongside other content:** Although thinking blocks cannot be explicitly marked with `cache_control`, they get cached as part of the request content when you make subsequent API calls with tool results. This commonly occurs during tool use when you pass thinking blocks back to continue the conversation.

**Input token counting:** When thinking blocks are read from cache, they count as input tokens in your usage metrics. This is important for cost calculation and token budgeting.

**Cache invalidation patterns:**

* Cache remains valid when only tool results are provided as user messages.
* On Claude Opus 4.5 and later Opus models, Claude Sonnet 4.6 and later Sonnet models, Claude Haiku 5.5, and every Claude Fable and Claude Mythos model, thinking blocks are preserved by default even when non-tool-result user content is added, so the cache remains valid.
* On other models, adding non-tool-result user content invalidates the cache and strips all previous thinking blocks from context.
* This caching behavior occurs even without explicit `cache_control` markers.

For more details on cache invalidation, see [What invalidates the cache](https://platform.claude.com/docs/en/build-with-claude/prompt-caching#what-invalidates-the-cache).

**Example with tool use:**

```text wrap
Request 1: User: "What's the weather in Paris?"
Response: [thinking_block_1] + [tool_use block 1]

Request 2:
User: ["What's the weather in Paris?"],
Assistant: [thinking_block_1] + [tool_use block 1],
User: [tool_result_1, cache=True]
Response: [thinking_block_2] + [text block 2]
# Request 2 caches its request content (not the response)
# The cache includes: user message, thinking_block_1, tool_use block 1, and tool_result_1

Request 3:
User: ["What's the weather in Paris?"],
Assistant: [thinking_block_1] + [tool_use block 1],
User: [tool_result_1, cache=True],
Assistant: [thinking_block_2] + [text block 2],
User: [Text response, cache=True]
# Depending on the model, this non-tool-result user block either keeps prior thinking blocks or strips them (see the next paragraph)
```

On the [models that keep earlier thinking](https://platform.claude.com/docs/en/build-with-claude/prompt-caching#caching-with-thinking-blocks), prior thinking blocks stay in context by default and remain part of the cached prefix. On other models, all previous thinking blocks are removed from context at this point.
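The messages for Request 2 could be assembled roughly as follows: the assistant content is passed back unchanged, and the breakpoint goes on the tool result because the thinking block cannot carry one. The `with_tool_result` helper, the tool, the ID, and the placeholder values are hypothetical.

```python
def with_tool_result(messages: list, assistant_content: list, output: str) -> list:
    """Hypothetical helper: extend the conversation after a single tool call."""
    tool_use = next(b for b in assistant_content if b["type"] == "tool_use")
    tool_result = {
        "type": "tool_result",
        "tool_use_id": tool_use["id"],
        "content": output,
        "cache_control": {"type": "ephemeral"},  # Prefix includes the thinking block
    }
    return [
        *messages,
        {"role": "assistant", "content": assistant_content},  # Passed back unchanged
        {"role": "user", "content": [tool_result]},
    ]


history = [{"role": "user", "content": "What's the weather in Paris?"}]

# Assumption: placeholder content standing in for the response to Request 1.
response_content = [
    {"type": "thinking", "thinking": "<reasoning>", "signature": "<signature>"},
    {"type": "tool_use", "id": "toolu_example", "name": "get_weather", "input": {"city": "Paris"}},
]

request_2_messages = with_tool_result(history, response_content, "<tool output>")
```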

For more detailed information, see [Thinking context and caching](https://platform.claude.com/docs/en/build-with-claude/thinking/reference/context-and-caching#prompt-caching).

### Cache storage and sharing

Prompt caching follows these rules:

* **Organization isolation:** Different organizations never share caches, even if they use identical prompts.

* **Workspace isolation:** On the Claude API, Claude Platform on AWS, and Microsoft Foundry, caches are also isolated between [workspaces](https://platform.claude.com/docs/en/manage-claude/workspaces). On those platforms, each workspace builds its own cache. On Claude Models on Google Cloud (Google managed) and Amazon Bedrock, caches are isolated by organization only.

* **Exact matching:** Cache hits require 100 percent identical prompt segments, including all text and images up to and including the block marked with cache control.

* **Output token generation:** Prompt caching has no effect on output token generation. The response you receive is identical to what you would get if prompt caching were not used.

### Best practices for effective caching

To optimize prompt caching performance:

* Start with [automatic caching](https://platform.claude.com/docs/en/build-with-claude/prompt-caching#automatic-caching) for multi-turn conversations. It handles breakpoint management automatically.
* Use [explicit block-level breakpoints](https://platform.claude.com/docs/en/build-with-claude/prompt-caching#explicit-cache-breakpoints) when you need to cache different sections with different change frequencies.
* Cache stable, reusable content such as system instructions, background information, large contexts, or frequently used tool definitions.
* Place cached content at the beginning of the prompt, because only the prefix up to a breakpoint can be reused.
* Use separate breakpoints to divide the prefix into sections that can be cached independently.
* Place the breakpoint on the last block that stays identical across requests. For a prompt with a static prefix and a varying suffix (timestamps, per-request context, the incoming message), that is the end of the prefix, not the varying block.
* Regularly analyze cache hit rates and adjust your strategy as needed.
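The breakpoint placement advice can be sketched as a request builder that marks the static block and leaves the timestamp and question after it. The `build_request` helper and the prompt text are hypothetical.

```python
from datetime import datetime, timezone

STATIC_INSTRUCTIONS = "<long, unchanging instructions>"  # Hypothetical placeholder


def build_request(question: str, now: datetime) -> dict:
    """Hypothetical helper: static prefix first, varying suffix after the breakpoint."""
    return {
        "model": "claude-opus-5-6",
        "max_tokens": 1024,
        "system": [
            {
                "type": "text",
                "text": STATIC_INSTRUCTIONS,
                "cache_control": {"type": "ephemeral"},  # End of the static prefix
            }
        ],
        "messages": [
            # Varies on every call, so it carries no breakpoint.
            {"role": "user", "content": f"Time: {now.isoformat()}\n{question}"}
        ],
    }


first = build_request("Status?", datetime(2026, 1, 1, 9, 0, tzinfo=timezone.utc))
second = build_request("Status?", datetime(2026, 1, 1, 9, 2, tzinfo=timezone.utc))
print(first["system"] == second["system"])  # True
```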

### Optimizing for different use cases

Tailor your prompt caching strategy to your scenario:

* Conversational agents: Reduce cost and latency for extended conversations, especially those with long instructions or uploaded documents.
* Coding assistants: Improve auto-complete and code base Q\&A by keeping relevant sections or a summarized version of the code base in the prompt.
* Large document processing: Incorporate complete long-form material including images in your prompt without increasing response latency.
* Detailed instruction sets: Share extensive lists of instructions, procedures, and examples to fine-tune Claude’s responses. Developers often include an example or two in the prompt, but with prompt caching you can get even better performance by including 20+ diverse examples of high-quality answers.
* Agentic tool use: Enhance performance for scenarios involving multiple tool calls and iterative code changes, where each step typically requires a new API call.
* Books, papers, documentation, podcast transcripts, and other long-form content: Make any knowledge base interactive by embedding the entire document(s) into the prompt, and letting users ask it questions.

### Troubleshooting common issues

<Tip>
  With [cache diagnostics](https://platform.claude.com/docs/en/build-with-claude/cache-diagnostics), the API compares consecutive requests and reports where the prompt prefix diverged, which automates many of the checks in this list.
</Tip>

If you experience unexpected behavior:

* Ensure cached sections are identical across calls. For explicit breakpoints, verify that `cache_control` markers are in the same locations.
* Check that calls are made within the cache lifetime (5 minutes by default).
* Verify that `tool_choice`, image usage, the thinking configuration, and `output_config.effort` remain consistent between calls.
* Validate that you are caching at least the minimum number of tokens for your model and platform (see [Cache limitations](https://platform.claude.com/docs/en/build-with-claude/prompt-caching#cache-limitations)).
* Confirm your breakpoint is on a block that stays identical across requests. Cache writes occur only at the breakpoint, and if that block changes (timestamps, per-request context, the incoming message), the prefix hash never matches. The lookback does not find stable content behind the breakpoint; it only finds entries that earlier requests wrote at their own breakpoints.
* Verify that the keys in your `tool_use` content blocks have a stable order. Some languages (for example, Swift and Go) can randomize key order during JSON conversion, which breaks cache hits.
* Use [cache diagnostics](https://platform.claude.com/docs/en/build-with-claude/cache-diagnostics) to have the API compare consecutive requests and report which part of the prompt diverged.
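You can also run a rough version of this comparison locally. The following sketch serializes blocks without sorting keys, so it catches key-order changes as well as text changes. The `first_divergence` helper and the sample blocks are hypothetical, and it does not cover request parameters such as `tool_choice`.

```python
import json
from typing import Optional


def first_divergence(previous: list, current: list) -> Optional[int]:
    """Hypothetical helper: index of the first shared block that serializes differently."""
    for index, (old, new) in enumerate(zip(previous, current)):
        # json.dumps keeps insertion order, so reordered keys count as a change.
        if json.dumps(old) != json.dumps(new):
            return index
    return None  # The shared prefix matches


# Assumption: illustrative blocks from two consecutive requests.
previous = [
    {"type": "text", "text": "Look up the weather."},
    {"type": "tool_use", "input": {"city": "Paris", "unit": "C"}},
]
current = [
    {"type": "text", "text": "Look up the weather."},
    {"type": "tool_use", "input": {"unit": "C", "city": "Paris"}},
]

print(previous == current)  # True
print(first_divergence(previous, current))  # 1
```

The two lists compare as equal in Python, yet their serialized forms differ, which is why key order is easy to overlook.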

<Note>
  Changing `tool_choice`, or adding or removing images anywhere in the prompt, invalidates the messages cache, so a new cache entry must be written. For more details on cache invalidation, see [What invalidates the cache](https://platform.claude.com/docs/en/build-with-claude/prompt-caching#what-invalidates-the-cache).
</Note>

***

## 1-hour cache duration

If 5 minutes is too short, Anthropic also offers a 1-hour cache duration at additional cost (see [Pricing](https://platform.claude.com/docs/en/build-with-claude/prompt-caching#pricing)). The 1-hour duration is available on [every platform that supports prompt caching](https://platform.claude.com/docs/en/build-with-claude/prompt-caching#feature-availability).

To use the 1-hour duration, set `ttl` in the `cache_control` definition:

```json
{
  "cache_control": {
    "type": "ephemeral",
    "ttl": "1h"
  }
}
```

The response includes detailed cache information like the following:

```json Output
{
  "usage": {
    "input_tokens": 2048,
    "cache_read_input_tokens": 1800,
    "cache_creation_input_tokens": 248,
    "output_tokens": 503,

    "cache_creation": {
      "ephemeral_5m_input_tokens": 148,
      "ephemeral_1h_input_tokens": 100
    }
  }
}
```

The `cache_creation_input_tokens` field equals the sum of the values in the `cache_creation` object.

If you see `ephemeral_5m_input_tokens` writes you didn’t request while using server tools such as web search, see [Server tool results are cached automatically](https://platform.claude.com/docs/en/agents-and-tools/tool-use/tool-use-with-prompt-caching#server-tool-results-are-cached-automatically).

### When to use the 1-hour cache

If you use a prompt at a regular cadence (for example, a system prompt that you send more often than every 5 minutes), continue to use the 5-minute cache, because it keeps refreshing at no additional charge.

The 1-hour cache works best in the following scenarios:

* When a prompt is likely to be reused less often than every 5 minutes but more often than every hour. For example, a side agent might take longer than 5 minutes to finish, or a user in a long chat conversation might not respond within 5 minutes.
* When latency is important and your follow-up prompts might be sent more than 5 minutes later.
* When you want to improve your rate limit utilization, because cache hits don’t count against your rate limit.
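As a rule of thumb, the choice can be reduced to the expected gap between requests. The `choose_cache_control` helper is hypothetical, and it uses the 5-minute default for gaps of an hour or more.

```python
from datetime import timedelta


def choose_cache_control(expected_gap: timedelta) -> dict:
    """Hypothetical helper: pick a cache setting from the expected reuse interval."""
    if expected_gap < timedelta(minutes=5):
        return {"type": "ephemeral"}  # Default 5-minute TTL keeps refreshing
    if expected_gap < timedelta(hours=1):
        return {"type": "ephemeral", "ttl": "1h"}
    return {"type": "ephemeral"}  # Gaps over an hour: use the 5-minute default


print(choose_cache_control(timedelta(minutes=20)))  # {'type': 'ephemeral', 'ttl': '1h'}
```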

<Note>
  The 5-minute and 1-hour caches have the same latency characteristics. With either one, you generally see improved time-to-first-token for long documents.
</Note>

### Mixing different TTLs

You can use both 1-hour and 5-minute cache controls in the same request, with one constraint: entries with the longer TTL must come first (that is, every 1-hour cache entry must appear before any 5-minute cache entry).
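A client-side check for this ordering might look like the following. It assumes the blocks are already flattened in prompt order (`tools`, then `system`, then `messages`) and that a missing `ttl` means 5 minutes; `ttl_order_is_valid` is a hypothetical helper.

```python
def ttl_order_is_valid(blocks: list[dict]) -> bool:
    """Hypothetical helper: False if a 1-hour breakpoint follows a 5-minute one."""
    seen_short = False
    for block in blocks:
        control = block.get("cache_control")
        if control is None:
            continue
        if control.get("ttl") != "1h":  # Assumption: anything else is the 5-minute TTL
            seen_short = True
        elif seen_short:
            return False
    return True


long_lived = {"type": "text", "text": "a", "cache_control": {"type": "ephemeral", "ttl": "1h"}}
short_lived = {"type": "text", "text": "b", "cache_control": {"type": "ephemeral"}}

print(ttl_order_is_valid([long_lived, short_lived]))  # True
print(ttl_order_is_valid([short_lived, long_lived]))  # False
```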

When mixing TTLs, the Claude API determines three billing locations in your prompt:

1. Position `A`: The token count at the last cache hit in your prompt (or 0 if no hits).

   * A hit on an entry cached with a 5-minute TTL doesn’t count if a 1-hour `cache_control` block after it is a cache miss.
   * A request that reads an entry cached with a 5-minute TTL restarts its 5-minute lifetime, even if the request now sets `"ttl": "1h"`.

2. Position `B`: The token count at the last 1-hour `cache_control` block after `A` (or equals `A` if none exist).

3. Position `C`: The token count at the last `cache_control` block.

<Note>
  If `B` or `C` is larger than `A`, that position is necessarily a cache miss.
</Note>

You are charged for:

1. Cache read tokens for `A`.
2. 1-hour cache write tokens for `(B - A)`.
3. 5-minute cache write tokens for `(C - B)`.
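These rules can be sketched as a small calculation. The `Breakpoint` type, the `billed_tokens` helper, and the token positions are hypothetical, and the sketch assumes you already know which positions hit and what TTL each matched entry was cached with.

```python
from dataclasses import dataclass
from typing import Optional


@dataclass
class Breakpoint:
    """Hypothetical type describing one cache_control block."""

    tokens: int  # Token count at this position
    ttl: str  # TTL requested now: "1h" or "5m"
    hit_ttl: Optional[str] = None  # TTL of the matched entry, or None on a miss


def billed_tokens(points: list[Breakpoint]) -> dict:
    """Split tokens by billing category; points must be in prompt order."""
    a = 0
    for i, point in enumerate(points):
        if point.hit_ttl is None:
            continue
        later_1h_miss = any(p.ttl == "1h" and p.hit_ttl is None for p in points[i + 1 :])
        if point.hit_ttl == "5m" and later_1h_miss:
            continue  # This hit doesn't count toward A
        a = point.tokens
    b = max((p.tokens for p in points if p.ttl == "1h" and p.tokens > a), default=a)
    c = points[-1].tokens
    return {"read": a, "write_1h": b - a, "write_5m": c - b}


example = [Breakpoint(1000, "1h", "1h"), Breakpoint(3000, "1h"), Breakpoint(3500, "5m")]
print(billed_tokens(example))  # {'read': 1000, 'write_1h': 2000, 'write_5m': 500}
```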

Here are three example requests, each with different cache hits and cache misses. Each has a different calculated price, shown in the boxes.

<Frame>
  ![Three requests with different cache hits and misses: A, B, and C mark where reads, 1-hour writes, and 5-minute writes end](https://platform.claude.com/docs/images/prompt-cache-mixed-ttl.svg)

  * Three example requests
    * Input tokens of the first request, in order
      * Cache Read
      * 1h Cache Write
      * 5m Cache Write
      * Rest of the prompt
    * Cache breakpoints of the first request, in order
      * 1h hit
        * (A)
        * Breakpoint where Cache Read ends
      * 1h miss
        * Breakpoint inside 1h Cache Write
      * 1h miss
        * Breakpoint inside 1h Cache Write
      * 1h miss
        * (B)
        * Breakpoint where 1h Cache Write ends
      * 5m miss
        * (C)
        * Breakpoint where 5m Cache Write ends
    * Input tokens of the second request, in order
      * 1h Cache Write
      * 5m Cache Write
      * Rest of the prompt
    * (A is zero)
    * Cache breakpoints of the second request, in order
      * 1h miss
        * Breakpoint inside 1h Cache Write
      * 1h miss
        * Breakpoint inside 1h Cache Write
      * 1h miss
        * Breakpoint inside 1h Cache Write
      * 1h miss
        * (B)
        * Breakpoint where 1h Cache Write ends
      * 5m miss
        * (C)
        * Breakpoint where 5m Cache Write ends
    * Input tokens of the third request, in order
      * Cache Read
      * Rest of the prompt
    * Cache breakpoints of the third request, in order
      * 1h miss
        * Breakpoint inside Cache Read
      * 5m hit
        * (A, B, C)
        * Breakpoint where Cache Read ends
</Frame>

***

## Pre-warming the cache

Cache pre-warming lets you load your system prompt or tool definitions into the prompt cache before a user triggers a real request. This can reduce the cache-miss latency penalty on the first user interaction, lowering time-to-first-token (TTFT) for latency-sensitive applications.

### How it works

Set `max_tokens: 0` in your request. The API reads your prompt into the model and writes the cache at any `cache_control` breakpoint, then returns immediately without generating any output. The response has an empty `content` array, `stop_reason: "max_tokens"`, and a fully populated `usage` block.

Place the `cache_control` breakpoint on the last block that is shared with the follow-up request (typically your system prompt or tool definitions), not on the placeholder user message. Otherwise, the cache entry is keyed to the placeholder and the follow-up request won’t hit it. This means using an [explicit cache breakpoint](https://platform.claude.com/docs/en/build-with-claude/prompt-caching#explicit-cache-breakpoints) rather than [automatic caching](https://platform.claude.com/docs/en/build-with-claude/prompt-caching#automatic-caching), because automatic caching places the breakpoint on the last block, which here is the placeholder. The placeholder user message can be any string with non-whitespace content (the examples here use `"warmup"`); its content is read into the model but never answered.

Also use the same thinking configuration and `output_config.effort` as your follow-up requests. Those values are rendered into the prompt (see [What invalidates the cache](https://platform.claude.com/docs/en/build-with-claude/prompt-caching#what-invalidates-the-cache)), so a pre-warm with a different configuration can write an entry your real traffic never hits.
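One way to keep the two requests from drifting apart is to build both from a single shared definition. In this sketch, `SHARED`, `make_request`, the effort value, and the sample question are assumptions for illustration.

```python
SHARED = {
    "model": "claude-opus-5-6",
    "output_config": {"effort": "medium"},  # Assumption: illustrative effort value
    "system": [
        {
            "type": "text",
            "text": "<long system prompt>",
            "cache_control": {"type": "ephemeral"},  # Last block shared by both requests
        }
    ],
}


def make_request(user_text: str, max_tokens: int) -> dict:
    """Hypothetical helper: only the user message and max_tokens vary."""
    return {
        **SHARED,
        "max_tokens": max_tokens,
        "messages": [{"role": "user", "content": user_text}],
    }


prewarm_request = make_request("warmup", max_tokens=0)
real_request = make_request("How does Raft elect a leader?", max_tokens=1024)
```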

<Note>
  A pre-warm request incurs a **cache write** charge if the prefix is not already cached, the same as any other request. Check `usage.cache_creation_input_tokens` in the response to confirm a write occurred. Zero output tokens are billed.
</Note>

<CodeGroup>
  ```bash cURL
  curl https://api.anthropic.com/v1/messages \
    -H "content-type: application/json" \
    -H "x-api-key: $ANTHROPIC_API_KEY" \
    -H "anthropic-version: 2026-10-21" \
    -d '{
      "model": "claude-opus-5-6",
      "max_tokens": 0,
      "system": [
        {
          "type": "text",
          "text": "You are an expert software engineer with deep knowledge of distributed systems...",
          "cache_control": {"type": "ephemeral"}
        }
      ],
      "messages": [{"role": "user", "content": "warmup"}]
    }'
  ```

  ```bash CLI
  ant messages create <<'YAML'
  model: claude-opus-5-6
  max_tokens: 0
  system:
    - type: text
      text: >-
        You are an expert software engineer with deep knowledge of
        distributed systems...
      cache_control:
        type: ephemeral
  messages:
    - role: user
      content: warmup
  YAML
  ```

  ```python Python
  import anthropic

  client = anthropic.Anthropic()

  # Fire this before users arrive to warm the shared system-prompt cache.
  prewarm = client.messages.create(
      model="claude-opus-5-6",
      max_tokens=0,
      system=[
          {
              "type": "text",
              "text": "You are an expert software engineer with deep knowledge of distributed systems...",
              "cache_control": {"type": "ephemeral"},
          }
      ],
      messages=[{"role": "user", "content": "warmup"}],
  )
  print(prewarm.stop_reason)  # "max_tokens"
  print(prewarm.content)  # []
  print(prewarm.usage)
  ```

  ```typescript TypeScript
  import Anthropic from "@anthropic-ai/sdk";

  const client = new Anthropic();

  // Fire this before users arrive to warm the shared system-prompt cache.
  const prewarm = await client.messages.create({
    model: "claude-opus-5-6",
    max_tokens: 0,
    system: [
      {
        type: "text",
        text: "You are an expert software engineer with deep knowledge of distributed systems...",
        cache_control: { type: "ephemeral" }
      }
    ],
    messages: [{ role: "user", content: "warmup" }]
  });
  console.log(prewarm.stop_reason); // "max_tokens"
  console.log(prewarm.content); // []
  console.log(prewarm.usage);
  ```

  ```csharp C#
  AnthropicClient client = new();

  var prewarm = await client.Messages.Create(
      new()
      {
          Model = Model.ClaudeOpus5_6,
          MaxTokens = 0,
          System = new(
              [
                  new TextBlockParam
                  {
                      Text = "You are an expert software engineer with deep knowledge of distributed systems...",
                      CacheControl = new(),
                  },
              ]
          ),
          Messages = [new UserMessageParam { Content = "warmup" }],
      }
  );

  Console.WriteLine(prewarm.StopReason?.Raw()); // "max_tokens"
  Console.WriteLine(prewarm.Content.Count); // 0
  Console.WriteLine(prewarm.Usage);
  ```

  ```go Go
  package main

  import (
  	"context"
  	"fmt"

  	"github.com/anthropics/anthropic-sdk-go/v2"
  )

  func main() {
  	client := anthropic.NewClient()

  	// Fire this before users arrive to warm the shared system-prompt cache.
  	prewarm, err := client.Messages.New(context.TODO(), anthropic.MessageNewParams{
  		Model:     anthropic.ModelClaudeOpus5_6,
  		MaxTokens: 0,
  		System: []anthropic.TextBlockParam{
  			{
  				Text:         "You are an expert software engineer with deep knowledge of distributed systems...",
  				CacheControl: anthropic.NewCacheControlEphemeralParam(),
  			},
  		},
  		Messages: []anthropic.MessageParam{
  			anthropic.NewUserMessage(anthropic.NewTextBlock("warmup")),
  		},
  	})
  	if err != nil {
  		panic(err)
  	}

  	fmt.Println(prewarm.StopReason) // max_tokens
  	fmt.Println(prewarm.Content)    // []
  	fmt.Println(prewarm.Usage.RawJSON())
  }
  ```

  ```java Java
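  import com.anthropic.client.AnthropicClient;
  import com.anthropic.client.okhttp.AnthropicOkHttpClient;
  import com.anthropic.models.messages.CacheControlEphemeral;
  import com.anthropic.models.messages.Message;
  import com.anthropic.models.messages.MessageCreateParams;
  import com.anthropic.models.messages.Model;
  import com.anthropic.models.messages.TextBlockParam;
  import java.util.List;

  void main() {
      AnthropicClient client = AnthropicOkHttpClient.fromEnv();

      // Fire this before users arrive to warm the shared system-prompt cache.
      Message prewarm = client.messages().create(MessageCreateParams.builder()
          .model(Model.CLAUDE_OPUS_5_6)
          .maxTokens(0)
          .systemOfTextBlockParams(List.of(TextBlockParam.builder()
              .text("You are an expert software engineer with deep knowledge of distributed systems...")
              .cacheControl(CacheControlEphemeral.builder().build())
              .build()))
          .addUserMessage("warmup")
          .build());

      IO.println(prewarm.stopReason()); // Optional[max_tokens]
      IO.println(prewarm.content());    // []
      IO.println(prewarm.usage());
  }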
  ```

  ```php PHP
  $client = new Client();

  $prewarm = $client->messages->create(
      model: Model::CLAUDE_OPUS_5_6,
      maxTokens: 0,
      system: [
          [
              'type' => 'text',
              'text' => 'You are an expert software engineer with deep knowledge of distributed systems...',
              'cache_control' => ['type' => 'ephemeral'],
          ],
      ],
      messages: [['role' => 'user', 'content' => 'warmup']],
  );

  echo $prewarm->stopReason, PHP_EOL; // "max_tokens"
  echo json_encode($prewarm->content), PHP_EOL; // []
  echo json_encode($prewarm->usage), PHP_EOL;
  ```

  ```ruby Ruby
  require "anthropic"

  client = Anthropic::Client.new

  prewarm = client.messages.create(
    model: Anthropic::Model::CLAUDE_OPUS_5_6,
    max_tokens: 0,
    system_: [
      {
        type: "text",
        text: "You are an expert software engineer with deep knowledge of distributed systems...",
        cache_control: {type: "ephemeral"}
      }
    ],
    messages: [{role: "user", content: "warmup"}]
  )

  puts prewarm.stop_reason # :max_tokens
  puts prewarm.content # []
  puts prewarm.usage
  ```

  ```rust Rust
  let client = Client::from_env()?;

  let instructions =
      "You are an expert software engineer with deep knowledge of distributed systems...";
  let system = TextBlockParam::new(instructions).cache_control(CacheControl::ephemeral());

  // Fire this before users arrive to warm the shared system-prompt cache.
  let params = MessageCreateParams::builder()
      .model(Model::ClaudeOpus5_6)
      .max_tokens(0)
      .messages([MessageParam::user("warmup")])
      .system([system])
      .build();
  let prewarm = client.messages().create(params).await?;
  if let Some(stop_reason) = &prewarm.stop_reason {
      println!("{stop_reason}"); // max_tokens
  }
  println!("{:?}", prewarm.content); // []
  println!("{:#?}", prewarm.usage);
  ```
</CodeGroup>

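The API returns an empty `content` array and a `stop_reason` of `max_tokens`. The `usage` object reports the cache write under `cache_creation_input_tokens`: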

```json Output
{
  "id": "msg_01XFDUDYJgAACzvnptvVoYEL",
  "type": "message",
  "role": "assistant",
  "content": [],
  "model": "claude-opus-5-6",
  "stop_reason": "max_tokens",
  "stop_sequence": null,
  "usage": {
    "input_tokens": 8,
    "cache_creation_input_tokens": 5120,
    "cache_read_input_tokens": 0,
    "cache_creation": {
      "ephemeral_5m_input_tokens": 5120,
      "ephemeral_1h_input_tokens": 0
    },
    "iterations": [
      {
        "input_tokens": 8,
        "output_tokens": 0,
        "cache_read_input_tokens": 0,
        "cache_creation_input_tokens": 5120,
        "cache_creation": {
          "ephemeral_5m_input_tokens": 5120,
          "ephemeral_1h_input_tokens": 0
        },
        "type": "message"
      }
    ],
    "output_tokens": 0,
    "service_tier": "standard",
    "inference_geo": "global"
  }
}
```
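
To confirm that a pre-warm request did its job, you can inspect the cache fields in `usage`. The following is a minimal sketch, assuming `usage` is available as a plain dictionary shaped like this output. The `cache_status` helper and its return labels are hypothetical, not part of any SDK.

```python
def cache_status(usage: dict) -> str:
    """Hypothetical helper: classify a pre-warm response by its cache usage."""
    # Treat missing or null counters as zero.
    written = usage.get("cache_creation_input_tokens") or 0
    read = usage.get("cache_read_input_tokens") or 0

    if written > 0:
        return "written"  # This request wrote a new cache entry.
    if read > 0:
        return "already_warm"  # The prefix was already in the cache.
    return "not_cached"  # Nothing was written to or read from the cache.


# Counters copied from the sample response.
usage = {
    "input_tokens": 8,
    "cache_creation_input_tokens": 5120,
    "cache_read_input_tokens": 0,
}
print(cache_status(usage))  # written
```

A `not_cached` result usually means the prefix is shorter than the model's minimum cacheable length or has no `cache_control` breakpoint.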

### Typical usage pattern

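Send a pre-warm request when your application starts (or on a scheduled interval), then send real user requests after it completes. Both requests must share an identical prefix up to the cache breakpoint, so reuse the same model and system prompt: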

<CodeGroup>
  ```bash cURL
  # Warm the cache at application startup or on a scheduled interval.
  curl https://api.anthropic.com/v1/messages \
    -H "content-type: application/json" \
    -H "x-api-key: $ANTHROPIC_API_KEY" \
    -H "anthropic-version: 2026-10-21" \
    -d '{
      "model": "claude-opus-5-6",
      "max_tokens": 0,
      "system": [
        {
          "type": "text",
          "text": "You are an expert software engineer with deep knowledge of distributed systems...",
          "cache_control": {"type": "ephemeral"}
        }
      ],
      "messages": [{"role": "user", "content": "warmup"}]
    }'

  # Later, when the user submits a message, the system-prompt prefix is already cached.
  curl https://api.anthropic.com/v1/messages \
    -H "content-type: application/json" \
    -H "x-api-key: $ANTHROPIC_API_KEY" \
    -H "anthropic-version: 2026-10-21" \
    -d '{
      "model": "claude-opus-5-6",
      "max_tokens": 1024,
      "system": [
        {
          "type": "text",
          "text": "You are an expert software engineer with deep knowledge of distributed systems...",
          "cache_control": {"type": "ephemeral"}
        }
      ],
      "messages": [{"role": "user", "content": "How do I implement a binary search tree?"}]
    }'
  ```

  ```bash CLI
  # Warm the cache at application startup or on a scheduled interval.
  ant messages create <<'YAML'
  model: claude-opus-5-6
  max_tokens: 0
  system:
    - type: text
      text: >-
        You are an expert software engineer with deep knowledge of
        distributed systems...
      cache_control:
        type: ephemeral
  messages:
    - role: user
      content: warmup
  YAML

  # Later, when the user submits a message, the system-prompt prefix is already cached.
  ant messages create <<'YAML'
  model: claude-opus-5-6
  max_tokens: 1024
  system:
    - type: text
      text: >-
        You are an expert software engineer with deep knowledge of
        distributed systems...
      cache_control:
        type: ephemeral
  messages:
    - role: user
      content: How do I implement a binary search tree?
  YAML
  ```

  ```python Python
  import anthropic

  client = anthropic.Anthropic()

  SYSTEM_PROMPT = [
      {
          "type": "text",
          "text": "You are an expert software engineer with deep knowledge of distributed systems...",
          "cache_control": {"type": "ephemeral"},
      }
  ]


  def prewarm_cache() -> None:
      """Call this at application startup or on a scheduled interval."""
      client.messages.create(
          model="claude-opus-5-6",
          max_tokens=0,
          system=SYSTEM_PROMPT,
          messages=[{"role": "user", "content": "warmup"}],
      )


  def respond(user_message: str) -> anthropic.types.Message:
      """The real user request; benefits from a warm cache."""
      return client.messages.create(
          model="claude-opus-5-6",
          max_tokens=1024,
          system=SYSTEM_PROMPT,
          messages=[{"role": "user", "content": user_message}],
      )


  # Warm the cache before any user traffic arrives.
  prewarm_cache()

  # Later, when the user submits a message, the system-prompt prefix is already cached.
  response = respond("How do I implement a binary search tree?")
  for block in response.content:
      if block.type == "text":
          print(block.text)
  ```

  ```typescript TypeScript
  import Anthropic from "@anthropic-ai/sdk";

  const client = new Anthropic();

  const SYSTEM_PROMPT: Anthropic.TextBlockParam[] = [
    {
      type: "text",
      text: "You are an expert software engineer with deep knowledge of distributed systems...",
      cache_control: { type: "ephemeral" }
    }
  ];

  // Call this at application startup or on a scheduled interval.
  async function prewarmCache(): Promise<void> {
    await client.messages.create({
      model: "claude-opus-5-6",
      max_tokens: 0,
      system: SYSTEM_PROMPT,
      messages: [{ role: "user", content: "warmup" }]
    });
  }

  // The real user request; benefits from a warm cache.
  async function respond(userMessage: string): Promise<Anthropic.Message> {
    return client.messages.create({
      model: "claude-opus-5-6",
      max_tokens: 1024,
      system: SYSTEM_PROMPT,
      messages: [{ role: "user", content: userMessage }]
    });
  }

  // Warm the cache before any user traffic arrives.
  await prewarmCache();

  // Later, when the user submits a message, the system-prompt prefix is already cached.
  const response = await respond("How do I implement a binary search tree?");
  const textBlock = response.content.find((block) => block.type === "text");
  console.log(textBlock?.text);
  ```

  ```csharp C#
  AnthropicClient client = new();

  List<TextBlockParam> systemPrompt =
  [
      new TextBlockParam
      {
          Text = "You are an expert software engineer with deep knowledge of distributed systems...",
          CacheControl = new(),
      },
  ];

  // Call this at application startup or on a scheduled interval.
  async Task PrewarmCache() =>
      await client.Messages.Create(
          new()
          {
              Model = Model.ClaudeOpus5_6,
              MaxTokens = 0,
              System = new(systemPrompt),
              Messages = [new UserMessageParam { Content = "warmup" }],
          }
      );

  // The real user request; benefits from a warm cache.
  async Task<Message> Respond(string userMessage) =>
      await client.Messages.Create(
          new()
          {
              Model = Model.ClaudeOpus5_6,
              MaxTokens = 1024,
              System = new(systemPrompt),
              Messages = [new UserMessageParam { Content = userMessage }],
          }
      );

  // Warm the cache before any user traffic arrives.
  await PrewarmCache();

  // Later, when the user submits a message, the system-prompt prefix is already cached.
  var response = await Respond("How do I implement a binary search tree?");
  foreach (var block in response.Content)
  {
      if (block.TryPickText(out var textBlock))
      {
          Console.WriteLine(textBlock.Text);
      }
  }
  ```

  ```go Go
  package main

  import (
  	"context"
  	"fmt"
  	"log"

  	"github.com/anthropics/anthropic-sdk-go/v2"
  )

  var client = anthropic.NewClient()

  var systemPrompt = []anthropic.TextBlockParam{
  	{
  		Text:         "You are an expert software engineer with deep knowledge of distributed systems...",
  		CacheControl: anthropic.NewCacheControlEphemeralParam(),
  	},
  }

  // Call this at application startup or on a scheduled interval.
  func prewarmCache() error {
  	_, err := client.Messages.New(context.TODO(), anthropic.MessageNewParams{
  		Model:     anthropic.ModelClaudeOpus5_6,
  		MaxTokens: 0,
  		System:    systemPrompt,
  		Messages: []anthropic.MessageParam{
  			anthropic.NewUserMessage(anthropic.NewTextBlock("warmup")),
  		},
  	})
  	return err
  }

  // The real user request; benefits from a warm cache.
  func respond(userMessage string) (*anthropic.Message, error) {
  	return client.Messages.New(context.TODO(), anthropic.MessageNewParams{
  		Model:     anthropic.ModelClaudeOpus5_6,
  		MaxTokens: 1024,
  		System:    systemPrompt,
  		Messages: []anthropic.MessageParam{
  			anthropic.NewUserMessage(anthropic.NewTextBlock(userMessage)),
  		},
  	})
  }

  func main() {
  	// Warm the cache before any user traffic arrives.
  	if err := prewarmCache(); err != nil {
  		log.Fatal(err)
  	}

  	// Later, when the user submits a message, the system-prompt prefix is already cached.
  	response, err := respond("How do I implement a binary search tree?")
  	if err != nil {
  		log.Fatal(err)
  	}
  	for _, block := range response.Content {
  		if textBlock, ok := block.AsAny().(anthropic.TextBlock); ok {
  			fmt.Println(textBlock.Text)
  		}
  	}
  }
  ```

  ```java Java
  AnthropicClient client = AnthropicOkHttpClient.fromEnv();

  List<TextBlockParam> systemPrompt = List.of(TextBlockParam.builder()
      .text("You are an expert software engineer with deep knowledge of distributed systems...")
      .cacheControl(CacheControlEphemeral.builder().build())
      .build());

  // Call this at application startup or on a scheduled interval.
  void prewarmCache() {
      client.messages().create(MessageCreateParams.builder()
          .model(Model.CLAUDE_OPUS_5_6)
          .maxTokens(0)
          .systemOfTextBlockParams(systemPrompt)
          .addUserMessage("warmup")
          .build());
  }

  // The real user request; benefits from a warm cache.
  Message respond(String userMessage) {
      return client.messages().create(MessageCreateParams.builder()
          .model(Model.CLAUDE_OPUS_5_6)
          .maxTokens(1024)
          .systemOfTextBlockParams(systemPrompt)
          .addUserMessage(userMessage)
          .build());
  }

  void main() {
      // Warm the cache before any user traffic arrives.
      prewarmCache();

      // Later, when the user submits a message, the system-prompt prefix is already cached.
      Message response = respond("How do I implement a binary search tree?");
      response.content().stream()
          .flatMap(block -> block.text().stream())
          .forEach(textBlock -> IO.println(textBlock.text()));
  }
  ```

  ```php PHP
  $client = new Client();

  $systemPrompt = [
      [
          'type' => 'text',
          'text' => 'You are an expert software engineer with deep knowledge of distributed systems...',
          'cache_control' => ['type' => 'ephemeral'],
      ],
  ];

  // Call this at application startup or on a scheduled interval.
  $prewarmCache = fn () => $client->messages->create(
      model: Model::CLAUDE_OPUS_5_6,
      maxTokens: 0,
      system: $systemPrompt,
      messages: [['role' => 'user', 'content' => 'warmup']],
  );

  // The real user request; benefits from a warm cache.
  $respond = fn (string $userMessage) => $client->messages->create(
      model: Model::CLAUDE_OPUS_5_6,
      maxTokens: 1024,
      system: $systemPrompt,
      messages: [['role' => 'user', 'content' => $userMessage]],
  );

  // Warm the cache before any user traffic arrives.
  $prewarmCache();

  // Later, when the user submits a message, the system-prompt prefix is already cached.
  $response = $respond('How do I implement a binary search tree?');
  foreach ($response->content as $block) {
      if ($block instanceof \Anthropic\Messages\TextBlock) {
          echo $block->text, PHP_EOL;
      }
  }
  ```

  ```ruby Ruby
  require "anthropic"

  client = Anthropic::Client.new

  SYSTEM_PROMPT = [
    {
      type: "text",
      text: "You are an expert software engineer with deep knowledge of distributed systems...",
      cache_control: {type: "ephemeral"}
    }
  ]

  # Call this at application startup or on a scheduled interval.
  def prewarm_cache(client)
    client.messages.create(
      model: Anthropic::Model::CLAUDE_OPUS_5_6,
      max_tokens: 0,
      system_: SYSTEM_PROMPT,
      messages: [{role: "user", content: "warmup"}]
    )
  end

  # The real user request; benefits from a warm cache.
  def respond(client, user_message)
    client.messages.create(
      model: Anthropic::Model::CLAUDE_OPUS_5_6,
      max_tokens: 1024,
      system_: SYSTEM_PROMPT,
      messages: [{role: "user", content: user_message}]
    )
  end

  # Warm the cache before any user traffic arrives.
  prewarm_cache(client)

  # Later, when the user submits a message, the system-prompt prefix is already cached.
  response = respond(client, "How do I implement a binary search tree?")
  response.content.each do |block|
    puts block.text if block.is_a?(Anthropic::Models::TextBlock)
  end
  ```

  ```rust Rust
  fn system_prompt() -> TextBlockParam {
      let instructions =
          "You are an expert software engineer with deep knowledge of distributed systems...";
      TextBlockParam::new(instructions).cache_control(CacheControl::ephemeral())
  }

  /// Call this at application startup or on a scheduled interval.
  async fn prewarm_cache(client: &Client) -> anthropic::Result<()> {
      let warmup = MessageParam::user("warmup");
      let params = MessageCreateParams::builder()
          .model(Model::ClaudeOpus5_6)
          .max_tokens(0)
          .messages([warmup])
          .system([system_prompt()])
          .build();
      client.messages().create(params).await?;
      Ok(())
  }

  /// The real user request; benefits from a warm cache.
  async fn respond(client: &Client, user_message: &str) -> anthropic::Result<Message> {
      let question = MessageParam::user(user_message);
      let params = MessageCreateParams::builder()
          .model(Model::ClaudeOpus5_6)
          .max_tokens(1024)
          .messages([question])
          .system([system_prompt()])
          .build();
      Ok(client.messages().create(params).await?)
  }

  #[tokio::main]
  async fn main() -> anthropic::Result<()> {
      let client = Client::from_env()?;

      // Warm the cache before any user traffic arrives.
      prewarm_cache(&client).await?;

      // Later, when the user submits a message, the system-prompt prefix is already cached.
      let response = respond(&client, "How do I implement a binary search tree?").await?;
      println!("{}", response.text());
      Ok(())
  }
  ```
</CodeGroup>

The cache TTL still applies to pre-warmed entries. For the default 5-minute cache, send a new pre-warm request before 5 minutes elapse to keep the cache warm. For longer gaps between user requests, use the [1-hour cache duration](https://platform.claude.com/docs/en/build-with-claude/prompt-caching#1-hour-cache-duration) instead.
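
One way to schedule the refresh is a background loop that fires shortly before the TTL expires. The following is a minimal sketch: `keep_warm` is a hypothetical helper, the 60-second safety margin is an assumption, and the `print` callback stands in for a function that sends the `max_tokens: 0` request.

```python
import logging
import threading
from typing import Callable

CACHE_TTL_SECONDS = 5 * 60  # Default cache lifetime.
SAFETY_MARGIN_SECONDS = 60  # Assumption: headroom for latency and timer drift.


def keep_warm(
    prewarm: Callable[[], None],
    stop: threading.Event,
    interval: float = CACHE_TTL_SECONDS - SAFETY_MARGIN_SECONDS,
) -> None:
    """Hypothetical helper: call `prewarm` now, then every `interval` seconds."""
    while True:
        try:
            prewarm()
        except Exception:
            # Log and continue so one failed refresh does not end the loop.
            logging.exception("Pre-warm request failed")
        # wait() returns True as soon as `stop` is set, or False on timeout.
        if stop.wait(interval):
            return


stop = threading.Event()
worker = threading.Thread(
    target=keep_warm,
    args=(lambda: print("pre-warm sent"), stop),  # Placeholder callback.
    daemon=True,
)
worker.start()

# On application shutdown, signal the loop and wait for it to exit.
stop.set()
worker.join()
```

Waiting on an event instead of sleeping lets the loop exit promptly on shutdown. Each refresh is a billed request, so consider stopping the loop during periods when no traffic is expected.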

### Limitations

The API rejects a `max_tokens: 0` request with an `invalid_request_error` if the request sets any of the following, because each one implies output that a zero-token budget cannot produce:

* `stream: true`
* [Extended thinking](https://platform.claude.com/docs/en/build-with-claude/extended-thinking) (`thinking.type: "enabled"`)
* [Structured outputs](https://platform.claude.com/docs/en/build-with-claude/structured-outputs) (`output_config.format`)
* `tool_choice` of `{"type": "tool", ...}` or `{"type": "any"}`

`max_tokens: 0` is also rejected inside a [Message Batches](https://platform.claude.com/docs/en/build-with-claude/batch-processing) request. Pre-warming targets time-to-first-token, which does not apply to batch processing, and a cache entry written during batch processing would likely expire before the follow-up request runs.
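
If you derive pre-warm requests from the same parameters as real requests, a client-side check can catch these conflicts before the API does. The following is a minimal sketch, assuming the request body is a plain dictionary. `prewarm_conflicts` and its `in_batch` flag are hypothetical, and the check covers only the limitations listed in this section.

```python
def prewarm_conflicts(params: dict, in_batch: bool = False) -> list[str]:
    """Hypothetical helper: list settings that conflict with max_tokens: 0."""
    if params.get("max_tokens") != 0:
        return []  # These limitations apply only to zero-token requests.

    conflicts = []
    if params.get("stream"):
        conflicts.append("stream")
    if (params.get("thinking") or {}).get("type") == "enabled":
        conflicts.append("thinking")
    if (params.get("output_config") or {}).get("format") is not None:
        conflicts.append("output_config.format")
    if (params.get("tool_choice") or {}).get("type") in {"tool", "any"}:
        conflicts.append("tool_choice")
    if in_batch:  # Set by the caller when building a Message Batches request.
        conflicts.append("batch")
    return conflicts


params = {"max_tokens": 0, "stream": True, "tool_choice": {"type": "any"}}
print(prewarm_conflicts(params))  # ['stream', 'tool_choice']
```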

### Replacing the `max_tokens=1` workaround

Some applications send `max_tokens: 1` requests to warm the cache. Prefer `max_tokens: 0` where the request allows it: the model produces no output, so there is no single-token reply to discard and no output tokens are billed. The intent of the request is also unambiguous.

***

## Prompt caching examples

For detailed examples and best practices, see the [prompt caching recipe](https://platform.claude.com/cookbook/misc-prompt-caching) in the Claude Cookbook.

The following examples show common prompt caching patterns:

<AccordionGroup>
  <Accordion title="Large context caching example">
    <CodeGroup>
      ```bash cURL
      curl https://api.anthropic.com/v1/messages \
        -H "x-api-key: $ANTHROPIC_API_KEY" \
        -H "anthropic-version: 2026-10-21" \
        -H "content-type: application/json" \
        -d '{
          "model": "claude-opus-5-6",
          "max_tokens": 1024,
          "system": [
            {
              "type": "text",
              "text": "You are an AI assistant tasked with analyzing legal documents."
            },
            {
              "type": "text",
              "text": "Here is the full text of a complex legal agreement: [Insert full text of a 50-page legal agreement here]",
              "cache_control": {"type": "ephemeral"}
            }
          ],
          "messages": [
            {
              "role": "user",
              "content": "What are the key terms and conditions in this agreement?"
            }
          ]
        }'
      ```

      ```bash CLI
      ant messages create <<'YAML'
      model: claude-opus-5-6
      max_tokens: 1024
      system:
        - type: text
          text: You are an AI assistant tasked with analyzing legal documents.
        - type: text
          text: >-
            Here is the full text of a complex legal agreement:
            [Insert full text of a 50-page legal agreement here]
          cache_control:
            type: ephemeral
      messages:
        - role: user
          content: What are the key terms and conditions in this agreement?
      YAML
      ```

      ```python Python
      import anthropic

      client = anthropic.Anthropic()

      response = client.messages.create(
          model="claude-opus-5-6",
          max_tokens=1024,
          system=[
              {
                  "type": "text",
                  "text": "You are an AI assistant tasked with analyzing legal documents.",
              },
              {
                  "type": "text",
                  "text": "Here is the full text of a complex legal agreement: [Insert full text of a 50-page legal agreement here]",
                  "cache_control": {"type": "ephemeral"},
              },
          ],
          messages=[
              {
                  "role": "user",
                  "content": "What are the key terms and conditions in this agreement?",
              }
          ],
      )
      print(response.usage.model_dump_json())
      ```

      ```typescript TypeScript
      import Anthropic from "@anthropic-ai/sdk";

      const client = new Anthropic();

      const response = await client.messages.create({
        model: "claude-opus-5-6",
        max_tokens: 1024,
        system: [
          {
            type: "text",
            text: "You are an AI assistant tasked with analyzing legal documents."
          },
          {
            type: "text",
            text: "Here is the full text of a complex legal agreement: [Insert full text of a 50-page legal agreement here]",
            cache_control: { type: "ephemeral" }
          }
        ],
        messages: [
          {
            role: "user",
            content: "What are the key terms and conditions in this agreement?"
          }
        ]
      });
      console.log(response.usage);
      ```

      ```csharp C#
      AnthropicClient client = new();

      var parameters = new MessageCreateParams
      {
          Model = Model.ClaudeOpus5_6,
          MaxTokens = 1024,
          System = new MessageCreateParamsSystem(new List<TextBlockParam>
          {
              new TextBlockParam()
              {
                  Text = "You are an AI assistant tasked with analyzing legal documents.",
              },
              new TextBlockParam()
              {
                  Text = "Here is the full text of a complex legal agreement: [Insert full text of a 50-page legal agreement here]",
                  CacheControl = new CacheControlEphemeral(),
              },
          }),
          Messages =
          [
              new UserMessageParam
              {
                  Content = "What are the key terms and conditions in this agreement?"
              }
          ]
      };

      var message = await client.Messages.Create(parameters);
      Console.WriteLine(message.Usage);
      ```

      ```go Go
      client := anthropic.NewClient()

      response, err := client.Messages.New(context.TODO(), anthropic.MessageNewParams{
      	Model:     anthropic.ModelClaudeOpus5_6,
      	MaxTokens: 1024,
      	System: []anthropic.TextBlockParam{
      		{
      			Text: "You are an AI assistant tasked with analyzing legal documents.",
      		},
      		{
      			Text:         "Here is the full text of a complex legal agreement: [Insert full text of a 50-page legal agreement here]",
      			CacheControl: anthropic.NewCacheControlEphemeralParam(),
      		},
      	},
      	Messages: []anthropic.MessageParam{
      		anthropic.NewUserMessage(anthropic.NewTextBlock("What are the key terms and conditions in this agreement?")),
      	},
      })
      if err != nil {
      	log.Fatal(err)
      }
      fmt.Println(response.Usage.RawJSON())
      ```

      ```java Java
      import com.anthropic.models.messages.CacheControlEphemeral;
      // ...
      void main() {
          AnthropicClient client = AnthropicOkHttpClient.fromEnv();

          MessageCreateParams params = MessageCreateParams.builder()
              .model(Model.CLAUDE_OPUS_5_6)
              .maxTokens(1024)
              .systemOfTextBlockParams(
                  List.of(
                      TextBlockParam.builder()
                          .text("You are an AI assistant tasked with analyzing legal documents.")
                          .build(),
                      TextBlockParam.builder()
                          .text(
                              "Here is the full text of a complex legal agreement: [Insert full text of a 50-page legal agreement here]"
                          )
                          .cacheControl(CacheControlEphemeral.builder().build())
                          .build()
                  )
              )
              .addUserMessage("What are the key terms and conditions in this agreement?")
              .build();

          Message message = client.messages().create(params);
          IO.println(message.usage());
      }
      ```

      ```php PHP
      $client = new Client();

      $message = $client->messages->create(
          maxTokens: 1024,
          messages: [
              [
                  'role' => 'user',
                  'content' => 'What are the key terms and conditions in this agreement?'
              ]
          ],
          model: Model::CLAUDE_OPUS_5_6,
          system: [
              [
                  'type' => 'text',
                  'text' => 'You are an AI assistant tasked with analyzing legal documents.'
              ],
              [
                  'type' => 'text',
                  'text' => 'Here is the full text of a complex legal agreement: [Insert full text of a 50-page legal agreement here]',
                  'cache_control' => ['type' => 'ephemeral']
              ]
          ],
      );

      echo json_encode($message->usage), PHP_EOL;
      ```

      ```ruby Ruby
      require "anthropic"

      client = Anthropic::Client.new

      message = client.messages.create(
        model: Anthropic::Model::CLAUDE_OPUS_5_6,
        max_tokens: 1024,
        system_: [
          {
            type: "text",
            text: "You are an AI assistant tasked with analyzing legal documents."
          },
          {
            type: "text",
            text: "Here is the full text of a complex legal agreement: [Insert full text of a 50-page legal agreement here]",
            cache_control: { type: "ephemeral" }
          }
        ],
        messages: [
          {
            role: "user",
            content: "What are the key terms and conditions in this agreement?"
          }
        ]
      )
      puts message.usage
      ```

      ```rust Rust
      let client = Client::from_env()?;

      let agreement = "Here is the full text of a complex legal agreement: \
          [Insert full text of a 50-page legal agreement here]";
      let system = [
          TextBlockParam::new("You are an AI assistant tasked with analyzing legal documents."),
          TextBlockParam::new(agreement).cache_control(CacheControl::ephemeral()),
      ];
      let question = MessageParam::user("What are the key terms and conditions in this agreement?");
      let params = MessageCreateParams::builder()
          .model(Model::ClaudeOpus5_6)
          .max_tokens(1024)
          .messages([question])
          .system(system)
          .build();
      let response = client.messages().create(params).await?;
      println!("{}", serde_json::to_string(&response.usage)?);
      ```
    </CodeGroup>

    This example caches the system prompt, including the full text of the legal agreement, as a prefix and leaves the user message uncached.

    For the first request:

    * `input_tokens`: Number of tokens in the user message only
    * `cache_creation_input_tokens`: Number of tokens in the entire system prompt, including the legal document
    * `cache_read_input_tokens`: 0 (no cache hit on first request)

    For subsequent requests within the cache lifetime:

    * `input_tokens`: Number of tokens in the user message only
    * `cache_creation_input_tokens`: 0 (no new cache creation)
    * `cache_read_input_tokens`: Number of tokens in the entire cached system prompt
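
    Because `input_tokens` counts only the uncached portion, the full prompt size is the sum of all three fields. The following is a minimal sketch of that arithmetic. The token counts are made-up placeholders, and both helper functions are hypothetical.

    ```python
    def total_input_tokens(usage: dict) -> int:
        """Hypothetical helper: uncached + newly cached + cache-read tokens."""
        return (
            usage["input_tokens"]
            + usage["cache_creation_input_tokens"]
            + usage["cache_read_input_tokens"]
        )


    def cache_read_share(usage: dict) -> float:
        """Hypothetical helper: fraction of the prompt served from the cache."""
        total = total_input_tokens(usage)
        return usage["cache_read_input_tokens"] / total if total else 0.0


    # Placeholder counts: a 30,000-token system prompt and a 12-token question.
    first = {
        "input_tokens": 12,
        "cache_creation_input_tokens": 30_000,
        "cache_read_input_tokens": 0,
    }
    later = {
        "input_tokens": 12,
        "cache_creation_input_tokens": 0,
        "cache_read_input_tokens": 30_000,
    }

    print(total_input_tokens(first), f"{cache_read_share(first):.2%}")  # 30012 0.00%
    print(total_input_tokens(later), f"{cache_read_share(later):.2%}")  # 30012 99.96%
    ```

    The total is the same for both requests. Only the split between cache writes and cache reads changes.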
  </Accordion>

  <Accordion title="Caching tool definitions">
    To cache tool definitions, place `cache_control` on the last tool in your `tools` array. That tool and all tools defined before it are cached as a single prefix.

    ```json
    {
      "model": "claude-opus-5-6",
      "max_tokens": 1024,
      "tools": [
        {
          "name": "get_weather",
          "description": "Get the current weather in a given location",
          "input_schema": {
            "type": "object",
            "properties": { "location": { "type": "string" } },
            "required": ["location"]
          }
        },
        {
          "name": "get_time",
          "description": "Get the current time in a given time zone",
          "input_schema": {
            "type": "object",
            "properties": { "timezone": { "type": "string" } },
            "required": ["timezone"]
          },
          "cache_control": { "type": "ephemeral" }
        }
      ],
      "messages": [{ "role": "user", "content": "What is the weather and time in New York?" }]
    }
    ```

    Provided the tool definitions meet the model's minimum cacheable length, `cache_creation_input_tokens` reflects their combined token count on the first request. On subsequent requests within the cache lifetime, those tokens appear under `cache_read_input_tokens` instead.
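
    If your application assembles the `tools` array at runtime, you can add the breakpoint programmatically. The following is a minimal sketch, assuming tools are plain dictionaries and that you want a single breakpoint for the whole array. `with_cached_tools` is a hypothetical helper, and the tool schemas are shortened for brevity.

    ```python
    import copy


    def with_cached_tools(tools: list[dict]) -> list[dict]:
        """Hypothetical helper: return a copy with one breakpoint on the last tool."""
        cached = copy.deepcopy(tools)  # Leave the caller's definitions unchanged.
        for tool in cached:
            tool.pop("cache_control", None)  # Drop any leftover breakpoints.
        if cached:
            cached[-1]["cache_control"] = {"type": "ephemeral"}
        return cached


    # Shortened versions of the tool definitions in this example.
    tools = [
        {"name": "get_weather", "input_schema": {"type": "object"}},
        {"name": "get_time", "input_schema": {"type": "object"}},
    ]
    print(["cache_control" in tool for tool in with_cached_tools(tools)])  # [False, True]
    ```

    Keep the tool order stable across requests, because reordering tools changes the prefix and causes a cache miss.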

    For details on how tool definitions, `defer_loading`, and cache invalidation interact, see [Tool use with prompt caching](https://platform.claude.com/docs/en/agents-and-tools/tool-use/tool-use-with-prompt-caching).
  </Accordion>

  <Accordion title="Continuing a multi-turn conversation">
    <CodeGroup>
      ```bash cURL
      curl https://api.anthropic.com/v1/messages \
        -H "x-api-key: $ANTHROPIC_API_KEY" \
        -H "anthropic-version: 2026-10-21" \
        -H "content-type: application/json" \
        -d '{
          "model": "claude-opus-5-6",
          "max_tokens": 1024,
          "system": [
            {
              "type": "text",
              "text": "...long system prompt",
              "cache_control": {"type": "ephemeral"}
            }
          ],
          "messages": [
            {
              "role": "user",
              "content": [
                {
                  "type": "text",
                  "text": "Hello, can you tell me more about the solar system?"
                }
              ]
            },
            {
              "role": "assistant",
              "content": "Certainly! The solar system is the collection of celestial bodies that orbit our Sun. It consists of eight planets, numerous moons, asteroids, comets, and other objects. The planets, in order from closest to farthest from the Sun, are: Mercury, Venus, Earth, Mars, Jupiter, Saturn, Uranus, and Neptune. Each planet has its own unique characteristics and features. Is there a specific aspect of the solar system you would like to know more about?"
            },
            {
              "role": "user",
              "content": [
                {
                  "type": "text",
                  "text": "Good to know."
                },
                {
                  "type": "text",
                  "text": "Tell me more about Mars.",
                  "cache_control": {"type": "ephemeral"}
                }
              ]
            }
          ]
        }'
      ```

      ```bash CLI
      ant messages create <<'YAML'
      model: claude-opus-5-6
      max_tokens: 1024
      system:
        - type: text
          text: "...long system prompt"
          cache_control:
            type: ephemeral
      messages:
        - role: user
          content:
            - type: text
              text: Hello, can you tell me more about the solar system?
        - role: assistant
          content: >-
            Certainly! The solar system is the collection of celestial bodies that
            orbit our Sun. It consists of eight planets, numerous moons, asteroids,
            comets, and other objects. The planets, in order from closest to farthest
            from the Sun, are: Mercury, Venus, Earth, Mars, Jupiter, Saturn, Uranus,
            and Neptune. Each planet has its own unique characteristics and features.
            Is there a specific aspect of the solar system you would like to know
            more about?
        - role: user
          content:
            - type: text
              text: Good to know.
            - type: text
              text: Tell me more about Mars.
              cache_control:
                type: ephemeral
      YAML
      ```

      ```python Python
      import anthropic

      client = anthropic.Anthropic()

      response = client.messages.create(
          model="claude-opus-5-6",
          max_tokens=1024,
          system=[
              {
                  "type": "text",
                  "text": "...long system prompt",
                  "cache_control": {"type": "ephemeral"},
              }
          ],
          messages=[
              # ...long conversation so far
              {
                  "role": "user",
                  "content": [
                      {
                          "type": "text",
                          "text": "Hello, can you tell me more about the solar system?",
                      }
                  ],
              },
              {
                  "role": "assistant",
                  "content": "Certainly! The solar system is the collection of celestial bodies that orbit our Sun. It consists of eight planets, numerous moons, asteroids, comets, and other objects. The planets, in order from closest to farthest from the Sun, are: Mercury, Venus, Earth, Mars, Jupiter, Saturn, Uranus, and Neptune. Each planet has its own unique characteristics and features. Is there a specific aspect of the solar system you'd like to know more about?",
              },
              {
                  "role": "user",
                  "content": [
                      {"type": "text", "text": "Good to know."},
                      {
                          "type": "text",
                          "text": "Tell me more about Mars.",
                          "cache_control": {"type": "ephemeral"},
                      },
                  ],
              },
          ],
      )
      print(response.usage.model_dump_json())
      ```

      ```typescript TypeScript
      import Anthropic from "@anthropic-ai/sdk";

      const client = new Anthropic();

      const response = await client.messages.create({
        model: "claude-opus-5-6",
        max_tokens: 1024,
        system: [
          {
            type: "text",
            text: "...long system prompt",
            cache_control: { type: "ephemeral" }
          }
        ],
        messages: [
          // ...long conversation so far
          {
            role: "user",
            content: [
              {
                type: "text",
                text: "Hello, can you tell me more about the solar system?"
              }
            ]
          },
          {
            role: "assistant",
            content:
              "Certainly! The solar system is the collection of celestial bodies that orbit our Sun. It consists of eight planets, numerous moons, asteroids, comets, and other objects. The planets, in order from closest to farthest from the Sun, are: Mercury, Venus, Earth, Mars, Jupiter, Saturn, Uranus, and Neptune. Each planet has its own unique characteristics and features. Is there a specific aspect of the solar system you'd like to know more about?"
          },
          {
            role: "user",
            content: [
              {
                type: "text",
                text: "Good to know."
              },
              {
                type: "text",
                text: "Tell me more about Mars.",
                cache_control: { type: "ephemeral" }
              }
            ]
          }
        ]
      });
      console.log(response.usage);
      ```

      ```csharp C#
      using Anthropic;
      using Anthropic.Models.Messages;

      AnthropicClient client = new();

      var parameters = new MessageCreateParams
      {
          Model = Model.ClaudeOpus5_6,
          MaxTokens = 1024,
          System = new MessageCreateParamsSystem(new List<TextBlockParam>
          {
              new TextBlockParam()
              {
                  Text = "...long system prompt",
                  CacheControl = new CacheControlEphemeral(),
              },
          }),
          Messages =
          [
              new UserMessageParam
              {
                  Content = new List<ContentBlockParam>
                  {
                      new ContentBlockParam(new TextBlockParam("Hello, can you tell me more about the solar system?")),
                  },
              },
              new AssistantMessageParam
              {
                  Content = "Certainly! The solar system is the collection of celestial bodies that orbit our Sun. It consists of eight planets, numerous moons, asteroids, comets, and other objects. The planets, in order from closest to farthest from the Sun, are: Mercury, Venus, Earth, Mars, Jupiter, Saturn, Uranus, and Neptune. Each planet has its own unique characteristics and features. Is there a specific aspect of the solar system you would like to know more about?"
              },
              new UserMessageParam
              {
                  Content = new List<ContentBlockParam>
                  {
                      new ContentBlockParam(new TextBlockParam("Good to know.")),
                      new ContentBlockParam(new TextBlockParam()
                      {
                          Text = "Tell me more about Mars.",
                          CacheControl = new CacheControlEphemeral(),
                      }),
                  }
              }
          ]
      };

      var message = await client.Messages.Create(parameters);
      Console.WriteLine(message.Usage);
      ```

      ```go Go
      package main

      import (
      	"context"
      	"fmt"
      	"log"

      	"github.com/anthropics/anthropic-sdk-go/v2"
      )

      func main() {
      	client := anthropic.NewClient()

      	response, err := client.Messages.New(context.TODO(), anthropic.MessageNewParams{
      		Model:     anthropic.ModelClaudeOpus5_6,
      		MaxTokens: 1024,
      		System: []anthropic.TextBlockParam{
      			{
      				Text:         "...long system prompt",
      				CacheControl: anthropic.NewCacheControlEphemeralParam(),
      			},
      		},
      		Messages: []anthropic.MessageParam{
      			anthropic.NewUserMessage(anthropic.NewTextBlock("Hello, can you tell me more about the solar system?")),
      			anthropic.NewAssistantMessage(anthropic.NewTextBlock("Certainly! The solar system is the collection of celestial bodies that orbit our Sun. It consists of eight planets, numerous moons, asteroids, comets, and other objects. The planets, in order from closest to farthest from the Sun, are: Mercury, Venus, Earth, Mars, Jupiter, Saturn, Uranus, and Neptune. Each planet has its own unique characteristics and features. Is there a specific aspect of the solar system you would like to know more about?")),
      			anthropic.NewUserMessage(
      				anthropic.NewTextBlock("Good to know."),
      				// Cache breakpoint on the final block of the final message
      				anthropic.ContentBlockParamUnion{OfText: &anthropic.TextBlockParam{
      					Text:         "Tell me more about Mars.",
      					CacheControl: anthropic.NewCacheControlEphemeralParam(),
      				}},
      			),
      		},
      	})
      	if err != nil {
      		log.Fatal(err)
      	}
      	fmt.Println(response.Usage.RawJSON())
      }
      ```

      ```java Java
      import com.anthropic.models.messages.CacheControlEphemeral;
      // ...
      void main() {
          AnthropicClient client = AnthropicOkHttpClient.fromEnv();

          // Create the system prompt with a cache breakpoint
          TextBlockParam systemPrompt = TextBlockParam.builder()
              .text("...long system prompt")
              .cacheControl(CacheControlEphemeral.builder().build())
              .build();

          // Create message params
          MessageCreateParams params = MessageCreateParams.builder()
              .model(Model.CLAUDE_OPUS_5_6)
              .maxTokens(1024)
              .systemOfTextBlockParams(List.of(systemPrompt))
              // First user message (without cache control)
              .addUserMessage("Hello, can you tell me more about the solar system?")
              // Assistant response
              .addAssistantMessage(
                  "Certainly! The solar system is the collection of celestial bodies that orbit our Sun. It consists of eight planets, numerous moons, asteroids, comets, and other objects. The planets, in order from closest to farthest from the Sun, are: Mercury, Venus, Earth, Mars, Jupiter, Saturn, Uranus, and Neptune. Each planet has its own unique characteristics and features. Is there a specific aspect of the solar system you would like to know more about?"
              )
              // Second user message (cache control on its final block)
              .addUserMessageOfContentBlockParams(
                  List.of(
                      ContentBlockParam.ofText(TextBlockParam.builder()
                          .text("Good to know.")
                          .build()),
                      ContentBlockParam.ofText(
                          TextBlockParam.builder()
                              .text("Tell me more about Mars.")
                              .cacheControl(CacheControlEphemeral.builder().build())
                              .build()
                      )
                  )
              )
              .build();

          Message message = client.messages().create(params);
          IO.println(message.usage());
      }
      ```

      ```php PHP
      use Anthropic\Client;
      use Anthropic\Messages\Model;

      $client = new Client();

      $message = $client->messages->create(
          maxTokens: 1024,
          messages: [
              [
                  'role' => 'user',
                  'content' => [
                      [
                          'type' => 'text',
                          'text' => 'Hello, can you tell me more about the solar system?'
                      ]
                  ]
              ],
              [
                  'role' => 'assistant',
                  'content' => 'Certainly! The solar system is the collection of celestial bodies that orbit our Sun. It consists of eight planets, numerous moons, asteroids, comets, and other objects. The planets, in order from closest to farthest from the Sun, are: Mercury, Venus, Earth, Mars, Jupiter, Saturn, Uranus, and Neptune. Each planet has its own unique characteristics and features. Is there a specific aspect of the solar system you would like to know more about?'
              ],
              [
                  'role' => 'user',
                  'content' => [
                      ['type' => 'text', 'text' => 'Good to know.'],
                      [
                          'type' => 'text',
                          'text' => 'Tell me more about Mars.',
                          'cache_control' => ['type' => 'ephemeral']
                      ]
                  ]
              ]
          ],
          model: Model::CLAUDE_OPUS_5_6,
          system: [
              [
                  'type' => 'text',
                  'text' => '...long system prompt',
                  'cache_control' => ['type' => 'ephemeral']
              ]
          ],
      );

      echo json_encode($message->usage), PHP_EOL;
      ```

      ```ruby Ruby
      require "anthropic"

      client = Anthropic::Client.new

      message = client.messages.create(
        model: Anthropic::Model::CLAUDE_OPUS_5_6,
        max_tokens: 1024,
        system_: [
          {
            type: "text",
            text: "...long system prompt",
            cache_control: { type: "ephemeral" }
          }
        ],
        messages: [
          {
            role: "user",
            content: [
              {
                type: "text",
                text: "Hello, can you tell me more about the solar system?"
              }
            ]
          },
          {
            role: "assistant",
            content: "Certainly! The solar system is the collection of celestial bodies that orbit our Sun. It consists of eight planets, numerous moons, asteroids, comets, and other objects. The planets, in order from closest to farthest from the Sun, are: Mercury, Venus, Earth, Mars, Jupiter, Saturn, Uranus, and Neptune. Each planet has its own unique characteristics and features. Is there a specific aspect of the solar system you would like to know more about?"
          },
          {
            role: "user",
            content: [
              { type: "text", text: "Good to know." },
              {
                type: "text",
                text: "Tell me more about Mars.",
                cache_control: { type: "ephemeral" }
              }
            ]
          }
        ]
      )
      puts message.usage
      ```

      ```rust Rust
      let client = Client::from_env()?;

      let system =
          TextBlockParam::new("...long system prompt").cache_control(CacheControl::ephemeral());
      let answer = "Certainly! The solar system is the collection of celestial bodies that orbit \
          our Sun. It consists of eight planets, numerous moons, asteroids, comets, and other \
          objects. The planets, in order from closest to farthest from the Sun, are: Mercury, \
          Venus, Earth, Mars, Jupiter, Saturn, Uranus, and Neptune. Each planet has its own \
          unique characteristics and features. Is there a specific aspect of the solar system \
          you'd like to know more about?";
      let messages = [
          // ...long conversation so far
          MessageParam::user("Hello, can you tell me more about the solar system?"),
          MessageParam::assistant(answer),
          MessageParam::user([
              TextBlockParam::new("Good to know."),
              TextBlockParam::new("Tell me more about Mars.")
                  .cache_control(CacheControl::ephemeral()),
          ]),
      ];
      let params = MessageCreateParams::builder()
          .model(Model::ClaudeOpus5_6)
          .max_tokens(1024)
          .messages(messages)
          .system([system])
          .build();
      let response = client.messages().create(params).await?;
      println!("{}", serde_json::to_string(&response.usage)?);
      ```
    </CodeGroup>

    This example shows how to cache a multi-turn conversation incrementally.

    On each turn, mark the final block of the final message with `cache_control` so the conversation is cached as it grows. For each follow-up request, the system automatically finds and uses the longest previously cached sequence of blocks. You don’t need to mark blocks from earlier turns again: a request made within 5 minutes still reads them from the cache and refreshes their lifetime.
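
    In an application loop, this means moving the marker forward before every request. The following is a minimal sketch, assuming the conversation contains only text blocks. The `markFinalBlock` helper and the three types are hypothetical names for illustration, not SDK definitions.

    ```typescript
    // Hypothetical, simplified types (assumption: text blocks only).
    type TextBlock = { type: "text"; text: string; cache_control?: { type: "ephemeral" } };
    type Turn = { role: "user" | "assistant"; content: string | TextBlock[] };
    type BlockTurn = { role: "user" | "assistant"; content: TextBlock[] };

    // Hypothetical helper: returns a copy with one marker, on the final block.
    function markFinalBlock(turns: Turn[]): BlockTurn[] {
      // Copy every turn as an array of blocks, dropping markers from earlier turns.
      const result = turns.map(
        (turn): BlockTurn => ({
          role: turn.role,
          content:
            typeof turn.content === "string"
              ? [{ type: "text", text: turn.content }]
              : turn.content.map((block) => ({ type: block.type, text: block.text }))
        })
      );

      // Mark the final block of the final message, if there is one.
      const lastTurn = result[result.length - 1];
      const lastBlock = lastTurn?.content[lastTurn.content.length - 1];
      if (lastBlock) {
        lastBlock.cache_control = { type: "ephemeral" };
      }
      return result;
    }

    const conversation: Turn[] = [
      {
        role: "user",
        content: [
          {
            type: "text",
            text: "Hello, can you tell me more about the solar system?",
            cache_control: { type: "ephemeral" } // marker left over from the previous turn
          }
        ]
      },
      { role: "assistant", content: "Certainly!" },
      { role: "user", content: "Tell me more about Mars." }
    ];

    const messages = markFinalBlock(conversation);
    console.log(JSON.stringify(messages, null, 2));
    ```

    Dropping the older markers keeps breakpoints from piling up as the conversation grows, and copying the blocks leaves your stored conversation unchanged.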

    The system prompt also carries `cache_control`. If its cache entry is evicted after more than 5 minutes without use, this marker causes the next request to write it back to the cache.
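
    To see how lookup, refresh, and eviction interact, consider this toy in-memory model. It is a sketch of the described behavior, not the API's implementation. `ToyPrefixCache` and its method are hypothetical, and the model assumes several simplifications: it counts blocks instead of tokens, ignores the minimum cacheable length, and searches back through every block.

    ```typescript
    const TTL_SECONDS = 5 * 60; // the 5-minute lifetime

    // Hypothetical toy model (assumption: counts blocks, not tokens).
    class ToyPrefixCache {
      // Maps a serialized prefix to the time it was last written or read.
      private lastUsed: Record<string, number | undefined> = {};

      // Each breakpoint is the length of the prefix it covers, in blocks.
      request(blocks: string[], breakpoints: number[], now: number) {
        const key = (n: number) => JSON.stringify(blocks.slice(0, n));
        const last = Math.max(...breakpoints);

        // Find the longest unexpired prefix and refresh its lifetime.
        let read = 0;
        for (let n = last; n > 0; n--) {
          const seen = this.lastUsed[key(n)];
          if (seen !== undefined && now - seen <= TTL_SECONDS) {
            read = n;
            this.lastUsed[key(n)] = now;
            break;
          }
        }

        // Store an entry at every breakpoint, re-adding any that expired.
        for (const n of breakpoints) {
          this.lastUsed[key(n)] = now;
        }
        return { read, written: last - read };
      }
    }

    const toy = new ToyPrefixCache();
    // First turn: nothing is cached yet. Result: read 0, written 2.
    console.log(toy.request(["sys", "u1"], [1, 2], 0));
    // Two minutes later: the unmarked first turn is still read. Result: read 2, written 2.
    console.log(toy.request(["sys", "u1", "a1", "u2"], [1, 4], 120));
    // After a long pause: every entry has expired. Result: read 0, written 6.
    console.log(toy.request(["sys", "u1", "a1", "u2", "a2", "u3"], [1, 6], 1000));
    // A different first message reuses the re-added system entry. Result: read 1, written 1.
    console.log(toy.request(["sys", "other"], [1, 2], 1030));
    ```

    In this model, the last request gets a hit only because the system prompt has its own breakpoint.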

    This approach keeps the full context of an ongoing conversation available without reprocessing the same history on every turn.

    When this is set up properly, you should see the following in the usage response of each request:

    * `input_tokens`: Number of tokens in the new user message (minimal)
    * `cache_creation_input_tokens`: Number of tokens in the new assistant and user turns
    * `cache_read_input_tokens`: Number of tokens in the conversation up to the previous turn
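
    These three fields give you a quick way to check that caching works across turns. The sketch below assumes the breakpoint is on the final block and that earlier content doesn't change between requests. The type and helper names are hypothetical, and the token counts are made up for illustration.

    ```typescript
    // Hypothetical subset of the usage fields; missing cache counts are treated as 0.
    type CacheUsage = {
      input_tokens: number;
      cache_creation_input_tokens?: number | null;
      cache_read_input_tokens?: number | null;
    };

    // Tokens covered by the cache in this request, whether read or newly written.
    function cachedPrefixTokens(usage: CacheUsage): number {
      return (usage.cache_read_input_tokens ?? 0) + (usage.cache_creation_input_tokens ?? 0);
    }

    // Total prompt size: cached prefix plus the tokens after the last breakpoint.
    function totalInputTokens(usage: CacheUsage): number {
      return cachedPrefixTokens(usage) + usage.input_tokens;
    }

    // True if this request read at least everything the previous request cached.
    function reusedPreviousPrefix(previous: CacheUsage, current: CacheUsage): boolean {
      const expected = cachedPrefixTokens(previous);
      return expected > 0 && (current.cache_read_input_tokens ?? 0) >= expected;
    }

    // Made-up values for illustration, not real API output.
    const turnOne: CacheUsage = {
      input_tokens: 3,
      cache_creation_input_tokens: 5000,
      cache_read_input_tokens: 0
    };
    const turnTwo: CacheUsage = {
      input_tokens: 3,
      cache_creation_input_tokens: 150,
      cache_read_input_tokens: 5000
    };

    console.log(totalInputTokens(turnTwo)); // 5153
    console.log(reusedPreviousPrefix(turnOne, turnTwo)); // true
    ```

    A `false` result suggests that the entry expired, that earlier content changed, or that the previous prompt wasn't cached at all.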
  </Accordion>

  <Accordion title="Putting it all together: multiple cache breakpoints">
    <CodeGroup>
      ```bash cURL
      curl https://api.anthropic.com/v1/messages \
        -H "x-api-key: $ANTHROPIC_API_KEY" \
        -H "anthropic-version: 2026-10-21" \
        -H "content-type: application/json" \
        -d '{
          "model": "claude-opus-5-6",
          "max_tokens": 1024,
          "tools": [
            {
              "name": "search_documents",
              "description": "Search through the knowledge base",
              "input_schema": {
                "type": "object",
                "properties": {
                  "query": {
                    "type": "string",
                    "description": "Search query"
                  }
                },
                "required": ["query"]
              }
            },
            {
              "name": "get_document",
              "description": "Retrieve a specific document by ID",
              "input_schema": {
                "type": "object",
                "properties": {
                  "doc_id": {
                    "type": "string",
                    "description": "Document ID"
                  }
                },
                "required": ["doc_id"]
              },
              "cache_control": {"type": "ephemeral"}
            }
          ],
          "system": [
            {
              "type": "text",
              "text": "You are a helpful research assistant with access to a document knowledge base.\n\n# Instructions\n- Always search for relevant documents before answering\n- Provide citations for your sources\n- Be objective and accurate in your responses\n- If multiple documents contain relevant information, synthesize them\n- Acknowledge when information is not available in the knowledge base",
              "cache_control": {"type": "ephemeral"}
            },
            {
              "type": "text",
              "text": "# Knowledge Base Context\n\nHere are the relevant documents for this conversation:\n\n## Document 1: Solar System Overview\nThe solar system consists of the Sun and all objects that orbit it...\n\n## Document 2: Planetary Characteristics\nEach planet has unique features. Mercury is the smallest planet...\n\n## Document 3: Mars Exploration\nMars has been a target of exploration for decades...\n\n[Additional documents...]",
              "cache_control": {"type": "ephemeral"}
            }
          ],
          "messages": [
            {
              "role": "user",
              "content": "Can you search for information about Mars rovers?"
            },
            {
              "role": "assistant",
              "content": [
                {
                  "type": "tool_use",
                  "id": "tool_1",
                  "name": "search_documents",
                  "input": {"query": "Mars rovers"}
                }
              ]
            },
            {
              "role": "user",
              "content": [
                {
                  "type": "tool_result",
                  "tool_use_id": "tool_1",
                  "content": "Found 3 relevant documents: Document 3 (Mars Exploration), Document 7 (Rover Technology), Document 9 (Mission History)"
                }
              ]
            },
            {
              "role": "assistant",
              "content": [
                {
                  "type": "text",
                  "text": "I found 3 relevant documents about Mars rovers. Let me get more details from the Mars Exploration document."
                }
              ]
            },
            {
              "role": "user",
              "content": [
                {
                  "type": "text",
                  "text": "Yes, please tell me about the Perseverance rover specifically.",
                  "cache_control": {"type": "ephemeral"}
                }
              ]
            }
          ]
        }'
      ```

      ```bash CLI
      ant messages create <<'YAML'
      model: claude-opus-5-6
      max_tokens: 1024
      tools:
        - name: search_documents
          description: Search through the knowledge base
          input_schema:
            type: object
            properties:
              query:
                type: string
                description: Search query
            required: [query]
        - name: get_document
          description: Retrieve a specific document by ID
          input_schema:
            type: object
            properties:
              doc_id:
                type: string
                description: Document ID
            required: [doc_id]
          cache_control:
            type: ephemeral
      system:
        - type: text
          text: |-
            You are a helpful research assistant with access to a document knowledge base.

            # Instructions
            - Always search for relevant documents before answering
            - Provide citations for your sources
            - Be objective and accurate in your responses
            - If multiple documents contain relevant information, synthesize them
            - Acknowledge when information is not available in the knowledge base
          cache_control:
            type: ephemeral
        - type: text
          text: |-
            # Knowledge Base Context

            Here are the relevant documents for this conversation:

            ## Document 1: Solar System Overview
            The solar system consists of the Sun and all objects that orbit it...

            ## Document 2: Planetary Characteristics
            Each planet has unique features. Mercury is the smallest planet...

            ## Document 3: Mars Exploration
            Mars has been a target of exploration for decades...

            [Additional documents...]
          cache_control:
            type: ephemeral
      messages:
        - role: user
          content: Can you search for information about Mars rovers?
        - role: assistant
          content:
            - type: tool_use
              id: tool_1
              name: search_documents
              input:
                query: Mars rovers
        - role: user
          content:
            - type: tool_result
              tool_use_id: tool_1
              content: >-
                Found 3 relevant documents: Document 3 (Mars Exploration),
                Document 7 (Rover Technology), Document 9 (Mission History)
        - role: assistant
          content:
            - type: text
              text: >-
                I found 3 relevant documents about Mars rovers. Let me get more
                details from the Mars Exploration document.
        - role: user
          content:
            - type: text
              text: Yes, please tell me about the Perseverance rover specifically.
              cache_control:
                type: ephemeral
      YAML
      ```

      ```python Python
      import anthropic

      client = anthropic.Anthropic()

      response = client.messages.create(
          model="claude-opus-5-6",
          max_tokens=1024,
          tools=[
              {
                  "name": "search_documents",
                  "description": "Search through the knowledge base",
                  "input_schema": {
                      "type": "object",
                      "properties": {
                          "query": {"type": "string", "description": "Search query"}
                      },
                      "required": ["query"],
                  },
              },
              {
                  "name": "get_document",
                  "description": "Retrieve a specific document by ID",
                  "input_schema": {
                      "type": "object",
                      "properties": {
                          "doc_id": {"type": "string", "description": "Document ID"}
                      },
                      "required": ["doc_id"],
                  },
                  # Breakpoint on the last tool caches all tool definitions
                  "cache_control": {"type": "ephemeral"},
              },
          ],
          system=[
              {
                  "type": "text",
                  "text": """You are a helpful research assistant with access to a document knowledge base.

      # Instructions
      - Always search for relevant documents before answering
      - Provide citations for your sources
      - Be objective and accurate in your responses
      - If multiple documents contain relevant information, synthesize them
      - Acknowledge when information is not available in the knowledge base""",
                  # Caches the prefix through the instructions
                  "cache_control": {"type": "ephemeral"},
              },
              {
                  "type": "text",
                  "text": """# Knowledge Base Context

      Here are the relevant documents for this conversation:

      ## Document 1: Solar System Overview
      The solar system consists of the Sun and all objects that orbit it...

      ## Document 2: Planetary Characteristics
      Each planet has unique features. Mercury is the smallest planet...

      ## Document 3: Mars Exploration
      Mars has been a target of exploration for decades...

      [Additional documents...]""",
                  # Caches the prefix through the knowledge base documents
                  "cache_control": {"type": "ephemeral"},
              },
          ],
          messages=[
              {
                  "role": "user",
                  "content": "Can you search for information about Mars rovers?",
              },
              {
                  "role": "assistant",
                  "content": [
                      {
                          "type": "tool_use",
                          "id": "tool_1",
                          "name": "search_documents",
                          "input": {"query": "Mars rovers"},
                      }
                  ],
              },
              {
                  "role": "user",
                  "content": [
                      {
                          "type": "tool_result",
                          "tool_use_id": "tool_1",
                          "content": "Found 3 relevant documents: Document 3 (Mars Exploration), Document 7 (Rover Technology), Document 9 (Mission History)",
                      }
                  ],
              },
              {
                  "role": "assistant",
                  "content": [
                      {
                          "type": "text",
                          "text": "I found 3 relevant documents about Mars rovers. Let me get more details from the Mars Exploration document.",
                      }
                  ],
              },
              {
                  "role": "user",
                  "content": [
                      {
                          "type": "text",
                          "text": "Yes, please tell me about the Perseverance rover specifically.",
                          # Caches the prefix through the conversation history
                          "cache_control": {"type": "ephemeral"},
                      }
                  ],
              },
          ],
      )
      print(response.usage.model_dump_json())
      ```

      ```typescript TypeScript
      import Anthropic from "@anthropic-ai/sdk";

      const client = new Anthropic();

      const response = await client.messages.create({
        model: "claude-opus-5-6",
        max_tokens: 1024,
        tools: [
          {
            name: "search_documents",
            description: "Search through the knowledge base",
            input_schema: {
              type: "object",
              properties: {
                query: {
                  type: "string",
                  description: "Search query"
                }
              },
              required: ["query"]
            }
          },
          {
            name: "get_document",
            description: "Retrieve a specific document by ID",
            input_schema: {
              type: "object",
              properties: {
                doc_id: {
                  type: "string",
                  description: "Document ID"
                }
              },
              required: ["doc_id"]
            },
            // Breakpoint on the last tool caches all tool definitions
            cache_control: { type: "ephemeral" }
          }
        ],
        system: [
          {
            type: "text",
            text: `You are a helpful research assistant with access to a document knowledge base.

      # Instructions
      - Always search for relevant documents before answering
      - Provide citations for your sources
      - Be objective and accurate in your responses
      - If multiple documents contain relevant information, synthesize them
      - Acknowledge when information is not available in the knowledge base`,
            // Caches the prefix through the instructions
            cache_control: { type: "ephemeral" }
          },
          {
            type: "text",
            text: `# Knowledge Base Context

      Here are the relevant documents for this conversation:

      ## Document 1: Solar System Overview
      The solar system consists of the Sun and all objects that orbit it...

      ## Document 2: Planetary Characteristics
      Each planet has unique features. Mercury is the smallest planet...

      ## Document 3: Mars Exploration
      Mars has been a target of exploration for decades...

      [Additional documents...]`,
            // Caches the prefix through the knowledge base documents
            cache_control: { type: "ephemeral" }
          }
        ],
        messages: [
          {
            role: "user",
            content: "Can you search for information about Mars rovers?"
          },
          {
            role: "assistant",
            content: [
              {
                type: "tool_use",
                id: "tool_1",
                name: "search_documents",
                input: { query: "Mars rovers" }
              }
            ]
          },
          {
            role: "user",
            content: [
              {
                type: "tool_result",
                tool_use_id: "tool_1",
                content:
                  "Found 3 relevant documents: Document 3 (Mars Exploration), Document 7 (Rover Technology), Document 9 (Mission History)"
              }
            ]
          },
          {
            role: "assistant",
            content: [
              {
                type: "text",
                text: "I found 3 relevant documents about Mars rovers. Let me get more details from the Mars Exploration document."
              }
            ]
          },
          {
            role: "user",
            content: [
              {
                type: "text",
                text: "Yes, please tell me about the Perseverance rover specifically.",
                // Caches the prefix through the conversation history
                cache_control: { type: "ephemeral" }
              }
            ]
          }
        ]
      });
      console.log(response.usage);
      ```

      ```csharp C#
      using System.Text.Json;
      using Anthropic;
      using Anthropic.Models.Messages;

      AnthropicClient client = new();

      var parameters = new MessageCreateParams
      {
          Model = Model.ClaudeOpus5_6,
          MaxTokens = 1024,
          Tools =
          [
              new ToolUnion(new Tool()
              {
                  Name = "search_documents",
                  Description = "Search through the knowledge base",
                  InputSchema = new InputSchema()
                  {
                      Properties = new Dictionary<string, JsonElement>
                      {
                          ["query"] = JsonSerializer.SerializeToElement(new { type = "string", description = "Search query" }),
                      },
                      Required = ["query"],
                  },
              }),
              new ToolUnion(new Tool()
              {
                  Name = "get_document",
                  Description = "Retrieve a specific document by ID",
                  InputSchema = new InputSchema()
                  {
                      Properties = new Dictionary<string, JsonElement>
                      {
                          ["doc_id"] = JsonSerializer.SerializeToElement(new { type = "string", description = "Document ID" }),
                      },
                      Required = ["doc_id"],
                  },
                  CacheControl = new CacheControlEphemeral(),
              }),
          ],
          System = new MessageCreateParamsSystem(new List<TextBlockParam>
          {
              new TextBlockParam()
              {
                  Text = """
                      You are a helpful research assistant with access to a document knowledge base.

                      # Instructions
                      - Always search for relevant documents before answering
                      - Provide citations for your sources
                      - Be objective and accurate in your responses
                      - If multiple documents contain relevant information, synthesize them
                      - Acknowledge when information is not available in the knowledge base
                      """,
                  CacheControl = new CacheControlEphemeral(),
              },
              new TextBlockParam()
              {
                  Text = """
                      # Knowledge Base Context

                      Here are the relevant documents for this conversation:

                      ## Document 1: Solar System Overview
                      The solar system consists of the Sun and all objects that orbit it...

                      ## Document 2: Planetary Characteristics
                      Each planet has unique features. Mercury is the smallest planet...

                      ## Document 3: Mars Exploration
                      Mars has been a target of exploration for decades...

                      [Additional documents...]
                      """,
                  CacheControl = new CacheControlEphemeral(),
              },
          }),
          Messages =
          [
              new UserMessageParam { Content = "Can you search for information about Mars rovers?" },
              new AssistantMessageParam
              {
                  Content = new List<ContentBlockParam>
                  {
                      new ContentBlockParam(new ToolUseBlockParam()
                      {
                          ID = "tool_1",
                          Name = "search_documents",
                          Input = new Dictionary<string, JsonElement>
                          {
                              ["query"] = JsonSerializer.SerializeToElement("Mars rovers"),
                          },
                      }),
                  },
              },
              new UserMessageParam
              {
                  Content = new List<ContentBlockParam>
                  {
                      new ContentBlockParam(new ToolResultBlockParam()
                      {
                          ToolUseID = "tool_1",
                          Content = "Found 3 relevant documents: Document 3 (Mars Exploration), Document 7 (Rover Technology), Document 9 (Mission History)",
                      }),
                  },
              },
              new AssistantMessageParam
              {
                  Content = "I found 3 relevant documents about Mars rovers. Let me get more details from the Mars Exploration document.",
              },
              new UserMessageParam
              {
                  Content = new List<ContentBlockParam>
                  {
                      new ContentBlockParam(new TextBlockParam()
                      {
                          Text = "Yes, please tell me about the Perseverance rover specifically.",
                          CacheControl = new CacheControlEphemeral(),
                      }),
                  },
              },
          ]
      };

      var message = await client.Messages.Create(parameters);
      Console.WriteLine(message.Usage);
      ```

      ```go Go
      	client := anthropic.NewClient()

      	response, err := client.Messages.New(context.TODO(), anthropic.MessageNewParams{
      		Model:     anthropic.ModelClaudeOpus5_6,
      		MaxTokens: 1024,
      		Tools: []anthropic.ToolUnionParam{
      			{OfTool: &anthropic.ToolParam{
      				Name:        "search_documents",
      				Description: anthropic.String("Search through the knowledge base"),
      				InputSchema: anthropic.ToolInputSchemaParam{
      					Properties: map[string]any{
      						"query": map[string]any{
      							"type":        "string",
      							"description": "Search query",
      						},
      					},
      					Required: []string{"query"},
      				},
      			}},
      			{OfTool: &anthropic.ToolParam{
      				Name:        "get_document",
      				Description: anthropic.String("Retrieve a specific document by ID"),
      				InputSchema: anthropic.ToolInputSchemaParam{
      					Properties: map[string]any{
      						"doc_id": map[string]any{
      							"type":        "string",
      							"description": "Document ID",
      						},
      					},
      					Required: []string{"doc_id"},
      				},
      				CacheControl: anthropic.NewCacheControlEphemeralParam(),
      			}},
      		},
      		System: []anthropic.TextBlockParam{
      			{
      				Text: `You are a helpful research assistant with access to a document knowledge base.

      # Instructions
      - Always search for relevant documents before answering
      - Provide citations for your sources
      - Be objective and accurate in your responses
      - If multiple documents contain relevant information, synthesize them
      - Acknowledge when information is not available in the knowledge base`,
      				CacheControl: anthropic.NewCacheControlEphemeralParam(),
      			},
      			{
      				Text: `# Knowledge Base Context

      Here are the relevant documents for this conversation:

      ## Document 1: Solar System Overview
      The solar system consists of the Sun and all objects that orbit it...

      ## Document 2: Planetary Characteristics
      Each planet has unique features. Mercury is the smallest planet...

      ## Document 3: Mars Exploration
      Mars has been a target of exploration for decades...

      [Additional documents...]`,
      				CacheControl: anthropic.NewCacheControlEphemeralParam(),
      			},
      		},
      		Messages: []anthropic.MessageParam{
      			anthropic.NewUserMessage(anthropic.NewTextBlock("Can you search for information about Mars rovers?")),
      			anthropic.NewAssistantMessage(anthropic.NewToolUseBlock(
      				"tool_1",
      				map[string]any{"query": "Mars rovers"},
      				"search_documents",
      			)),
      			anthropic.NewUserMessage(anthropic.NewToolResultBlock(
      				"tool_1",
      				"Found 3 relevant documents: Document 3 (Mars Exploration), Document 7 (Rover Technology), Document 9 (Mission History)",
      				false,
      			)),
      			anthropic.NewAssistantMessage(anthropic.NewTextBlock("I found 3 relevant documents about Mars rovers. Let me get more details from the Mars Exploration document.")),
      			anthropic.NewUserMessage(anthropic.ContentBlockParamUnion{OfText: &anthropic.TextBlockParam{
      				Text:         "Yes, please tell me about the Perseverance rover specifically.",
      				CacheControl: anthropic.NewCacheControlEphemeralParam(),
      			}}),
      		},
      	})
      	if err != nil {
      		log.Fatal(err)
      	}
      	fmt.Println(response.Usage.RawJSON())
      ```

      ```java Java
      import com.anthropic.models.messages.CacheControlEphemeral;
      // ...
      void main() {
          AnthropicClient client = AnthropicOkHttpClient.fromEnv();

          // Search tool schema
          InputSchema searchSchema = InputSchema.builder()
              .properties(
                  JsonValue.from(
                      Map.of("query", Map.of("type", "string", "description", "Search query"))
                  )
              )
              .putAdditionalProperty("required", JsonValue.from(List.of("query")))
              .build();

          // Get document tool schema
          InputSchema getDocSchema = InputSchema.builder()
              .properties(
                  JsonValue.from(
                      Map.of("doc_id", Map.of("type", "string", "description", "Document ID"))
                  )
              )
              .putAdditionalProperty("required", JsonValue.from(List.of("doc_id")))
              .build();

          MessageCreateParams params = MessageCreateParams.builder()
              .model(Model.CLAUDE_OPUS_5_6)
              .maxTokens(1024)
              // Tools with cache control on the last one
              .addTool(
                  Tool.builder()
                      .name("search_documents")
                      .description("Search through the knowledge base")
                      .inputSchema(searchSchema)
                      .build()
              )
              .addTool(
                  Tool.builder()
                      .name("get_document")
                      .description("Retrieve a specific document by ID")
                      .inputSchema(getDocSchema)
                      .cacheControl(CacheControlEphemeral.builder().build())
                      .build()
              )
              // System prompts with cache control on instructions and context separately
              .systemOfTextBlockParams(
                  List.of(
                      TextBlockParam.builder()
                          .text(
                              """
                              You are a helpful research assistant with access to a document knowledge base.

                              # Instructions
                              - Always search for relevant documents before answering
                              - Provide citations for your sources
                              - Be objective and accurate in your responses
                              - If multiple documents contain relevant information, synthesize them
                              - Acknowledge when information is not available in the knowledge base"""
                          )
                          .cacheControl(CacheControlEphemeral.builder().build())
                          .build(),
                      TextBlockParam.builder()
                          .text(
                              """
                              # Knowledge Base Context

                              Here are the relevant documents for this conversation:

                              ## Document 1: Solar System Overview
                              The solar system consists of the Sun and all objects that orbit it...

                              ## Document 2: Planetary Characteristics
                              Each planet has unique features. Mercury is the smallest planet...

                              ## Document 3: Mars Exploration
                              Mars has been a target of exploration for decades...

                              [Additional documents...]"""
                          )
                          .cacheControl(CacheControlEphemeral.builder().build())
                          .build()
                  )
              )
              // Conversation history with cache control on the final user message
              .addUserMessage("Can you search for information about Mars rovers?")
              .addAssistantMessageOfContentBlockParams(
                  List.of(
                      ContentBlockParam.ofToolUse(
                          ToolUseBlockParam.builder()
                              .id("tool_1")
                              .name("search_documents")
                              .input(JsonValue.from(Map.of("query", "Mars rovers")))
                              .build()
                      )
                  )
              )
              .addUserMessageOfContentBlockParams(
                  List.of(
                      ContentBlockParam.ofToolResult(
                          ToolResultBlockParam.builder()
                              .toolUseId("tool_1")
                              .content(
                                  "Found 3 relevant documents: Document 3 (Mars Exploration), Document 7 (Rover Technology), Document 9 (Mission History)"
                              )
                              .build()
                      )
                  )
              )
              .addAssistantMessageOfContentBlockParams(
                  List.of(
                      ContentBlockParam.ofText(
                          TextBlockParam.builder()
                              .text(
                                  "I found 3 relevant documents about Mars rovers. Let me get more details from the Mars Exploration document."
                              )
                              .build()
                      )
                  )
              )
              .addUserMessageOfContentBlockParams(
                  List.of(
                      ContentBlockParam.ofText(
                          TextBlockParam.builder()
                              .text("Yes, please tell me about the Perseverance rover specifically.")
                              .cacheControl(CacheControlEphemeral.builder().build())
                              .build()
                      )
                  )
              )
              .build();

          Message message = client.messages().create(params);
          IO.println(message.usage());
      }
      ```

      ```php PHP
      $client = new Client();

      $message = $client->messages->create(
          maxTokens: 1024,
          messages: [
              [
                  'role' => 'user',
                  'content' => 'Can you search for information about Mars rovers?'
              ],
              [
                  'role' => 'assistant',
                  'content' => [
                      [
                          'type' => 'tool_use',
                          'id' => 'tool_1',
                          'name' => 'search_documents',
                          'input' => ['query' => 'Mars rovers']
                      ]
                  ]
              ],
              [
                  'role' => 'user',
                  'content' => [
                      [
                          'type' => 'tool_result',
                          'tool_use_id' => 'tool_1',
                          'content' => 'Found 3 relevant documents: Document 3 (Mars Exploration), Document 7 (Rover Technology), Document 9 (Mission History)'
                      ]
                  ]
              ],
              [
                  'role' => 'assistant',
                  'content' => [
                      [
                          'type' => 'text',
                          'text' => 'I found 3 relevant documents about Mars rovers. Let me get more details from the Mars Exploration document.'
                      ]
                  ]
              ],
              [
                  'role' => 'user',
                  'content' => [
                      [
                          'type' => 'text',
                          'text' => 'Yes, please tell me about the Perseverance rover specifically.',
                          'cache_control' => ['type' => 'ephemeral']
                      ]
                  ]
              ]
          ],
          model: Model::CLAUDE_OPUS_5_6,
          system: [
              [
                  'type' => 'text',
                  'text' => <<<'TEXT'
                      You are a helpful research assistant with access to a document knowledge base.

                      # Instructions
                      - Always search for relevant documents before answering
                      - Provide citations for your sources
                      - Be objective and accurate in your responses
                      - If multiple documents contain relevant information, synthesize them
                      - Acknowledge when information is not available in the knowledge base
                      TEXT,
                  'cache_control' => ['type' => 'ephemeral']
              ],
              [
                  'type' => 'text',
                  'text' => <<<'TEXT'
                      # Knowledge Base Context

                      Here are the relevant documents for this conversation:

                      ## Document 1: Solar System Overview
                      The solar system consists of the Sun and all objects that orbit it...

                      ## Document 2: Planetary Characteristics
                      Each planet has unique features. Mercury is the smallest planet...

                      ## Document 3: Mars Exploration
                      Mars has been a target of exploration for decades...

                      [Additional documents...]
                      TEXT,
                  'cache_control' => ['type' => 'ephemeral']
              ]
          ],
          tools: [
              [
                  'name' => 'search_documents',
                  'description' => 'Search through the knowledge base',
                  'input_schema' => [
                      'type' => 'object',
                      'properties' => [
                          'query' => [
                              'type' => 'string',
                              'description' => 'Search query'
                          ]
                      ],
                      'required' => ['query']
                  ]
              ],
              [
                  'name' => 'get_document',
                  'description' => 'Retrieve a specific document by ID',
                  'input_schema' => [
                      'type' => 'object',
                      'properties' => [
                          'doc_id' => [
                              'type' => 'string',
                              'description' => 'Document ID'
                          ]
                      ],
                      'required' => ['doc_id']
                  ],
                  'cache_control' => ['type' => 'ephemeral']
              ]
          ],
      );

      echo json_encode($message->usage), PHP_EOL;
      ```

      ```ruby Ruby
      client = Anthropic::Client.new

      message = client.messages.create(
        model: Anthropic::Model::CLAUDE_OPUS_5_6,
        max_tokens: 1024,
        tools: [
          {
            name: "search_documents",
            description: "Search through the knowledge base",
            input_schema: {
              type: "object",
              properties: {
                query: {
                  type: "string",
                  description: "Search query"
                }
              },
              required: ["query"]
            }
          },
          {
            name: "get_document",
            description: "Retrieve a specific document by ID",
            input_schema: {
              type: "object",
              properties: {
                doc_id: {
                  type: "string",
                  description: "Document ID"
                }
              },
              required: ["doc_id"]
            },
            cache_control: { type: "ephemeral" }
          }
        ],
        system_: [
          {
            type: "text",
            text: <<~TEXT.chomp,
              You are a helpful research assistant with access to a document knowledge base.

              # Instructions
              - Always search for relevant documents before answering
              - Provide citations for your sources
              - Be objective and accurate in your responses
              - If multiple documents contain relevant information, synthesize them
              - Acknowledge when information is not available in the knowledge base
            TEXT
            cache_control: { type: "ephemeral" }
          },
          {
            type: "text",
            text: <<~TEXT.chomp,
              # Knowledge Base Context

              Here are the relevant documents for this conversation:

              ## Document 1: Solar System Overview
              The solar system consists of the Sun and all objects that orbit it...

              ## Document 2: Planetary Characteristics
              Each planet has unique features. Mercury is the smallest planet...

              ## Document 3: Mars Exploration
              Mars has been a target of exploration for decades...

              [Additional documents...]
            TEXT
            cache_control: { type: "ephemeral" }
          }
        ],
        messages: [
          {
            role: "user",
            content: "Can you search for information about Mars rovers?"
          },
          {
            role: "assistant",
            content: [
              {
                type: "tool_use",
                id: "tool_1",
                name: "search_documents",
                input: { query: "Mars rovers" }
              }
            ]
          },
          {
            role: "user",
            content: [
              {
                type: "tool_result",
                tool_use_id: "tool_1",
                content: "Found 3 relevant documents: Document 3 (Mars Exploration), Document 7 (Rover Technology), Document 9 (Mission History)"
              }
            ]
          },
          {
            role: "assistant",
            content: [
              {
                type: "text",
                text: "I found 3 relevant documents about Mars rovers. Let me get more details from the Mars Exploration document."
              }
            ]
          },
          {
            role: "user",
            content: [
              {
                type: "text",
                text: "Yes, please tell me about the Perseverance rover specifically.",
                cache_control: { type: "ephemeral" }
              }
            ]
          }
        ]
      )
      puts message.usage
      ```

      ```rust Rust
      // cargo add anthropic schemars serde --features anthropic/schemars,serde/derive
      const INSTRUCTIONS: &str = "\
      You are a helpful research assistant with access to a document knowledge base.

      # Instructions
      - Always search for relevant documents before answering
      - Provide citations for your sources
      - Be objective and accurate in your responses
      - If multiple documents contain relevant information, synthesize them
      - Acknowledge when information is not available in the knowledge base";

      const KNOWLEDGE_BASE: &str = "\
      # Knowledge Base Context

      Here are the relevant documents for this conversation:

      ## Document 1: Solar System Overview
      The solar system consists of the Sun and all objects that orbit it...

      ## Document 2: Planetary Characteristics
      Each planet has unique features. Mercury is the smallest planet...

      ## Document 3: Mars Exploration
      Mars has been a target of exploration for decades...

      [Additional documents...]";

      #[derive(Serialize, JsonSchema)]
      struct SearchDocuments {
          /// Search query
          query: String,
      }

      #[derive(JsonSchema)]
      struct GetDocument {
          /// Document ID
          doc_id: String,
      }

      #[tokio::main]
      async fn main() -> anthropic::Result<()> {
          let client = Client::from_env()?;

          let tools = [
              Tool::for_type::<SearchDocuments>("search_documents")
                  .description("Search through the knowledge base"),
              Tool::for_type::<GetDocument>("get_document")
                  .description("Retrieve a specific document by ID")
                  .cache_control(CacheControl::ephemeral()),
          ];

          let system = [
              TextBlockParam::new(INSTRUCTIONS).cache_control(CacheControl::ephemeral()),
              TextBlockParam::new(KNOWLEDGE_BASE).cache_control(CacheControl::ephemeral()),
          ];

          let input = SearchDocuments {
              query: "Mars rovers".into(),
          };
          let call = ToolUseBlockParam::builder()
              .id("tool_1")
              .name("search_documents")
              .input(serde_json::to_value(input)?)
              .build();
          let result = "Found 3 relevant documents: Document 3 (Mars Exploration), \
              Document 7 (Rover Technology), Document 9 (Mission History)";
          let answer = "I found 3 relevant documents about Mars rovers. \
              Let me get more details from the Mars Exploration document.";
          let follow_up =
              TextBlockParam::new("Yes, please tell me about the Perseverance rover specifically.")
                  .cache_control(CacheControl::ephemeral());
          let messages = [
              MessageParam::user("Can you search for information about Mars rovers?"),
              MessageParam::assistant([call]),
              MessageParam::user([ContentBlockParam::tool_result("tool_1", result)]),
              MessageParam::assistant(answer),
              MessageParam::user([follow_up]),
          ];

          let params = MessageCreateParams::builder()
              .model(Model::ClaudeOpus5_6)
              .max_tokens(1024)
              .messages(messages)
              .tools(tools)
              .system(system)
              .build();
          let response = client.messages().create(params).await?;
          println!("{}", serde_json::to_string(&response.usage)?);
          Ok(())
      }
      ```
    </CodeGroup>

    This example uses all four cache breakpoints:

    1. **Tools cache** (cache breakpoint 1): The `cache_control` parameter on the last tool definition caches all tool definitions.

    2. **Reusable instructions cache** (cache breakpoint 2): The static instructions in the system prompt get their own breakpoint because they rarely change between requests.

    3. **RAG context cache** (cache breakpoint 3): The knowledge base documents get their own breakpoint after the instructions, so you can update them without invalidating the tools or instructions cache.

    4. **Conversation history cache** (cache breakpoint 4): The final user message is marked with `cache_control` to enable incremental caching of the conversation as it progresses.

    What the cache reuses depends on what you change:

    * If you append a new turn to the conversation without changing earlier content, all four cache segments are reused.
    * If you update the RAG documents but keep the same tools and instructions, the first two cache segments are reused.
    * If you change the conversation but keep the same tools, instructions, and documents, the first three segments are reused.
    * A change anywhere in a segment invalidates that segment and everything after it, while earlier cached segments remain valid.
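
    These rules follow from prefix matching: each cache entry covers its own segment plus everything before it. The following sketch models that behavior locally. The helper names, the placeholder segments, and the choice of SHA-256 over JSON are illustrative assumptions, not the API’s actual cache key format.

    ```ruby
    require "digest"
    require "json"

    # Assumption: a local model of prefix matching, not the API's key format.
    # Key n is a hash of segments 1 through n, so it changes if any of them change.
    def prefix_keys(segments)
      (1..segments.length).map do |n|
        Digest::SHA256.hexdigest(JSON.generate(segments.first(n)))
      end
    end

    # Hypothetical helper: counts the leading segments whose keys still match.
    def reused_segments(previous, current)
      prefix_keys(previous)
        .zip(prefix_keys(current))
        .take_while { |before, after| before == after }
        .length
    end

    original = ["tools", "instructions", "documents v1", "conversation"]

    puts reused_segments(original, original + ["new turn"]) # => 4
    puts reused_segments(original, ["tools", "instructions", "documents v2", "conversation"]) # => 2
    puts reused_segments(original, ["tools", "instructions", "documents v1", "edited"]) # => 3
    ```

    In the second call the conversation text is unchanged, but its key still differs because the documents before it changed.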

    For the first request:

    * `input_tokens`: Minimal (tokens after the final cache breakpoint, near 0 in this example)
    * `cache_creation_input_tokens`: Tokens in all cached segments (tools + instructions + RAG documents + conversation history)
    * `cache_read_input_tokens`: 0 (no cache hits)

    For subsequent requests with only a new user message (and the fourth breakpoint moved to that new final message, as in the example):

    * `input_tokens`: Minimal (tokens after the final cache breakpoint, near 0 in this example)
    * `cache_creation_input_tokens`: Tokens in the new user message and the previous assistant turn (the new conversation segment being cached)
    * `cache_read_input_tokens`: All previously cached tokens (tools + instructions + RAG documents + previous conversation)
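
    Moving the fourth breakpoint on each turn can be handled by a small helper. This is a minimal sketch, assuming messages are Ruby hashes with symbol keys and that the final message ends in a cacheable block; `move_conversation_breakpoint` is a hypothetical name, not an SDK method.

    ```ruby
    # Hypothetical helper: returns a copy of the messages in which only the
    # last block of the final message carries cache_control.
    def move_conversation_breakpoint(messages)
      cleaned = messages.map do |message|
        content = message[:content]
        # Convert string content to a text block so it can carry cache_control.
        blocks = content.is_a?(String) ? [{ type: "text", text: content }] : content
        # reject returns new hashes, so the caller's messages are not modified.
        unmarked = blocks.map { |block| block.reject { |key, _| key == :cache_control } }
        { role: message[:role], content: unmarked }
      end
      # Assumption: the final block is a type that can be cached.
      cleaned.last[:content].last[:cache_control] = { type: "ephemeral" }
      cleaned
    end

    history = [
      { role: "user", content: [{ type: "text", text: "Tell me about Perseverance.", cache_control: { type: "ephemeral" } }] },
      { role: "assistant", content: "Perseverance is a Mars rover." },
      { role: "user", content: "What instruments does it carry?" }
    ]

    updated = move_conversation_breakpoint(history)
    p updated.map { |message| message[:content].last.key?(:cache_control) } # => [false, false, true]
    ```

    Removing the old marker keeps the conversation at one breakpoint, so the request stays within the limit of four.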

    On [models with preserved thinking](https://platform.claude.com/docs/en/build-with-claude/preserved-thinking/prefix-checks#outcomes), a request that edits earlier content can get a 400 error when it sends thinking blocks back. During a conversation on those models, [send changes in a new message](https://platform.claude.com/docs/en/build-with-claude/preserved-thinking/change-tools-or-instructions) instead.

    This pattern works well for:

    * RAG applications with large document contexts
    * Agent systems that use multiple tools
    * Long-running conversations that need to maintain context
    * Applications that need to optimize different parts of the prompt independently
  </Accordion>
</AccordionGroup>

## Data retention

Prompt caching (both automatic and explicit) is ZDR eligible. Anthropic does not store the raw text of your prompts or Claude’s responses unless a model’s own [data retention requirements](https://platform.claude.com/docs/en/manage-claude/api-and-data-retention#model-specific-data-retention-requirements) apply, or where needed to comply with law or combat misuse.

KV (key-value) cache representations and cryptographic hashes of cached content are held in memory only and are not stored at rest. Cached entries have a minimum lifetime of 5 minutes (standard) or 1 hour (extended), after which they are promptly, though not immediately, deleted.

Cache entries are isolated between organizations and, on [some platforms](https://platform.claude.com/docs/en/build-with-claude/prompt-caching#cache-storage-and-sharing), between workspaces within an organization.

***

## FAQ

<AccordionGroup>
  <Accordion title="Do I need multiple cache breakpoints or is one at the end sufficient?">
    **In most cases, a single cache breakpoint at the end of your static content is sufficient.** Cache writes occur only at the block you mark. Place it on the last block that stays identical across requests, and every subsequent request reads that same entry. If a later block varies with each request (a timestamp, the incoming message), keep the breakpoint before it, on the last stable block.
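
    As a minimal sketch of that placement, the system blocks here mark the stable instructions and leave the timestamp after the breakpoint. The `build_system` helper and the instruction text are hypothetical, and a real prefix would need to meet the model’s minimum cacheable length.

    ```ruby
    require "time"

    # Placeholder text; a real prefix must be long enough to be cached.
    STATIC_INSTRUCTIONS = "You are a helpful research assistant."

    # Hypothetical helper: builds the system blocks for one request.
    def build_system(now)
      [
        # Identical on every request, so it carries the breakpoint.
        { type: "text", text: STATIC_INSTRUCTIONS, cache_control: { type: "ephemeral" } },
        # Changes on every request, so it stays after the breakpoint.
        { type: "text", text: "Current time: #{now.utc.iso8601}" }
      ]
    end

    first = build_system(Time.utc(2025, 1, 1, 9, 0))
    second = build_system(Time.utc(2025, 1, 1, 9, 1))

    puts first[0] == second[0] # => true
    puts first[1] == second[1] # => false
    ```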

    You only need multiple breakpoints if:

    * A growing conversation pushes your breakpoint 20 or more blocks past the last cache write, putting the prior entry outside the lookback window
    * You want to cache sections that update at different frequencies independently
    * You need explicit control over what gets cached for cost optimization

    Example: If you have system instructions (rarely change) and RAG context (changes daily), you might use two breakpoints to cache them separately.
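
    For the lookback case, one possible approach is to keep a breakpoint on the previously written block whenever the new breakpoint lands 20 or more blocks past it. This sketch assumes your application tracks block positions itself; `breakpoint_positions` is a hypothetical helper.

    ```ruby
    # Distance at which the prior entry falls outside the lookback window.
    LOOKBACK_BLOCKS = 20

    # Hypothetical helper: returns the block positions to mark with cache_control,
    # given where the last cache write happened and where the prompt now ends.
    def breakpoint_positions(last_write_position, final_position)
      if final_position - last_write_position >= LOOKBACK_BLOCKS
        # Too far for lookback: mark the old position so its entry is still read.
        [last_write_position, final_position]
      else
        # Close enough: a single breakpoint can still reach the prior entry.
        [final_position]
      end
    end

    p breakpoint_positions(10, 15) # => [15]
    p breakpoint_positions(10, 35) # => [10, 35]
    ```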
  </Accordion>

  <Accordion title="Do cache breakpoints add extra cost?">
    No, cache breakpoints themselves are free. You only pay for:

    * Writing content to cache (25 percent more than base input tokens for the 5-minute TTL, 2x base input tokens for the 1-hour TTL)
    * Reading from cache ([a fraction of the base input token price](https://platform.claude.com/docs/en/build-with-claude/prompt-caching#pricing))
    * Regular input tokens for uncached content

    The number of breakpoints doesn’t affect pricing; only the amount of content cached and read matters.
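
    As a rough illustration, this sketch prices one request in multiples of the base input token price, assuming 5-minute writes. The `input_cost_units` helper is hypothetical, and the 0.1 read multiplier is a placeholder; use the value listed for your model.

    ```ruby
    WRITE_MULTIPLIER = Rational(5, 4) # 5-minute writes cost 25 percent more
    READ_MULTIPLIER = Rational(1, 10) # Assumption: placeholder, varies by model

    # Hypothetical helper: input cost in multiples of the base token price.
    # written_segments lists the tokens written at each breakpoint.
    def input_cost_units(written_segments:, read:, uncached:)
      written_segments.sum * WRITE_MULTIPLIER + read * READ_MULTIPLIER + uncached
    end

    one_breakpoint = input_cost_units(written_segments: [30_000], read: 0, uncached: 50)
    three_breakpoints = input_cost_units(written_segments: [5_000, 5_000, 20_000], read: 0, uncached: 50)

    puts one_breakpoint.to_f # => 37550.0
    puts one_breakpoint == three_breakpoints # => true
    ```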
  </Accordion>

  <Accordion title="How do I calculate total input tokens from the usage fields?">
    The usage response includes three separate input token fields that together represent your total input:

    ```text wrap
    total_input_tokens = cache_read_input_tokens + cache_creation_input_tokens + input_tokens
    ```

    * `cache_read_input_tokens`: Tokens read from an existing cache entry (the part of the prefix that was already cached)
    * `cache_creation_input_tokens`: Tokens written to a new cache entry (the rest of the prefix, up to the last breakpoint)
    * `input_tokens`: Tokens **after the last cache breakpoint** that aren’t cached

    **Important:** `input_tokens` does NOT represent all input tokens, only the portion after your last cache breakpoint. If you have cached content, `input_tokens` is typically much smaller than your total input.

    **Example:** With a 200k-token document cached and a 50-token user question:

    * `cache_read_input_tokens`: 200,000
    * `cache_creation_input_tokens`: 0
    * `input_tokens`: 50
    * **Total:** 200,050 tokens

    Use this breakdown to understand both your costs and your rate limit usage. See [Tracking cache performance](https://platform.claude.com/docs/en/build-with-claude/prompt-caching#tracking-cache-performance) for more details.
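
    The same calculation can be sketched in code. This assumes you have the response’s `usage` object as JSON; `total_input_tokens` is a hypothetical helper, not an SDK method.

    ```ruby
    require "json"

    INPUT_FIELDS = %w[cache_read_input_tokens cache_creation_input_tokens input_tokens].freeze

    # Hypothetical helper: sums the three input fields.
    # to_i treats a missing or null field as 0.
    def total_input_tokens(usage)
      INPUT_FIELDS.sum { |field| usage[field].to_i }
    end

    # Values from the 200k-token document example.
    usage = JSON.parse('{"cache_read_input_tokens": 200000, "cache_creation_input_tokens": 0, "input_tokens": 50}')
    puts total_input_tokens(usage) # => 200050
    ```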
  </Accordion>

  <Accordion title="What is the cache lifetime?">
    The cache’s default minimum lifetime (TTL) is 5 minutes. This lifetime is refreshed each time the cached content is used.

    If you find that 5 minutes is too short, Anthropic also offers a [1-hour cache TTL](https://platform.claude.com/docs/en/build-with-claude/prompt-caching#1-hour-cache-duration).
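
    This sketch shows how the refresh plays out over a series of requests with an identical prefix. It assumes an entry expires exactly at the TTL, which is a simplification because the TTL is a minimum; `cache_outcomes` and the request times are hypothetical.

    ```ruby
    # Hypothetical model: for each request start time (in seconds), reports
    # whether the request reads an existing entry or writes a new one.
    def cache_outcomes(start_times, ttl_seconds)
      expires_at = nil
      start_times.map do |started_at|
        # Assumption: the entry is gone exactly when the TTL elapses.
        outcome = expires_at && started_at < expires_at ? :read : :write
        # Both reads and writes restart the lifetime.
        expires_at = started_at + ttl_seconds
        outcome
      end
    end

    times = [0, 240, 480, 900]
    p cache_outcomes(times, 300)   # => [:write, :read, :read, :write]
    p cache_outcomes(times, 3_600) # => [:write, :read, :read, :read]
    ```

    The request at 480 seconds hits the 5-minute cache only because the read at 240 seconds refreshed the entry.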
  </Accordion>

  <Accordion title="When does the cache lifetime start?">
    The lifetime is measured from the start of the request that writes or reads the cache entry, not from the end of its response. Time spent generating a response counts against the lifetime, so the window for a follow-up request to reuse the cache is the lifetime minus the generation time.

    If your requests produce long responses and the next request might not start until after the lifetime elapses, use the [1-hour cache TTL](https://platform.claude.com/docs/en/build-with-claude/prompt-caching#1-hour-cache-duration).
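
    One way to apply this is to estimate the gap between request starts and pick the TTL from it. A minimal sketch, assuming you can estimate generation time and idle time yourself; `cache_control_for` is a hypothetical helper.

    ```ruby
    DEFAULT_TTL_SECONDS = 300 # 5-minute lifetime

    # Hypothetical helper: picks cache_control from estimated timings.
    def cache_control_for(generation_seconds:, idle_seconds:)
      # The lifetime starts with the request, so generation time uses part of it.
      reuse_window = DEFAULT_TTL_SECONDS - generation_seconds
      if idle_seconds < reuse_window
        { type: "ephemeral" }
      else
        { type: "ephemeral", ttl: "1h" }
      end
    end

    # A 60-second response leaves 240 seconds, enough for a 120-second pause.
    puts cache_control_for(generation_seconds: 60, idle_seconds: 120).key?(:ttl) # => false
    # A 240-second response leaves only 60 seconds.
    puts cache_control_for(generation_seconds: 240, idle_seconds: 120)[:ttl] # => 1h
    ```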
  </Accordion>

  <Accordion title="How many cache breakpoints can I use?">
    You can define up to 4 cache breakpoints (using `cache_control` parameters) in your prompt.
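
    If your application assembles prompts from several sources, a quick check before sending can catch extra markers. This sketch assumes a request body built as a hash with symbol keys and counts explicit breakpoints on top-level blocks only; `count_breakpoints` is a hypothetical helper.

    ```ruby
    MAX_BREAKPOINTS = 4

    # Hypothetical helper: counts cache_control markers on tools, system
    # blocks, and message content blocks.
    def count_breakpoints(request)
      message_blocks = request.fetch(:messages, []).flat_map do |message|
        # String content cannot carry a marker, so skip it.
        message[:content].is_a?(Array) ? message[:content] : []
      end
      blocks = request.fetch(:tools, []) + Array(request[:system]) + message_blocks
      blocks.count { |block| block.is_a?(Hash) && block.key?(:cache_control) }
    end

    marker = { type: "ephemeral" }
    request = {
      tools: [{ name: "get_document", cache_control: marker }],
      system: [{ type: "text", text: "Instructions", cache_control: marker }],
      messages: [{ role: "user", content: [{ type: "text", text: "Hi", cache_control: marker }] }]
    }

    count = count_breakpoints(request)
    raise "Too many cache breakpoints: #{count}" if count > MAX_BREAKPOINTS
    puts count # => 3
    ```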
  </Accordion>

  <Accordion title="Is prompt caching available for all models?">
    Prompt caching is supported on all [active Claude models](https://platform.claude.com/docs/en/models/overview).
  </Accordion>

  <Accordion title="How does prompt caching work with thinking?">
    Changing thinking parameters (switching modes, or changing the budget in extended mode) invalidates cached message prefixes, and can invalidate cached system prompts and tools as well, because the thinking configuration is rendered into the prompt. Changing the [`output_config.effort`](https://platform.claude.com/docs/en/build-with-claude/effort) value can do the same.

    For more details on cache invalidation, see [What invalidates the cache](https://platform.claude.com/docs/en/build-with-claude/prompt-caching#what-invalidates-the-cache).

    For more on thinking, including its interaction with tool use and prompt caching, see [Thinking context and caching](https://platform.claude.com/docs/en/build-with-claude/thinking/reference/context-and-caching#prompt-caching).
  </Accordion>

  <Accordion title="How do I enable prompt caching?">
    The easiest way is to add `"cache_control": {"type": "ephemeral"}` at the top level of your request body ([automatic caching](https://platform.claude.com/docs/en/build-with-claude/prompt-caching#automatic-caching)). Alternatively, include at least one `cache_control` breakpoint on individual content blocks ([explicit cache breakpoints](https://platform.claude.com/docs/en/build-with-claude/prompt-caching#explicit-cache-breakpoints)).
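
    The two options differ in where `cache_control` goes. This sketch builds both request bodies as plain JSON without sending them; the helper names and prompt text are placeholders, and a real prompt would need to meet the model’s minimum cacheable length.

    ```ruby
    require "json"

    SYSTEM_TEXT = "You are a helpful research assistant." # Placeholder text
    BASE_REQUEST = {
      model: "claude-opus-5-6",
      max_tokens: 1024,
      messages: [{ role: "user", content: "Tell me about Mars rovers." }]
    }.freeze

    # Automatic caching: one top-level cache_control field.
    def automatic_request
      BASE_REQUEST.merge(system: SYSTEM_TEXT, cache_control: { type: "ephemeral" })
    end

    # Explicit breakpoint: cache_control on a specific content block.
    def explicit_request
      block = { type: "text", text: SYSTEM_TEXT, cache_control: { type: "ephemeral" } }
      BASE_REQUEST.merge(system: [block])
    end

    puts JSON.pretty_generate(automatic_request)
    puts JSON.pretty_generate(explicit_request)
    ```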
  </Accordion>

  <Accordion title="Can I use prompt caching with other API features?">
    Yes, you can use prompt caching alongside other API features such as tool use and vision. However, adding or removing images in a prompt, or changing tool use settings, invalidates cached content.
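
    For example, because a breakpoint caches everything up to and including its block, marking the last tool covers the whole tool list. This sketch uses a hypothetical `withCachedTools` helper, a simplified tool type, and made-up tool definitions.

    ```typescript
    // Simplified, hypothetical tool type (not the SDK's own definition).
    interface ToolDefinition {
      name: string;
      description: string;
      input_schema: object;
      cache_control?: { type: "ephemeral" };
    }

    // Hypothetical helper: returns a new array with a breakpoint on the last tool.
    function withCachedTools(tools: ToolDefinition[]): ToolDefinition[] {
      return tools.map(
        (tool, index): ToolDefinition =>
          index === tools.length - 1
            ? { ...tool, cache_control: { type: "ephemeral" } }
            : tool
      );
    }

    // Made-up tools for illustration.
    const cachedTools = withCachedTools([
      { name: "get_order", description: "Look up an order", input_schema: { type: "object" } },
      { name: "get_refund", description: "Look up a refund", input_schema: { type: "object" } },
    ]);

    console.log(cachedTools[0].cache_control); // undefined
    console.log(cachedTools[1].cache_control?.type); // ephemeral
    ```

    Keep the tool definitions and their order the same across requests so the cached prefix still matches.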

    For more details on cache invalidation, see [What invalidates the cache](https://platform.claude.com/docs/en/build-with-claude/prompt-caching#what-invalidates-the-cache).
  </Accordion>

  <Accordion title="How does prompt caching affect pricing?">
    Prompt caching has its own pricing: 5-minute cache writes cost 25 percent more than base input tokens, 1-hour cache writes cost 2x base input tokens, and cache hits cost [a fraction of the base input token price](https://platform.claude.com/docs/en/build-with-claude/prompt-caching#pricing), with a multiplier for each model.
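
    The sketch below estimates the cost of sending the same prefix several times, assuming one cache write followed by hits on every later request. The function name, the base price of $3 per million tokens, and the 0.1x read multiplier are illustrative assumptions; substitute the values for your model.

    ```typescript
    // Hypothetical helper: cost of the shared prefix across `requests` calls,
    // assuming the first call writes the cache and every later call reads it.
    function prefixCost(
      prefixTokens: number,
      requests: number,
      basePricePerMillion: number,
      writeMultiplier: number,
      readMultiplier: number
    ): number {
      const baseCost = (prefixTokens / 1000000) * basePricePerMillion;
      return baseCost * (writeMultiplier + (requests - 1) * readMultiplier);
    }

    const BASE_PRICE = 3; // assumed USD per million input tokens
    const READ_MULTIPLIER = 0.1; // assumed; varies by model

    // Without caching, every request pays the base price (both multipliers are 1).
    const uncachedCost = prefixCost(100000, 10, BASE_PRICE, 1, 1);
    const fiveMinuteCost = prefixCost(100000, 10, BASE_PRICE, 1.25, READ_MULTIPLIER);
    const oneHourCost = prefixCost(100000, 10, BASE_PRICE, 2, READ_MULTIPLIER);

    console.log(uncachedCost, fiveMinuteCost, oneHourCost);
    ```

    Under these assumptions, 10 requests with a 100,000-token prefix cost about $3.00 uncached, $0.645 with the 5-minute cache, and $0.87 with the 1-hour cache. A prefix that is written but never read costs more than not caching it.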
  </Accordion>

  <Accordion title="Can I manually clear the cache?">
    No, you can’t clear the cache manually. Cached prefixes expire automatically after a minimum of 5 minutes of inactivity, or 1 hour if you use the 1-hour TTL.
  </Accordion>

  <Accordion title="How can I track the effectiveness of my caching strategy?">
    Monitor the `cache_creation_input_tokens` (tokens written to the cache) and `cache_read_input_tokens` (tokens read from the cache) fields in the `usage` object of the API response.
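
    One possible metric is the share of input tokens served from the cache. This minimal sketch assumes that total input is the sum of these two fields and `input_tokens` (the tokens that were neither read from nor written to the cache). The `cacheReadShare` helper and the sample numbers are hypothetical.

    ```typescript
    // Simplified view of the usage fields that describe input tokens.
    interface InputUsage {
      input_tokens: number;
      cache_creation_input_tokens: number;
      cache_read_input_tokens: number;
    }

    // Hypothetical helper: fraction of all input tokens read from the cache.
    function cacheReadShare(usages: InputUsage[]): number {
      let readTokens = 0;
      let totalTokens = 0;
      usages.forEach((usage) => {
        readTokens += usage.cache_read_input_tokens;
        totalTokens +=
          usage.input_tokens +
          usage.cache_creation_input_tokens +
          usage.cache_read_input_tokens;
      });
      return totalTokens === 0 ? 0 : readTokens / totalTokens;
    }

    // Made-up values: one cache write, then one cache read.
    const share = cacheReadShare([
      { input_tokens: 1000, cache_creation_input_tokens: 4000, cache_read_input_tokens: 0 },
      { input_tokens: 1000, cache_creation_input_tokens: 0, cache_read_input_tokens: 4000 },
    ]);
    console.log(share); // 0.4
    ```

    Repeated writes with few or no reads usually suggest that the content before the breakpoint changes between requests, or that entries expire before they are reused.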
  </Accordion>

  <Accordion title="What can break the cache?">
    For a list of changes that require creating a new cache entry, see [What invalidates the cache](https://platform.claude.com/docs/en/build-with-claude/prompt-caching#what-invalidates-the-cache).
  </Accordion>

  <Accordion title="How does prompt caching handle privacy and data separation?">
    Prompt caching includes the following privacy and data separation measures:

    1. Cache keys are generated from a cryptographic hash of the prompt up to the cache breakpoint. Only requests with an identical prefix up to that point can access a specific cache entry.

    2. Caches are never shared across organizations, even for identical prompts. On [some platforms](https://platform.claude.com/docs/en/build-with-claude/prompt-caching#cache-storage-and-sharing), they’re also isolated by workspace within an organization.

    3. The caching mechanism is designed to maintain the integrity and privacy of each unique conversation or context.

    4. It’s safe to use `cache_control` anywhere in your prompts. For caching to produce reads, place the breakpoint at the end of a stable prefix: placing it on a block that changes every request (such as a timestamp or the user’s arbitrary input) writes a fresh entry each time and never hits.

    These measures ensure that prompt caching maintains data privacy and security while offering performance benefits.
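
    The breakpoint placement advice in item 4 can be sketched as follows. This is not the actual cache key algorithm: `prefixKey` is a hypothetical stand-in that serializes the text up to the last breakpoint instead of hashing it, and the prompt text is made up.

    ```typescript
    interface PromptBlock {
      type: "text";
      text: string;
      cache_control?: { type: "ephemeral" };
    }

    // Hypothetical stand-in for the real hash: serializes the text of every
    // block up to and including the last breakpoint.
    function prefixKey(blocks: PromptBlock[]): string {
      let lastBreakpoint = -1;
      blocks.forEach((block, index) => {
        if (block.cache_control) lastBreakpoint = index;
      });
      return JSON.stringify(blocks.slice(0, lastBreakpoint + 1).map((b) => b.text));
    }

    // Breakpoint on the stable block: the timestamp stays outside the prefix.
    function stablePlacement(timestamp: string): PromptBlock[] {
      return [
        { type: "text", text: "Policy document", cache_control: { type: "ephemeral" } },
        { type: "text", text: `Current time: ${timestamp}` },
      ];
    }

    // Breakpoint on the changing block: the timestamp becomes part of the prefix.
    function changingPlacement(timestamp: string): PromptBlock[] {
      return [
        { type: "text", text: "Policy document" },
        { type: "text", text: `Current time: ${timestamp}`, cache_control: { type: "ephemeral" } },
      ];
    }

    console.log(prefixKey(stablePlacement("09:00")) === prefixKey(stablePlacement("09:01"))); // true
    console.log(prefixKey(changingPlacement("09:00")) === prefixKey(changingPlacement("09:01"))); // false
    ```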
  </Accordion>

  <Accordion title="Can I use prompt caching with the Message Batches API?">
    Yes, you can use prompt caching with your [Message Batches API](https://platform.claude.com/docs/en/build-with-claude/batch-processing) requests. However, because asynchronous batch requests can be processed concurrently and in any order, cache hits are provided on a best-effort basis.

    The [1-hour cache](https://platform.claude.com/docs/en/build-with-claude/prompt-caching#1-hour-cache-duration) can improve your cache hit rate. The most cost-effective way to use it is:

    1. Gather a set of message requests that share a prefix.
    2. Send a batch containing a single request that has this shared prefix and a 1-hour cache block. This writes the prefix to the 1-hour cache.
    3. Monitor the batch, and submit the remaining requests as soon as it completes.

    This approach typically works better than the 5-minute cache because batch requests commonly take between 5 minutes and 1 hour to complete.
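
    A minimal sketch of this workflow splits the requests into a single-request batch and a follow-up batch that share an identical prefix. The `planBatches` helper, the `custom_id` scheme, the `max_tokens` value, and the prompt text are assumptions, and the sketch only builds the payloads.

    ```typescript
    // Hypothetical helper: one batch entry with the shared prefix in the 1-hour cache.
    function buildEntry(sharedPrefix: string, question: string, index: number) {
      return {
        custom_id: `request-${index}`, // assumed naming scheme
        params: {
          model: "claude-sonnet-4-6",
          max_tokens: 1024, // placeholder value
          system: [
            {
              type: "text",
              text: sharedPrefix,
              cache_control: { type: "ephemeral", ttl: "1h" },
            },
          ],
          messages: [{ role: "user", content: question }],
        },
      };
    }

    // Hypothetical helper: the first entry writes the cache, the rest reuse it.
    function planBatches(sharedPrefix: string, questions: string[]) {
      const entries = questions.map((q, i) => buildEntry(sharedPrefix, q, i));
      return { warmUp: entries.slice(0, 1), remainder: entries.slice(1) };
    }

    const plan = planBatches("Long shared document", ["Summarize", "List risks", "List dates"]);
    console.log(plan.warmUp.length, plan.remainder.length); // 1 2
    ```

    You would submit `plan.warmUp` first, poll the batch until its `processing_status` is `ended`, and then submit `plan.remainder`. Cache hits in the second batch are still best-effort.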
  </Accordion>

  <Accordion title="Why am I seeing the error `AttributeError: 'Beta' object has no attribute 'prompt_caching'` in Python?">
    This error typically appears after you upgrade your SDK or when you use outdated code examples. Prompt caching is available on `client.messages`, without the beta prefix. Instead of:

    <CodeGroup exclude="shell:cURL, shell:CLI, typescript, csharp, go, java, php, ruby">
      ```python Python
      client.beta.prompt_caching.messages.create(**params)
      ```
    </CodeGroup>

    Use:

    <CodeGroup exclude="shell:cURL, shell:CLI, typescript, csharp, go, java, php, ruby">
      ```python Python
      client.messages.create(**params)
      ```
    </CodeGroup>
  </Accordion>

  <Accordion title="Why am I seeing the error `TypeError: Cannot read properties of undefined (reading 'messages')` in TypeScript?">
    This error typically appears after you upgrade your SDK or when you use outdated code examples. Prompt caching is available on `client.messages`, without the beta prefix. Instead of:

    ```typescript TypeScript
    client.beta.promptCaching.messages.create(/* ... */);
    ```

    Use:

    ```typescript TypeScript
    client.messages.create(/* ... */);
    ```
  </Accordion>
</AccordionGroup>

## Availability

Prompt caching is available on the Messages API and in beta on Managed Agents. It is eligible for zero data retention (with restrictions for Covered Models) and HIPAA readiness.

### API support

* **[Messages API](https://platform.claude.com/docs/en/build-with-claude/working-with-messages)**: Opt in with `cache_control`, at the top level or on blocks.
* **[Managed Agents](https://platform.claude.com/docs/en/managed-agents/overview)**: Always on. Cache entries use a 5-minute lifetime by default, and cache reads and writes show up in the session’s usage.

#### Claude API, [Claude Platform on AWS](https://platform.claude.com/docs/en/build-with-claude/claude-platform-on-aws), [Claude Models on Google Cloud (Anthropic managed)](https://platform.claude.com/docs/en/build-with-claude/claude-models-on-google-cloud/anthropic-managed)

| API | Status | Models |
| ----- | ----- | ----- |
| [Messages API](https://platform.claude.com/docs/en/build-with-claude/working-with-messages) | Available | [All models](https://platform.claude.com/docs/en/models/overview) |
| [Managed Agents](https://platform.claude.com/docs/en/managed-agents/overview) | Beta | All models |

#### [Amazon Bedrock](https://platform.claude.com/docs/en/build-with-claude/claude-in-amazon-bedrock), [Amazon Bedrock (bedrock-runtime)](https://platform.claude.com/docs/en/build-with-claude/claude-on-amazon-bedrock-legacy), [Claude Models on Google Cloud (Google managed)](https://platform.claude.com/docs/en/build-with-claude/claude-models-on-google-cloud/google-managed), [Microsoft Foundry](https://platform.claude.com/docs/en/build-with-claude/claude-in-microsoft-foundry)

| API | Status | Models |
| ----- | ----- | ----- |
| [Messages API](https://platform.claude.com/docs/en/build-with-claude/working-with-messages) | Available | All models |

### Data handling

[Data handling overview](https://platform.claude.com/docs/en/manage-claude/api-and-data-retention#feature-eligibility)

| Item | Zero data retention | HIPAA |
| ----- | ----- | ----- |
| Status | Eligible (restrictions apply to [Covered Models](https://platform.claude.com/docs/en/manage-claude/api-and-data-retention#model-specific-data-retention-requirements)) | Eligible |
| Details | Your prompts and Claude’s outputs are not stored. KV cache representations and cryptographic hashes are held in memory for the cache TTL and promptly deleted after expiry. [Learn more](https://platform.claude.com/docs/en/build-with-claude/prompt-caching#data-retention) | — |

Applicable endpoints:

* `/v1/messages`