---
title: Token counting
url: https://platform.claude.com/docs/en/build-with-claude/token-counting
description: Count the tokens in a message before you send it to Claude. Use token counts to manage rate limits and costs, make model routing decisions, and fit prompts to a target length.
featureMetadata:
  status: stable
  zdr:
    eligibility: eligible
    note: Restrictions apply to [Covered Models](https://platform.claude.com/docs/en/manage-claude/api-and-data-retention#model-specific-data-retention-requirements). Count tokens before sending requests.
  supportedModels:
    - claude-fable-5-2
    - claude-mythos-5-2
    - claude-fable-5-1
    - claude-mythos-5-1
    - claude-fable-5
    - claude-mythos-5
    - claude-mythos-preview
    - claude-opus-5-6
    - claude-opus-5-5
    - claude-opus-5
    - claude-sonnet-5-6
    - claude-sonnet-5-5
    - claude-sonnet-5
    - claude-haiku-5-5
    - claude-haiku-4-5-20251001
    - claude-opus-4-8
    - claude-opus-4-7
    - claude-opus-4-6
    - claude-sonnet-4-6
    - claude-opus-4-5-20251101
  supportedPlatforms:
    Claude API: stable
    Amazon Bedrock: stable
    Amazon Bedrock (bedrock-runtime):
      availability: stable
      note: Through Amazon Bedrock's `CountTokens` API.
    Claude Platform on AWS: stable
    Claude Models on Google Cloud (Anthropic managed): stable
    Claude Models on Google Cloud (Google managed): stable
    Microsoft Foundry: stable
---

Token counting tells you how many input tokens a message contains before you send it to Claude. With token counting, you can:

* Proactively manage rate limits and costs
* Make model routing decisions based on input size
* Fit prompts to a target length
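
As one illustration of size-based routing, the following is a minimal sketch that counts a request first and then picks a model. The `choose_model` helper, its parameter names, and the 20,000-token threshold are hypothetical; only the `client.messages.count_tokens` call and its `input_tokens` field come from the SDK.

```python
def choose_model(client, messages, small_model, large_model, threshold=20_000):
    """Return (model, input_tokens) for a request.

    Hypothetical helper: the routing rule and threshold are assumptions.
    """
    # Count against the model you would prefer to use.
    tokens = client.messages.count_tokens(
        model=small_model, messages=messages
    ).input_tokens
    if tokens <= threshold:
        return small_model, tokens

    # Over the threshold: switch models and recount, because the two
    # models might not share a tokenizer.
    tokens = client.messages.count_tokens(
        model=large_model, messages=messages
    ).input_tokens
    return large_model, tokens
```

Pass an `anthropic.Anthropic()` instance as `client` and tune the threshold to your own cost and latency targets.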

***

## How to count message tokens

The [token counting](https://platform.claude.com/docs/en/api/messages/count_tokens) endpoint (`messages/count_tokens`) accepts the same structured inputs you use to create a message, including system prompts, [tools](https://platform.claude.com/docs/en/agents-and-tools/tool-use/overview), [images](https://platform.claude.com/docs/en/build-with-claude/vision), and [PDFs](https://platform.claude.com/docs/en/build-with-claude/pdf-support). The response contains the total number of [input tokens](https://platform.claude.com/docs/en/api/messages/count_tokens#message_tokens_count.input_tokens).

This endpoint returns an `invalid_request_error` for a few inputs that the Messages API accepts:

* [Server tools](https://platform.claude.com/docs/en/agents-and-tools/tool-use/server-tools) such as web search, web fetch, code execution, and tool search (every server tool except the [advisor tool](https://platform.claude.com/docs/en/agents-and-tools/tool-use/advisor-tool))
* The [MCP connector](https://platform.claude.com/docs/en/agents-and-tools/mcp-connector)
* `image` or `document` blocks with a `url` or `file` source

Send images and PDFs as base64 to count them. For requests that use server tools or MCP servers, the Messages API response reports the tokens used in its [`usage`](https://platform.claude.com/docs/en/api/messages/create#message.usage) object.
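
One way to avoid the error for `url` and `file` sources is to check messages locally and rebuild the offending blocks as base64. The following is a minimal sketch with two hypothetical helpers, assuming messages are plain dictionaries. It inspects top-level content blocks only and does not check for server tools or MCP servers.

```python
import base64


def find_uncountable_sources(messages):
    """List (message_index, block_index, source_type) for url or file sources.

    Hypothetical helper: nested blocks are not inspected.
    """
    problems = []
    for i, message in enumerate(messages):
        content = message["content"]
        if isinstance(content, str):
            continue  # Plain text content has no source to check.
        for j, block in enumerate(content):
            if block.get("type") not in ("image", "document"):
                continue
            source_type = block.get("source", {}).get("type")
            if source_type in ("url", "file"):
                problems.append((i, j, source_type))
    return problems


def base64_block(block_type, media_type, raw_bytes):
    """Build an image or document block with a base64 source (hypothetical helper)."""
    return {
        "type": block_type,
        "source": {
            "type": "base64",
            "media_type": media_type,
            "data": base64.standard_b64encode(raw_bytes).decode("utf-8"),
        },
    }
```

For example, `base64_block("document", "application/pdf", pdf_bytes)` produces a PDF block you can swap in at each reported position.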

<Note>
  The token count is an **estimate**. In some cases, the actual number of input tokens used when creating a message might differ by a small amount.

  Token counts might include tokens added automatically by Anthropic for system optimizations. **You are not billed for system-added tokens**. Billing reflects only your content.
</Note>
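
Because the count is an estimate, it can help to leave some headroom when you compare it to a hard limit. The following is a minimal sketch; the `fits_budget` helper and its 2 percent default margin are assumptions for illustration, not documented values.

```python
def fits_budget(estimate, reserved_output, limit, margin_percent=2):
    """Check whether a padded estimate plus reserved output fits within limit.

    Hypothetical helper: margin_percent is an assumed safety buffer.
    """
    # Integer ceiling division rounds the padding up to a whole token.
    padding = (estimate * margin_percent + 99) // 100
    return estimate + padding + reserved_output <= limit
```

With the default margin, an estimate of 1,000 tokens is treated as 1,020 tokens.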

### Supported models

All [active models](https://platform.claude.com/docs/en/models/overview) support token counting on the Claude API. For cloud platforms, see [Availability of token counting](https://platform.claude.com/docs/en/build-with-claude/token-counting#feature-availability).

<Note>
  Claude 4.7 and later models and Claude Mythos Preview use a newer tokenizer. The same input text produces approximately 30 percent more tokens than on earlier models. The exact increase depends on the content and workload shape. Recount prompts against the model you plan to use rather than reusing counts measured against earlier models.
</Note>
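
If you store token counts, including the model ID in the lookup key keeps a count from one tokenizer from being reused for another. The following is a minimal sketch; the `TokenCountCache` class is hypothetical, and it assumes `messages` is JSON-serializable and that the request has no system prompt or tools.

```python
import json


class TokenCountCache:
    """Hypothetical in-memory cache of token counts, keyed per model."""

    def __init__(self, client):
        self._client = client
        self._counts = {}

    def count(self, model, messages):
        # The model is part of the key, so switching models forces a recount.
        key = (model, json.dumps(messages, sort_keys=True))
        if key not in self._counts:
            response = self._client.messages.count_tokens(
                model=model, messages=messages
            )
            self._counts[key] = response.input_tokens
        return self._counts[key]
```

As a rough guide, a prompt measured at 10,000 tokens on an earlier model would come to about 13,000 tokens on the newer tokenizer, but only a recount gives the figure for your content.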

### Count tokens in basic messages

<CodeGroup>
  ```bash cURL
  curl https://api.anthropic.com/v1/messages/count_tokens \
    -H "x-api-key: $ANTHROPIC_API_KEY" \
    -H "content-type: application/json" \
    -H "anthropic-version: 2026-10-21" \
    -d '{
      "model": "claude-opus-5-6",
      "system": "You are a scientist",
      "messages": [{
        "role": "user",
        "content": "Hello, Claude"
      }]
    }'
  ```

  ```bash CLI
  ant messages count-tokens \
    --model claude-opus-5-6 \
    --system "You are a scientist" \
    --message '{role: user, content: "Hello, Claude"}'
  ```

  ```python Python
  import anthropic

  client = anthropic.Anthropic()

  response = client.messages.count_tokens(
      model="claude-opus-5-6",
      system="You are a scientist",
      messages=[{"role": "user", "content": "Hello, Claude"}],
  )

  print(response.json())
  ```

  ```typescript TypeScript
  import Anthropic from "@anthropic-ai/sdk";

  const client = new Anthropic();

  const response = await client.messages.countTokens({
    model: "claude-opus-5-6",
    system: "You are a scientist",
    messages: [
      {
        role: "user",
        content: "Hello, Claude"
      }
    ]
  });

  console.log(response);
  ```

  ```csharp C#
  using System;
  using System.Threading.Tasks;
  using Anthropic;
  using Anthropic.Models.Messages;

  AnthropicClient client = new();

  var parameters = new MessageCountTokensParams
  {
      Model = Model.ClaudeOpus5_6,
      System = "You are a scientist",
      Messages = [new UserMessageParam { Content = "Hello, Claude" }]
  };

  var response = await client.Messages.CountTokens(parameters);
  Console.WriteLine(response);
  ```

  ```go Go
  package main

  import (
  	"context"
  	"fmt"
  	"log"

  	"github.com/anthropics/anthropic-sdk-go/v2"
  )

  func main() {
  	client := anthropic.NewClient()

  	response, err := client.Messages.CountTokens(context.TODO(), anthropic.MessageCountTokensParams{
  		Model: anthropic.ModelClaudeOpus5_6,
  		System: anthropic.MessageCountTokensParamsSystemUnion{
  			OfString: anthropic.String("You are a scientist"),
  		},
  		Messages: []anthropic.MessageParam{
  			anthropic.NewUserMessage(anthropic.NewTextBlock("Hello, Claude")),
  		},
  	})
  	if err != nil {
  		log.Fatal(err)
  	}

  	fmt.Println(response)
  }
  ```

  ```java Java
  import com.anthropic.models.messages.MessageCountTokensParams;
  import com.anthropic.models.messages.MessageTokensCount;
  // ...

  public class CountTokensExample {

      public static void main(String[] args) {
          AnthropicClient client = AnthropicOkHttpClient.fromEnv();

          MessageCountTokensParams params = MessageCountTokensParams.builder()
              .model(Model.CLAUDE_OPUS_5_6)
              .system("You are a scientist")
              .addUserMessage("Hello, Claude")
              .build();

          MessageTokensCount count = client.messages().countTokens(params);
          System.out.println(count);
      }
  }
  ```

  ```php PHP
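  <?php

  require_once __DIR__ . '/vendor/autoload.php';

  use Anthropic\Client;
  use Anthropic\Messages\Model;

  $client = new Client();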

  $response = $client->messages->countTokens(
      messages: [
          ['role' => 'user', 'content' => 'Hello, Claude']
      ],
      model: Model::CLAUDE_OPUS_5_6,
      system: 'You are a scientist',
  );

  echo json_encode($response);
  ```

  ```ruby Ruby
  require "anthropic"

  client = Anthropic::Client.new

  response = client.messages.count_tokens(
    model: Anthropic::Model::CLAUDE_OPUS_5_6,
    system: "You are a scientist",
    messages: [
      { role: "user", content: "Hello, Claude" }
    ]
  )

  puts response
  ```

  ```rust Rust
  use anthropic::{
      Client,
      types::messages::{MessageCountTokensParams, MessageParam, Model},
  };

  #[tokio::main]
  async fn main() -> anthropic::Result<()> {
      let client = Client::from_env()?;

      let params = MessageCountTokensParams::builder()
          .model(Model::ClaudeOpus5_6)
          .system("You are a scientist")
          .messages([MessageParam::user("Hello, Claude")])
          .build();
      let response = client.messages().count_tokens(params).await?;
      println!("{response:#?}");
      Ok(())
  }
  ```
</CodeGroup>

```json Output
{ "input_tokens": 14 }
```
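
The `input_tokens` value can also drive a loop that fits a conversation to a target length. The following is a minimal sketch; the `trim_to_budget` helper and its drop-oldest strategy are assumptions, and it assumes the history is plain text that alternates roles and starts and ends with a user message.

```python
def trim_to_budget(client, model, system, messages, budget):
    """Drop the oldest turns until the request fits within budget.

    Hypothetical helper. Returns (kept_messages, input_tokens).
    """
    kept = list(messages)
    while True:
        tokens = client.messages.count_tokens(
            model=model, system=system, messages=kept
        ).input_tokens
        # Stop when the request fits or no full pair is left to drop.
        if tokens <= budget or len(kept) < 3:
            return kept, tokens
        # Drop one user/assistant pair so the history still starts with a user turn.
        kept = kept[2:]
```

The returned count can still exceed the budget when the last message is too long on its own, so check it before you send the request.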

### Count tokens in messages with tools

<Note>
  Token counting supports client tools and the [advisor tool](https://platform.claude.com/docs/en/agents-and-tools/tool-use/advisor-tool). Requests that include other [server tools](https://platform.claude.com/docs/en/agents-and-tools/tool-use/server-tools) return an error. For the advisor tool, the count covers the executor’s first sampling call only.
</Note>

<CodeGroup>
  ```bash cURL
  curl https://api.anthropic.com/v1/messages/count_tokens \
    -H "x-api-key: $ANTHROPIC_API_KEY" \
    -H "content-type: application/json" \
    -H "anthropic-version: 2026-10-21" \
    -d '{
      "model": "claude-opus-5-6",
      "tools": [
        {
          "name": "get_weather",
          "description": "Get the current weather in a given location",
          "input_schema": {
            "type": "object",
            "properties": {
              "location": {
                "type": "string",
                "description": "The city and state, e.g. San Francisco, CA"
              }
            },
            "required": ["location"]
          }
        }
      ],
      "messages": [
        {
          "role": "user",
          "content": "What'\''s the weather like in San Francisco?"
        }
      ]
    }'
  ```

  ```bash CLI
  ant messages count-tokens <<'YAML'
  model: claude-opus-5-6
  tools:
    - name: get_weather
      description: Get the current weather in a given location
      input_schema:
        type: object
        properties:
          location:
            type: string
            description: The city and state, e.g. San Francisco, CA
        required:
          - location
  messages:
    - role: user
      content: What's the weather like in San Francisco?
  YAML
  ```

  ```python Python
  import anthropic

  client = anthropic.Anthropic()

  response = client.messages.count_tokens(
      model="claude-opus-5-6",
      tools=[
          {
              "name": "get_weather",
              "description": "Get the current weather in a given location",
              "input_schema": {
                  "type": "object",
                  "properties": {
                      "location": {
                          "type": "string",
                          "description": "The city and state, e.g. San Francisco, CA",
                      }
                  },
                  "required": ["location"],
              },
          }
      ],
      messages=[{"role": "user", "content": "What's the weather like in San Francisco?"}],
  )

  print(response.json())
  ```

  ```typescript TypeScript
  import Anthropic from "@anthropic-ai/sdk";

  const client = new Anthropic();

  const response = await client.messages.countTokens({
    model: "claude-opus-5-6",
    tools: [
      {
        name: "get_weather",
        description: "Get the current weather in a given location",
        input_schema: {
          type: "object",
          properties: {
            location: {
              type: "string",
              description: "The city and state, e.g. San Francisco, CA"
            }
          },
          required: ["location"]
        }
      }
    ],
    messages: [{ role: "user", content: "What's the weather like in San Francisco?" }]
  });

  console.log(response);
  ```

  ```csharp C#
  using System;
  using System.Collections.Generic;
  using System.Text.Json;
  using System.Threading.Tasks;
  using Anthropic;
  using Anthropic.Models.Messages;

  AnthropicClient client = new();

  var parameters = new MessageCountTokensParams
  {
      Model = Model.ClaudeOpus5_6,
      Tools =
      [
          new MessageCountTokensTool(new Tool()
          {
              Name = "get_weather",
              Description = "Get the current weather in a given location",
              InputSchema = new InputSchema()
              {
                  Properties = new Dictionary<string, JsonElement>
                  {
                      ["location"] = JsonSerializer.SerializeToElement(new { type = "string", description = "The city and state, e.g. San Francisco, CA" }),
                  },
                  Required = ["location"],
              },
          }),
      ],
      Messages = [new UserMessageParam { Content = "What's the weather like in San Francisco?" }]
  };

  var count = await client.Messages.CountTokens(parameters);
  Console.WriteLine(count);
  ```

  ```go Go
  client := anthropic.NewClient()

  response, err := client.Messages.CountTokens(context.TODO(), anthropic.MessageCountTokensParams{
  	Model: anthropic.ModelClaudeOpus5_6,
  	Tools: []anthropic.MessageCountTokensToolUnionParam{
  		{OfTool: &anthropic.ToolParam{
  			Name:        "get_weather",
  			Description: anthropic.String("Get the current weather in a given location"),
  			InputSchema: anthropic.ToolInputSchemaParam{
  				Properties: map[string]any{
  					"location": map[string]any{
  						"type":        "string",
  						"description": "The city and state, e.g. San Francisco, CA",
  					},
  				},
  				Required: []string{"location"},
  			},
  		}},
  	},
  	Messages: []anthropic.MessageParam{
  		anthropic.NewUserMessage(anthropic.NewTextBlock("What's the weather like in San Francisco?")),
  	},
  })
  if err != nil {
  	log.Fatal(err)
  }

  jsonData, _ := json.MarshalIndent(response, "", "  ")
  fmt.Println(string(jsonData))
  ```

  ```java Java
  import com.anthropic.models.messages.MessageCountTokensParams;
  import com.anthropic.models.messages.MessageTokensCount;
  // ...
          AnthropicClient client = AnthropicOkHttpClient.fromEnv();

          InputSchema schema = InputSchema.builder()
              .properties(
                  JsonValue.from(
                      Map.of(
                          "location",
                          Map.of(
                              "type",
                              "string",
                              "description",
                              "The city and state, e.g. San Francisco, CA"
                          )
                      )
                  )
              )
              .putAdditionalProperty("required", JsonValue.from(List.of("location")))
              .build();

          MessageCountTokensParams params = MessageCountTokensParams.builder()
              .model(Model.CLAUDE_OPUS_5_6)
              .addTool(
                  Tool.builder()
                      .name("get_weather")
                      .description("Get the current weather in a given location")
                      .inputSchema(schema)
                      .build()
              )
              .addUserMessage("What's the weather like in San Francisco?")
              .build();

          MessageTokensCount count = client.messages().countTokens(params);
          System.out.println(count);
  ```

  ```php PHP
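  <?php

  require_once __DIR__ . '/vendor/autoload.php';

  use Anthropic\Client;
  use Anthropic\Messages\Model;

  $client = new Client();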

  $response = $client->messages->countTokens(
      messages: [
          ['role' => 'user', 'content' => "What's the weather like in San Francisco?"]
      ],
      model: Model::CLAUDE_OPUS_5_6,
      tools: [
          [
              'name' => 'get_weather',
              'description' => 'Get the current weather in a given location',
              'input_schema' => [
                  'type' => 'object',
                  'properties' => [
                      'location' => [
                          'type' => 'string',
                          'description' => 'The city and state, e.g. San Francisco, CA'
                      ]
                  ],
                  'required' => ['location']
              ]
          ]
      ],
  );

  echo json_encode($response, JSON_PRETTY_PRINT);
  ```

  ```ruby Ruby
  require "anthropic"

  client = Anthropic::Client.new

  response = client.messages.count_tokens(
    model: Anthropic::Model::CLAUDE_OPUS_5_6,
    tools: [
      {
        name: "get_weather",
        description: "Get the current weather in a given location",
        input_schema: {
          type: "object",
          properties: {
            location: {
              type: "string",
              description: "The city and state, e.g. San Francisco, CA"
            }
          },
          required: ["location"]
        }
      }
    ],
    messages: [
      { role: "user", content: "What's the weather like in San Francisco?" }
    ]
  )

  puts response
  ```

  ```rust Rust
  // cargo add anthropic schemars --features anthropic/schemars
  use anthropic::{
      Client,
      types::messages::{MessageCountTokensParams, MessageParam, Model, Tool},
  };
  use schemars::JsonSchema;

  #[derive(JsonSchema)]
  struct GetWeather {
      /// The city and state, e.g. San Francisco, CA
      location: String,
  }

  #[tokio::main]
  async fn main() -> anthropic::Result<()> {
      let client = Client::from_env()?;

      let tool = Tool::for_type::<GetWeather>("get_weather")
          .description("Get the current weather in a given location");

      let question = MessageParam::user("What's the weather like in San Francisco?");
      let params = MessageCountTokensParams::builder()
          .model(Model::ClaudeOpus5_6)
          .add_tool(tool)
          .messages([question])
          .build();
      let response = client.messages().count_tokens(params).await?;
      println!("{response:#?}");
      Ok(())
  }
  ```
</CodeGroup>

```json Output
{ "input_tokens": 403 }
```
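
To estimate how much of the total comes from tool use, you can count the same messages with and without `tools` and take the difference. The following is a minimal sketch; the `tool_overhead` helper is hypothetical, and it assumes the messages contain no tool use or tool result blocks.

```python
def tool_overhead(client, model, messages, tools):
    """Estimate the input tokens added by passing tools (hypothetical helper)."""
    without_tools = client.messages.count_tokens(
        model=model, messages=messages
    ).input_tokens
    with_tools = client.messages.count_tokens(
        model=model, messages=messages, tools=tools
    ).input_tokens
    # Both values are estimates, so the difference is approximate too.
    return with_tools - without_tools
```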

### Count tokens in messages with images

<CodeGroup>
  ```bash cURL
  IMAGE_BASE64=$(curl -s "https://platform.claude.com/docs/images/vision-example.jpg" | base64 | tr -d '\n')

  curl https://api.anthropic.com/v1/messages/count_tokens \
    -H "x-api-key: $ANTHROPIC_API_KEY" \
    -H "anthropic-version: 2026-10-21" \
    -H "content-type: application/json" \
    -d @- <<EOF
  {
    "model": "claude-opus-5-6",
    "messages": [
      {"role": "user", "content": [
        {"type": "image", "source": {
          "type": "base64",
          "media_type": "image/jpeg",
          "data": "$IMAGE_BASE64"
        }},
        {"type": "text", "text": "Describe this image"}
      ]}
    ]
  }
  EOF
  ```

  ```bash CLI
  curl -s "https://platform.claude.com/docs/images/vision-example.jpg" \
    -o ./vision-example.jpg

  ant messages count-tokens <<'YAML'
  model: claude-opus-5-6
  messages:
    - role: user
      content:
        - type: image
          source:
            type: base64
            media_type: image/jpeg
            data: "@./vision-example.jpg"
        - type: text
          text: Describe this image
  YAML
  ```

  ```python Python
  import base64

  import anthropic
  import httpx2

  image_url = "https://platform.claude.com/docs/images/vision-example.jpg"
  image_media_type = "image/jpeg"
  image_data = base64.standard_b64encode(httpx2.get(image_url).content).decode("utf-8")

  client = anthropic.Anthropic()

  response = client.messages.count_tokens(
      model="claude-opus-5-6",
      messages=[
          {
              "role": "user",
              "content": [
                  {
                      "type": "image",
                      "source": {
                          "type": "base64",
                          "media_type": image_media_type,
                          "data": image_data,
                      },
                  },
                  {"type": "text", "text": "Describe this image"},
              ],
          }
      ],
  )
  print(response.json())
  ```

  ```typescript TypeScript
  import Anthropic from "@anthropic-ai/sdk";

  const anthropic = new Anthropic();

  const imageUrl = "https://platform.claude.com/docs/images/vision-example.jpg";
  const imageMediaType = "image/jpeg";
  const imageArrayBuffer = await (await fetch(imageUrl)).arrayBuffer();
  const imageData = Buffer.from(imageArrayBuffer).toString("base64");

  const response = await anthropic.messages.countTokens({
    model: "claude-opus-5-6",
    messages: [
      {
        role: "user",
        content: [
          {
            type: "image",
            source: {
              type: "base64",
              media_type: imageMediaType,
              data: imageData
            }
          },
          {
            type: "text",
            text: "Describe this image"
          }
        ]
      }
    ]
  });
  console.log(response);
  ```

  ```csharp C#
  using System;
  using System.Collections.Generic;
  using System.Net.Http;
  using System.Threading.Tasks;
  using Anthropic;
  using Anthropic.Models.Messages;

  AnthropicClient client = new();

  string imageUrl = "https://platform.claude.com/docs/images/vision-example.jpg";

  using HttpClient httpClient = new();
  byte[] imageBytes = await httpClient.GetByteArrayAsync(imageUrl);
  string imageData = Convert.ToBase64String(imageBytes);

  var parameters = new MessageCountTokensParams
  {
      Model = Model.ClaudeOpus5_6,
      Messages =
      [
          new UserMessageParam
          {
              Content = new List<ContentBlockParam>
              {
                  new ContentBlockParam(new ImageBlockParam(
                      new ImageBlockParamSource(new Base64ImageSource()
                      {
                          Data = imageData,
                          MediaType = MediaType.ImageJpeg,
                      })
                  )),
                  new ContentBlockParam(new TextBlockParam("Describe this image")),
              },
          }
      ]
  };

  var count = await client.Messages.CountTokens(parameters);
  Console.WriteLine(count);
  ```

  ```go Go
  package main

  import (
  	"context"
  	"encoding/base64"
  	"fmt"
  	"io"
  	"log"
  	"net/http"

  	"github.com/anthropics/anthropic-sdk-go/v2"
  )

  func main() {
  	imageURL := "https://platform.claude.com/docs/images/vision-example.jpg"

  	req, err := http.NewRequest("GET", imageURL, nil)
  	if err != nil {
  		log.Fatal(err)
  	}
  	req.Header.Set("User-Agent", "AnthropicDocsBot/1.0")

  	resp, err := http.DefaultClient.Do(req)
  	if err != nil {
  		log.Fatal(err)
  	}
  	defer resp.Body.Close()

  	imageBytes, err := io.ReadAll(resp.Body)
  	if err != nil {
  		log.Fatal(err)
  	}
  	imageData := base64.StdEncoding.EncodeToString(imageBytes)

  	client := anthropic.NewClient()

  	response, err := client.Messages.CountTokens(context.TODO(), anthropic.MessageCountTokensParams{
  		Model: anthropic.ModelClaudeOpus5_6,
  		Messages: []anthropic.MessageParam{
  			anthropic.NewUserMessage(
  				anthropic.NewImageBlockBase64("image/jpeg", imageData),
  				anthropic.NewTextBlock("Describe this image"),
  			),
  		},
  	})
  	if err != nil {
  		log.Fatal(err)
  	}

  	fmt.Println(response)
  }
  ```

  ```java Java
  import com.anthropic.models.messages.Base64ImageSource;
  // ...
  import com.anthropic.models.messages.MessageCountTokensParams;
  import com.anthropic.models.messages.MessageTokensCount;
  // ...
          AnthropicClient client = AnthropicOkHttpClient.fromEnv();

          String imageUrl =
              "https://platform.claude.com/docs/images/vision-example.jpg";
          String imageMediaType = "image/jpeg";

          HttpClient httpClient = HttpClient.newHttpClient();
          HttpRequest request = HttpRequest.newBuilder()
              .uri(URI.create(imageUrl))
              .build();
          byte[] imageBytes = httpClient
              .send(request, HttpResponse.BodyHandlers.ofByteArray())
              .body();
          String imageBase64 = Base64.getEncoder().encodeToString(imageBytes);

          ContentBlockParam imageBlock = ContentBlockParam.ofImage(
              ImageBlockParam.builder()
                  .source(
                      Base64ImageSource.builder()
                          .mediaType(Base64ImageSource.MediaType.IMAGE_JPEG)
                          .data(imageBase64)
                          .build()
                  )
                  .build()
          );

          ContentBlockParam textBlock = ContentBlockParam.ofText(
              TextBlockParam.builder()
                  .text("Describe this image")
                  .build()
          );

          MessageCountTokensParams params = MessageCountTokensParams.builder()
              .model(Model.CLAUDE_OPUS_5_6)
              .addUserMessageOfContentBlockParams(List.of(imageBlock, textBlock))
              .build();

          MessageTokensCount count = client.messages().countTokens(params);
          System.out.println(count);
  ```

  ```php PHP
  <?php

  require_once __DIR__ . '/vendor/autoload.php';

  use Anthropic\Client;

  $imageUrl = 'https://platform.claude.com/docs/images/vision-example.jpg';
  $imageMediaType = 'image/jpeg';
  $imageData = base64_encode(file_get_contents($imageUrl));

  $client = new Client();

  $response = $client->messages->countTokens(
      messages: [
          [
              'role' => 'user',
              'content' => [
                  [
                      'type' => 'image',
                      'source' => [
                          'type' => 'base64',
                          'media_type' => $imageMediaType,
                          'data' => $imageData
                      ]
                  ],
                  ['type' => 'text', 'text' => 'Describe this image']
              ]
          ]
      ],
      model: 'claude-opus-5-6',
  );
  print_r($response);
  ```

  ```ruby Ruby
  require "anthropic"
  require "base64"
  require "net/http"

  image_url = "https://platform.claude.com/docs/images/vision-example.jpg"
  image_media_type = "image/jpeg"

  uri = URI(image_url)
  image_data = Base64.strict_encode64(Net::HTTP.get(uri))

  client = Anthropic::Client.new

  response = client.messages.count_tokens(
    model: Anthropic::Model::CLAUDE_OPUS_5_6,
    messages: [
      {
        role: "user",
        content: [
          {
            type: "image",
            source: {
              type: "base64",
              media_type: image_media_type,
              data: image_data
            }
          },
          { type: "text", text: "Describe this image" }
        ]
      }
    ]
  )
  puts response
  ```

  ```rust Rust
  use anthropic::{
      Client,
      types::messages::{
          Base64ImageSourceMediaType, ContentBlockParam, ImageBlockParam, MessageCountTokensParams,
          MessageParam, Model,
      },
  };

  #[tokio::main]
  async fn main() -> anyhow::Result<()> {
      let client = Client::from_env()?;

      let image_url = "https://platform.claude.com/docs/images/vision-example.jpg";
      let image_data = reqwest::get(image_url).await?.bytes().await?;

      let question = MessageParam::user([
          ImageBlockParam::from_bytes(image_data, Base64ImageSourceMediaType::Jpeg).into(),
          ContentBlockParam::text("Describe this image"),
      ]);
      let params = MessageCountTokensParams::builder()
          .model(Model::ClaudeOpus5_6)
          .messages([question])
          .build();
      let response = client.messages().count_tokens(params).await?;
      println!("{response:#?}");
      Ok(())
  }
  ```
</CodeGroup>

```json Output
{ "input_tokens": 1028 }
```

An embedded image block that sets [`"oversized_image": "error"`](https://platform.claude.com/docs/en/build-with-claude/vision-coordinates#oversized-image-error) is rejected at count time exactly as the Messages API would reject it.
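
Because the rejection happens at count time, a count request can double as a preflight check. The following is a minimal sketch that uses only the Python standard library. The `preflight` helper is hypothetical, and it assumes the rejection arrives as an HTTP 400 response whose JSON body has an `error.message` field.

```python
import json
import urllib.error
import urllib.request

COUNT_TOKENS_URL = "https://api.anthropic.com/v1/messages/count_tokens"


def preflight(payload, api_key):
    """Return (input_tokens, None) on success or (None, message) on rejection.

    Hypothetical helper.
    """
    request = urllib.request.Request(
        COUNT_TOKENS_URL,
        data=json.dumps(payload).encode("utf-8"),
        headers={
            "x-api-key": api_key,
            "content-type": "application/json",
            "anthropic-version": "2026-10-21",
        },
        method="POST",
    )
    try:
        with urllib.request.urlopen(request) as response:
            return json.load(response)["input_tokens"], None
    except urllib.error.HTTPError as err:
        if err.code != 400:
            raise  # Let authentication, rate limit, and server errors propagate.
        # Assumption: the body looks like {"error": {"message": "..."}}.
        return None, json.load(err)["error"]["message"]
```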

### Count tokens in messages with thinking

<Note>
  See [Thinking context and caching](https://platform.claude.com/docs/en/build-with-claude/thinking/reference/context-and-caching#context-window) for more details.

  * Thinking blocks from **previous** assistant turns count toward your input tokens on models that [keep all prior turns](https://platform.claude.com/docs/en/build-with-claude/thinking/reference/context-and-caching#blocks-kept-by-model); on models that keep only the last turn, the API strips them and they do **not** count.
  * **Current** assistant turn thinking **does** count toward your input tokens.
</Note>
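
One way to see which behavior applies to a model is to count the conversation twice, once as is and once with the thinking blocks removed. The following is a minimal sketch with two hypothetical helpers. It assumes the conversation ends with a new user message (so every assistant turn is a previous turn) and that each assistant turn also contains a text block.

```python
def without_thinking(messages):
    """Copy messages, dropping thinking blocks from assistant turns (hypothetical helper)."""
    result = []
    for message in messages:
        content = message["content"]
        if message["role"] == "assistant" and isinstance(content, list):
            content = [block for block in content if block["type"] != "thinking"]
        result.append({**message, "content": content})
    return result


def prior_thinking_tokens(client, model, messages):
    """Estimate the input tokens that prior thinking adds (hypothetical helper)."""

    def count(conversation):
        return client.messages.count_tokens(
            model=model, thinking={"type": "adaptive"}, messages=conversation
        ).input_tokens

    return count(messages) - count(without_thinking(messages))
```

A result near zero suggests the API strips prior thinking for that model, while a clearly positive result suggests the blocks are kept and counted.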

<CodeGroup>
  ```bash cURL
  curl https://api.anthropic.com/v1/messages/count_tokens \
    -H "x-api-key: $ANTHROPIC_API_KEY" \
    -H "content-type: application/json" \
    -H "anthropic-version: 2026-10-21" \
    -d '{
      "model": "claude-opus-5-6",
      "thinking": {
        "type": "adaptive"
      },
      "messages": [
        {
          "role": "user",
          "content": "Are there an infinite number of prime numbers such that n mod 4 == 3?"
        },
        {
          "role": "assistant",
          "content": [
            {
              "type": "thinking",
              "thinking": "This is a nice number theory question. Lets think about it step by step...",
              "signature": "EuYBCkQYAiJAgCs1le6/Pol5Z4/JMomVOouGrWdhYNsH3ukzUECbB6iWrSQtsQuRHJID6lWV..."
            },
            {
              "type": "text",
              "text": "Yes, there are infinitely many prime numbers p such that p mod 4 = 3..."
            }
          ]
        },
        {
          "role": "user",
          "content": "Can you write a formal proof?"
        }
      ]
    }'
  ```

  ```bash CLI
  ant messages count-tokens <<'YAML'
  model: claude-opus-5-6
  thinking:
    type: adaptive
  messages:
    - role: user
      content: Are there an infinite number of prime numbers such that n mod 4 == 3?
    - role: assistant
      content:
        - type: thinking
          thinking: >-
            This is a nice number theory question. Let's think about it step by step...
          signature: >-
            EuYBCkQYAiJAgCs1le6/Pol5Z4/JMomVOouGrWdhYNsH3ukzUECbB6iWrSQtsQuRHJID6lWV...
        - type: text
          text: Yes, there are infinitely many prime numbers p such that p mod 4 = 3...
    - role: user
      content: Can you write a formal proof?
  YAML
  ```

  ```python Python
  import anthropic

  client = anthropic.Anthropic()

  response = client.messages.count_tokens(
      model="claude-opus-5-6",
      thinking={"type": "adaptive"},
      messages=[
          {
              "role": "user",
              "content": "Are there an infinite number of prime numbers such that n mod 4 == 3?",
          },
          {
              "role": "assistant",
              "content": [
                  {
                      "type": "thinking",
                      "thinking": "This is a nice number theory question. Let's think about it step by step...",
                      "signature": "EuYBCkQYAiJAgCs1le6/Pol5Z4/JMomVOouGrWdhYNsH3ukzUECbB6iWrSQtsQuRHJID6lWV...",
                  },
                  {
                      "type": "text",
                      "text": "Yes, there are infinitely many prime numbers p such that p mod 4 = 3...",
                  },
              ],
          },
          {"role": "user", "content": "Can you write a formal proof?"},
      ],
  )

  print(response.json())
  ```

  ```typescript TypeScript
  import Anthropic from "@anthropic-ai/sdk";

  const client = new Anthropic();

  const response = await client.messages.countTokens({
    model: "claude-opus-5-6",
    thinking: { type: "adaptive" },
    messages: [
      {
        role: "user",
        content: "Are there an infinite number of prime numbers such that n mod 4 == 3?"
      },
      {
        role: "assistant",
        content: [
          {
            type: "thinking",
            thinking:
              "This is a nice number theory question. Let's think about it step by step...",
            signature:
              "EuYBCkQYAiJAgCs1le6/Pol5Z4/JMomVOouGrWdhYNsH3ukzUECbB6iWrSQtsQuRHJID6lWV..."
          },
          {
            type: "text",
            text: "Yes, there are infinitely many prime numbers p such that p mod 4 = 3..."
          }
        ]
      },
      {
        role: "user",
        content: "Can you write a formal proof?"
      }
    ]
  });

  console.log(response);
  ```

  ```csharp C#
  using System;
  using System.Threading.Tasks;
  using System.Collections.Generic;
  using Anthropic;
  using Anthropic.Models.Messages;

  AnthropicClient client = new();

  var parameters = new MessageCountTokensParams
  {
      Model = Model.ClaudeOpus5_6,
      Thinking = new ThinkingConfigAdaptive(),
      Messages =
      [
          new UserMessageParam
          {
              Content = "Are there an infinite number of prime numbers such that n mod 4 == 3?"
          },
          new AssistantMessageParam
          {
              Content = new List<ContentBlockParam>
              {
                  new ContentBlockParam(new ThinkingBlockParam()
                  {
                      Thinking = "This is a nice number theory question. Let's think about it step by step...",
                      Signature = "EuYBCkQYAiJAgCs1le6/Pol5Z4/JMomVOouGrWdhYNsH3ukzUECbB6iWrSQtsQuRHJID6lWV...",
                  }),
                  new ContentBlockParam(new TextBlockParam("Yes, there are infinitely many prime numbers p such that p mod 4 = 3...")),
              },
          },
          new UserMessageParam { Content = "Can you write a formal proof?" }
      ]
  };

  var response = await client.Messages.CountTokens(parameters);
  Console.WriteLine(response);
  ```

  ```go Go
  package main

  import (
  	"context"
  	"fmt"
  	"log"

  	"github.com/anthropics/anthropic-sdk-go/v2"
  )

  func main() {
  	client := anthropic.NewClient()

  	// NewThinkingBlock takes the signature first, then the thinking text.
  	thinkingBlock := anthropic.NewThinkingBlock(
  		"EuYBCkQYAiJAgCs1le6/Pol5Z4/JMomVOouGrWdhYNsH3ukzUECbB6iWrSQtsQuRHJID6lWV...",
  		"This is a nice number theory question. Let's think about it step by step...",
  	)

  	textBlock := anthropic.NewTextBlock(
  		"Yes, there are infinitely many prime numbers p such that p mod 4 = 3...",
  	)

  	response, err := client.Messages.CountTokens(context.TODO(), anthropic.MessageCountTokensParams{
  		Model: anthropic.ModelClaudeOpus5_6,
  		Thinking: anthropic.ThinkingConfigParamUnion{
  			OfAdaptive: &anthropic.ThinkingConfigAdaptiveParam{},
  		},
  		Messages: []anthropic.MessageParam{
  			anthropic.NewUserMessage(anthropic.NewTextBlock("Are there an infinite number of prime numbers such that n mod 4 == 3?")),
  			anthropic.NewAssistantMessage(thinkingBlock, textBlock),
  			anthropic.NewUserMessage(anthropic.NewTextBlock("Can you write a formal proof?")),
  		},
  	})
  	if err != nil {
  		log.Fatal(err)
  	}

  	fmt.Printf("%+v\n", response)
  }
  ```

  ```java Java
  import com.anthropic.models.messages.MessageCountTokensParams;
  import com.anthropic.models.messages.MessageTokensCount;
  // ...
  import com.anthropic.models.messages.ThinkingBlockParam;
  import com.anthropic.models.messages.ThinkingConfigAdaptive;
  // ...
          AnthropicClient client = AnthropicOkHttpClient.fromEnv();

          List<ContentBlockParam> assistantBlocks = List.of(
              ContentBlockParam.ofThinking(
                  ThinkingBlockParam.builder()
                      .thinking(
                          "This is a nice number theory question. Let's think about it step by step..."
                      )
                      .signature(
                          "EuYBCkQYAiJAgCs1le6/Pol5Z4/JMomVOouGrWdhYNsH3ukzUECbB6iWrSQtsQuRHJID6lWV..."
                      )
                      .build()
              ),
              ContentBlockParam.ofText(
                  TextBlockParam.builder()
                      .text("Yes, there are infinitely many prime numbers p such that p mod 4 = 3...")
                      .build()
              )
          );

          MessageCountTokensParams params = MessageCountTokensParams.builder()
              .model(Model.CLAUDE_OPUS_5_6)
              .thinking(ThinkingConfigAdaptive.builder().build())
              .addUserMessage("Are there an infinite number of prime numbers such that n mod 4 == 3?")
              .addAssistantMessageOfContentBlockParams(assistantBlocks)
              .addUserMessage("Can you write a formal proof?")
              .build();

          MessageTokensCount count = client.messages().countTokens(params);
          System.out.println(count);
  ```

  ```php PHP
  use Anthropic\Client;

  $client = new Client();

  $response = $client->messages->countTokens(
      messages: [
          [
              'role' => 'user',
              'content' => 'Are there an infinite number of prime numbers such that n mod 4 == 3?'
          ],
          [
              'role' => 'assistant',
              'content' => [
                  [
                      'type' => 'thinking',
                      'thinking' => 'This is a nice number theory question. Let\'s think about it step by step...',
                      'signature' => 'EuYBCkQYAiJAgCs1le6/Pol5Z4/JMomVOouGrWdhYNsH3ukzUECbB6iWrSQtsQuRHJID6lWV...'
                  ],
                  [
                      'type' => 'text',
                      'text' => 'Yes, there are infinitely many prime numbers p such that p mod 4 = 3...'
                  ]
              ]
          ],
          [
              'role' => 'user',
              'content' => 'Can you write a formal proof?'
          ]
      ],
      model: 'claude-opus-5-6',
      thinking: ['type' => 'adaptive'],
  );

  echo json_encode($response);
  ```

  ```ruby Ruby
  require "anthropic"

  client = Anthropic::Client.new

  response = client.messages.count_tokens(
    model: "claude-opus-5-6",
    thinking: {
      type: "adaptive"
    },
    messages: [
      {
        role: "user",
        content: "Are there an infinite number of prime numbers such that n mod 4 == 3?"
      },
      {
        role: "assistant",
        content: [
          {
            type: "thinking",
            thinking: "This is a nice number theory question. Let's think about it step by step...",
            signature: "EuYBCkQYAiJAgCs1le6/Pol5Z4/JMomVOouGrWdhYNsH3ukzUECbB6iWrSQtsQuRHJID6lWV..."
          },
          {
            type: "text",
            text: "Yes, there are infinitely many prime numbers p such that p mod 4 = 3..."
          }
        ]
      },
      {
        role: "user",
        content: "Can you write a formal proof?"
      }
    ]
  )

  puts response
  ```

  ```rust Rust
  use anthropic::{
      Client,
      types::messages::{
          ContentBlockParam, MessageCountTokensParams, MessageParam, Model, ThinkingBlockParam,
          ThinkingConfigAdaptive,
      },
  };

  #[tokio::main]
  async fn main() -> anthropic::Result<()> {
      let client = Client::from_env()?;

      let thinking = ThinkingBlockParam::builder()
          .thinking("This is a nice number theory question. Let's think about it step by step...")
          .signature("EuYBCkQYAiJAgCs1le6/Pol5Z4/JMomVOouGrWdhYNsH3ukzUECbB6iWrSQtsQuRHJID6lWV...")
          .build();
      let answer = "Yes, there are infinitely many prime numbers p such that p mod 4 = 3...";
      let messages = [
          MessageParam::user("Are there an infinite number of prime numbers such that n mod 4 == 3?"),
          MessageParam::assistant([thinking.into(), ContentBlockParam::text(answer)]),
          MessageParam::user("Can you write a formal proof?"),
      ];

      let params = MessageCountTokensParams::builder()
          .model(Model::ClaudeOpus5_6)
          .thinking(ThinkingConfigAdaptive::new())
          .messages(messages)
          .build();
      let response = client.messages().count_tokens(params).await?;
      println!("{response:#?}");
      Ok(())
  }
  ```
</CodeGroup>

```json Output
{ "input_tokens": 88 }
```

### Count tokens in messages with PDFs

<Note>
  Token counting accepts base64-encoded PDFs, subject to the same [PDF requirements](https://platform.claude.com/docs/en/build-with-claude/pdf-support#check-pdf-requirements) as the Messages API. This endpoint doesn’t support `url` or `file` document sources.
</Note>

<CodeGroup>
  ```bash cURL
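  # Encode the PDF as one line of base64 so the JSON string contains no line breaks
  PDF_BASE64=$(base64 < /path/to/document.pdf | tr -d '\n')

  curl https://api.anthropic.com/v1/messages/count_tokens \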
    -H "x-api-key: $ANTHROPIC_API_KEY" \
    -H "content-type: application/json" \
    -H "anthropic-version: 2026-10-21" \
    -d @- <<EOF
  {
    "model": "claude-opus-5-6",
    "messages": [{
      "role": "user",
      "content": [
        {
          "type": "document",
          "source": {
            "type": "base64",
            "media_type": "application/pdf",
            "data": "$PDF_BASE64"
          }
        },
        {
          "type": "text",
          "text": "Please summarize this document."
        }
      ]
    }]
  }
  EOF
  ```

  ```bash CLI
  ant messages count-tokens <<'YAML'
  model: claude-opus-5-6
  messages:
    - role: user
      content:
        - type: document
          source:
            type: base64
            media_type: application/pdf
            data: "@./document.pdf"
        - type: text
          text: Please summarize this document.
  YAML
  ```

  ```python Python
  import base64

  import anthropic
  # ...

  client = anthropic.Anthropic()

  with open("/path/to/document.pdf", "rb") as pdf_file:
      pdf_base64 = base64.standard_b64encode(pdf_file.read()).decode("utf-8")

  response = client.messages.count_tokens(
      model="claude-opus-5-6",
      messages=[
          {
              "role": "user",
              "content": [
                  {
                      "type": "document",
                      "source": {
                          "type": "base64",
                          "media_type": "application/pdf",
                          "data": pdf_base64,
                      },
                  },
                  {"type": "text", "text": "Please summarize this document."},
              ],
          }
      ],
  )

  print(response.json())
  ```

  ```typescript TypeScript
  import { readFile } from "node:fs/promises";
  import Anthropic from "@anthropic-ai/sdk";

  const client = new Anthropic();

  const pdfBase64 = await readFile("/path/to/document.pdf", { encoding: "base64" });

  const response = await client.messages.countTokens({
    model: "claude-opus-5-6",
    messages: [
      {
        role: "user",
        content: [
          {
            type: "document",
            source: {
              type: "base64",
              media_type: "application/pdf",
              data: pdfBase64
            }
          },
          {
            type: "text",
            text: "Please summarize this document."
          }
        ]
      }
    ]
  });

  console.log(response);
  ```

  ```csharp C#
  using System;
  using System.IO;
  using System.Threading.Tasks;
  using System.Collections.Generic;
  using Anthropic;
  using Anthropic.Models.Messages;

  AnthropicClient client = new();

  byte[] pdfBytes = await File.ReadAllBytesAsync("/path/to/document.pdf");
  string pdfBase64 = Convert.ToBase64String(pdfBytes);

  var parameters = new MessageCountTokensParams
  {
      Model = Model.ClaudeOpus5_6,
      Messages =
      [
          new UserMessageParam
          {
              Content = new List<ContentBlockParam>
              {
                  new ContentBlockParam(new DocumentBlockParam(
                      new DocumentBlockParamSource(new Base64PdfSource()
                      {
                          Data = pdfBase64,
                      })
                  )),
                  new ContentBlockParam(new TextBlockParam("Please summarize this document.")),
              },
          }
      ]
  };

  var count = await client.Messages.CountTokens(parameters);
  Console.WriteLine(count);
  ```

  ```go Go
  client := anthropic.NewClient()

  pdfBytes, err := os.ReadFile("/path/to/document.pdf")
  if err != nil {
  	log.Fatal(err)
  }
  pdfBase64 := base64.StdEncoding.EncodeToString(pdfBytes)

  response, err := client.Messages.CountTokens(context.TODO(), anthropic.MessageCountTokensParams{
  	Model: anthropic.ModelClaudeOpus5_6,
  	Messages: []anthropic.MessageParam{
  		anthropic.NewUserMessage(
  			anthropic.NewDocumentBlock(anthropic.Base64PDFSourceParam{
  				Data: pdfBase64,
  			}),
  			anthropic.NewTextBlock("Please summarize this document."),
  		),
  	},
  })
  if err != nil {
  	log.Fatal(err)
  }

  fmt.Println(response)
  ```

  ```java Java
  import com.anthropic.models.messages.Base64PdfSource;
  // ...
  import com.anthropic.models.messages.DocumentBlockParam;
  import com.anthropic.models.messages.MessageCountTokensParams;
  import com.anthropic.models.messages.MessageTokensCount;
  // ...
          AnthropicClient client = AnthropicOkHttpClient.fromEnv();

          byte[] fileBytes = Files.readAllBytes(Path.of("/path/to/document.pdf"));
          String pdfBase64 = Base64.getEncoder().encodeToString(fileBytes);

          ContentBlockParam documentBlock = ContentBlockParam.ofDocument(
              DocumentBlockParam.builder()
                  .source(Base64PdfSource.builder()
                      .data(pdfBase64)
                      .build())
                  .build()
          );

          ContentBlockParam textBlock = ContentBlockParam.ofText(
              TextBlockParam.builder()
                  .text("Please summarize this document.")
                  .build()
          );

          MessageCountTokensParams params = MessageCountTokensParams.builder()
              .model(Model.CLAUDE_OPUS_5_6)
              .addUserMessageOfContentBlockParams(List.of(documentBlock, textBlock))
              .build();

          MessageTokensCount count = client.messages().countTokens(params);
          System.out.println(count);
  ```

  ```php PHP
  use Anthropic\Client;

  $client = new Client();

  $pdfBase64 = base64_encode(file_get_contents('/path/to/document.pdf'));

  $response = $client->messages->countTokens(
      messages: [
          [
              'role' => 'user',
              'content' => [
                  [
                      'type' => 'document',
                      'source' => [
                          'type' => 'base64',
                          'media_type' => 'application/pdf',
                          'data' => $pdfBase64
                      ]
                  ],
                  [
                      'type' => 'text',
                      'text' => 'Please summarize this document.'
                  ]
              ]
          ]
      ],
      model: 'claude-opus-5-6',
  );

  echo json_encode($response);
  ```

  ```ruby Ruby
  require "base64"
  require "anthropic"

  client = Anthropic::Client.new

  pdf_base64 = Base64.strict_encode64(File.binread("/path/to/document.pdf"))

  response = client.messages.count_tokens(
    model: Anthropic::Model::CLAUDE_OPUS_5_6,
    messages: [
      {
        role: "user",
        content: [
          {
            type: "document",
            source: {
              type: "base64",
              media_type: "application/pdf",
              data: pdf_base64
            }
          },
          {
            type: "text",
            text: "Please summarize this document."
          }
        ]
      }
    ]
  )

  puts response
  ```

  ```rust Rust
  use anthropic::{
      Client,
      types::messages::{
          ContentBlockParam, DocumentBlockParam, MessageCountTokensParams, MessageParam, Model,
      },
  };

  #[tokio::main]
  async fn main() -> anthropic::Result<()> {
      let client = Client::from_env()?;

      let pdf = tokio::fs::read("/path/to/document.pdf").await?;

      let question = MessageParam::user([
          DocumentBlockParam::from_pdf_bytes(pdf).into(),
          ContentBlockParam::text("Please summarize this document."),
      ]);
      let params = MessageCountTokensParams::builder()
          .model(Model::ClaudeOpus5_6)
          .messages([question])
          .build();
      let response = client.messages().count_tokens(params).await?;
      println!("{response:#?}");
      Ok(())
  }
  ```
</CodeGroup>

```json Output
{ "input_tokens": 2188 }
```
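
Because the endpoint doesn't accept `url` sources, a PDF that lives at a URL has to be downloaded and encoded first. The following is a minimal sketch of that conversion using only the Python standard library. Both function names are hypothetical, and the `%PDF-` prefix check and 30-second timeout are assumptions added for illustration.

```python
import base64
from urllib.request import urlopen


def pdf_document_block(pdf_bytes: bytes) -> dict:
    """Hypothetical helper: wrap raw PDF bytes in a base64 document block."""
    # Assumption: a quick prefix check is enough to catch HTML error pages
    # and other non-PDF responses. It does not validate the whole file.
    if not pdf_bytes.startswith(b"%PDF-"):
        raise ValueError("Content does not look like a PDF")
    return {
        "type": "document",
        "source": {
            "type": "base64",
            "media_type": "application/pdf",
            "data": base64.standard_b64encode(pdf_bytes).decode("utf-8"),
        },
    }


def pdf_block_from_url(url: str) -> dict:
    """Hypothetical helper: download a PDF and return a base64 document block."""
    # Assumption: 30 seconds is a reasonable timeout for the download.
    with urlopen(url, timeout=30) as response:
        return pdf_document_block(response.read())
```

The returned dictionary has the same shape as the `document` block in the PDF examples, so you can place it directly in a message's `content` list.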

***

## Token counts on Claude Fable and Claude Mythos models

Claude Fable 5.2, Claude Mythos 5.2, Claude Fable 5.1, Claude Mythos 5.1, Claude Fable 5, and Claude Mythos 5 share the tokenizer introduced with Claude Opus 4.7. The same prompt produces the same token count on all six models, and that count is roughly 30 percent higher than on models released before Claude Opus 4.7 (the exact increase depends on the content).

The token counting endpoint uses the tokenizer of the `model` you pass. To measure the difference for your workload, count the same request twice, once with your current model and once with the model you plan to move to, then compare the two `input_tokens` values.
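
That comparison can be sketched as a small helper. The function `compare_token_counts` and its return keys are hypothetical, and it assumes `client` is an `anthropic.Anthropic()` instance and that both models accept the same request fields.

```python
def compare_token_counts(client, current_model: str, target_model: str, **request) -> dict:
    """Hypothetical helper: count one request under two models' tokenizers."""
    # Send identical request fields so that only the model differs.
    current = client.messages.count_tokens(model=current_model, **request).input_tokens
    target = client.messages.count_tokens(model=target_model, **request).input_tokens
    return {
        "current": current,
        "target": target,
        # Relative change from the current model to the target model.
        "change_percent": (target - current) / current * 100,
    }


# Example call (requires the anthropic package and an API key):
#
# import anthropic
# print(compare_token_counts(
#     anthropic.Anthropic(),
#     "claude-opus-4-6",
#     "claude-fable-5-2",
#     messages=[{"role": "user", "content": "Please summarize this document."}],
# ))
```

Since the increase depends on the content, run the comparison on several representative prompts rather than on one short message.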

<Note>
  **Billing and migration:** Usage and billing on these models reflect this tokenizer’s counts. When migrating from a model before Claude Opus 4.7, don’t reuse token counts measured on the older model to estimate costs or context window fit. Count your prompts with the `model` ID you plan to use (for example, `"claude-fable-5-2"`).
</Note>
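
As one way to check context window fit against the target model, the sketch below counts the prompt with that model's ID and reserves room for the response. The function `fits_context_window` is hypothetical. It assumes `client` is an `anthropic.Anthropic()` instance, that you supply the model's context window size yourself, and that the input plus `max_tokens` should fit inside that window. The 2 percent margin is an arbitrary allowance for the count being an estimate.

```python
import math


def fits_context_window(
    client,
    model: str,
    context_window: int,  # Assumption: looked up by you for this model
    max_tokens: int,  # Tokens reserved for the response
    margin: float = 0.02,  # Assumption: arbitrary safety margin on the estimate
    **request,
) -> bool:
    """Hypothetical helper: check prompt fit using the target model's count."""
    input_tokens = client.messages.count_tokens(model=model, **request).input_tokens
    # Pad the estimate, then add the space reserved for output.
    padded_input = math.ceil(input_tokens * (1 + margin))
    return padded_input + max_tokens <= context_window
```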

***

## Pricing and rate limits

Token counting is **free to use** but is subject to requests-per-minute (RPM) rate limits based on your [usage tier](https://platform.claude.com/docs/en/api/rate-limits#rate-limits).

| Usage tier | Requests per minute (RPM) |
| ----- | ----- |
| Start | 5,000 |
| Build | 10,000 |
| Scale | 20,000 |

If you need higher limits, see [Requesting higher limits](https://platform.claude.com/docs/en/api/rate-limits#requesting-higher-limits).

<Note>
  Token counting and message creation have independent rate limits. Requests to one endpoint don’t count against the limits of the other.
</Note>
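
If you count many prompts in a loop, you can space requests evenly to stay under your tier's limit. For example, 5,000 RPM works out to one request every 60 / 5,000 = 0.012 seconds. The following is a minimal client-side sketch: `RequestPacer` is a hypothetical class, not part of any SDK, and it assumes a single thread is the only source of token counting traffic.

```python
import time

# Values from the usage tier table.
TOKEN_COUNT_RPM = {"Start": 5_000, "Build": 10_000, "Scale": 20_000}


class RequestPacer:
    """Hypothetical helper: enforce a minimum interval between requests."""

    def __init__(self, rpm: int, clock=time.monotonic, sleep=time.sleep):
        self.interval = 60.0 / rpm  # Seconds between requests
        self._clock = clock
        self._sleep = sleep
        self._next_slot = clock()

    def wait(self) -> None:
        """Block until the next request slot opens (not thread-safe)."""
        now = self._clock()
        if now < self._next_slot:
            self._sleep(self._next_slot - now)
            now = self._next_slot
        self._next_slot = now + self.interval


pacer = RequestPacer(TOKEN_COUNT_RPM["Start"])
```

Call `pacer.wait()` before each `count_tokens` request. Because the two limits are independent, message creation requests don't need to share this pacer.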

***

## FAQ

<AccordionGroup>
  <Accordion title="Does token counting use prompt caching?">
    No. Token counting returns an estimate without using caching logic. You can include `cache_control` blocks in a token counting request, but prompt caching only occurs when you create a message.
  </Accordion>
</AccordionGroup>
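
Because `cache_control` blocks are accepted when counting, you can reuse one request body for both calls. The sketch below assumes `client` is an `anthropic.Anthropic()` instance. The function `count_then_create` and its default `max_tokens` value are hypothetical.

```python
def count_then_create(client, model: str, system_text: str, user_text: str, max_tokens: int = 1024):
    """Hypothetical helper: count a request, then send the same request."""
    request = {
        "model": model,
        "system": [
            {
                "type": "text",
                "text": system_text,
                "cache_control": {"type": "ephemeral"},
            }
        ],
        "messages": [{"role": "user", "content": user_text}],
    }
    # Counting accepts cache_control but does not cache anything.
    estimate = client.messages.count_tokens(**request).input_tokens
    # Caching can only happen here. max_tokens applies to creation only.
    message = client.messages.create(max_tokens=max_tokens, **request)
    return estimate, message
```

To see whether caching took place, inspect `cache_creation_input_tokens` and `cache_read_input_tokens` in the created message's `usage` field.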

***

## Next steps

<CardGroup cols={2}>
  <Card title="Count message tokens" icon="code" href="https://platform.claude.com/docs/en/api/messages/count_tokens">
    Read the full API reference for the token counting endpoint.
  </Card>

  <Card title="Context windows" icon="arrows-maximize" href="https://platform.claude.com/docs/en/build-with-claude/context-windows">
    Use token counts to keep prompts within a model’s context window.
  </Card>

  <Card title="Rate limits" icon="gauge" href="https://platform.claude.com/docs/en/api/rate-limits">
    Check token counts before you send a request to stay within your usage tier’s rate limits.
  </Card>

  <Card title="Prompt caching" icon="database" href="https://platform.claude.com/docs/en/build-with-claude/prompt-caching">
    Reduce cost and latency on repeated prompts by caching prompt prefixes.
  </Card>
</CardGroup>

## Availability

Model support for token counting varies by platform, as listed in the following tables. The feature is eligible for zero data retention and HIPAA readiness.

### API support

* **[Managed Agents](https://platform.claude.com/docs/en/managed-agents/overview)**: Not available.

#### Claude API, [Amazon Bedrock](https://platform.claude.com/docs/en/build-with-claude/claude-in-amazon-bedrock), [Claude Platform on AWS](https://platform.claude.com/docs/en/build-with-claude/claude-platform-on-aws), [Claude Models on Google Cloud (Anthropic managed)](https://platform.claude.com/docs/en/build-with-claude/claude-models-on-google-cloud/anthropic-managed), [Claude Models on Google Cloud (Google managed)](https://platform.claude.com/docs/en/build-with-claude/claude-models-on-google-cloud/google-managed), [Microsoft Foundry](https://platform.claude.com/docs/en/build-with-claude/claude-in-microsoft-foundry)

| API | Status | Models |
| ----- | ----- | ----- |
| [Messages API](https://platform.claude.com/docs/en/build-with-claude/working-with-messages) | Available | [All models](https://platform.claude.com/docs/en/models/overview) |

#### [Amazon Bedrock (bedrock-runtime)](https://platform.claude.com/docs/en/build-with-claude/claude-on-amazon-bedrock-legacy)

| API | Status | Models |
| ----- | ----- | ----- |
| [Messages API](https://platform.claude.com/docs/en/build-with-claude/working-with-messages) | Available<sup>1</sup> | [Claude Opus 4.6](https://platform.claude.com/docs/en/models/opus-4-6/overview), [Claude Opus 4.5](https://platform.claude.com/docs/en/models/opus-4-5/overview), [Claude Sonnet 4.6](https://platform.claude.com/docs/en/models/sonnet-4-6/overview), [Claude Haiku 4.5](https://platform.claude.com/docs/en/models/haiku-4-5/overview) |

1. Through Amazon Bedrock’s `CountTokens` API.

### Data handling

For eligibility across features, see the [Data handling overview](https://platform.claude.com/docs/en/manage-claude/api-and-data-retention#feature-eligibility).

| Item | Zero data retention | HIPAA |
| ----- | ----- | ----- |
| Status | Eligible (restrictions apply to [Covered Models](https://platform.claude.com/docs/en/manage-claude/api-and-data-retention#model-specific-data-retention-requirements)) | Eligible |
| Details | Count tokens before sending requests. | — |

Applicable endpoints:

* `/v1/messages/count_tokens`
