---
title: Compaction and preserved thinking
url: https://platform.claude.com/docs/en/build-with-claude/compaction-thinking-blocks
description: When thinking blocks in turns kept after compaction (or after your own summary or cut) stay valid on models with preserved thinking, and how to check.
featureMetadata:
  status: beta
  betaHeader: compact-2026-09-04
  supportedModels:
    - claude-fable-5-2
    - claude-mythos-5-2
    - claude-fable-5-1
    - claude-mythos-5-1
    - claude-opus-5-6
    - claude-opus-5-5
    - claude-sonnet-5-6
    - claude-sonnet-5-5
    - claude-haiku-5-5
  supportedPlatforms:
    Claude API: beta
    Amazon Bedrock: beta
    Claude Platform on AWS: beta
    Claude Models on Google Cloud (Google managed): beta
    Microsoft Foundry: beta
---

Skip this page unless you send thinking blocks back to a model with [preserved thinking](https://platform.claude.com/docs/en/build-with-claude/preserved-thinking) and keep turns after the compaction block, or after your own summary or cut. Kept turns are the turns that follow the block. They’re either recent turns you left out of the compaction request, as in [Compaction that keeps recent turns](https://platform.claude.com/docs/en/build-with-claude/compaction-keep-recent-turns), or turns that arrived while the API was writing the summary, as in [Compaction in the background](https://platform.claude.com/docs/en/build-with-claude/compaction-background).

Models with preserved thinking check earlier thinking blocks against the conversation that produced them. A summary replaces part of that conversation, but the [prefix check](https://platform.claude.com/docs/en/build-with-claude/preserved-thinking/prefix-checks#prefix-check) accepts the swap when the API wrote the summary, so the thinking in kept turns can stay valid.

## Conditions for kept thinking to stay valid

The thinking blocks in kept turns stay valid while all of these hold:

* **The compaction request runs on a model with preserved thinking.** This condition covers every compaction request since a thinking block was produced, not only the latest. One way to meet it is to send every compaction request to the model the conversation uses.
* **The kept turns directly follow the summarized messages, and you send them unchanged.** Send each kept message exactly as it is in your history, and don’t send summarized messages again. Don’t skip or add a message between the last summarized message and the first kept one. The first kept message must also have a different role from the last summarized message, and it can’t be a mid-conversation `role: "system"` message. Otherwise, the API merges it into the last summarized message. One way to get the first kept message right is to compact exactly the `messages` of a request you already sent. The kept turns then start with Claude’s reply to that request.
* **`system` and `tools` don’t change.** They must be the same on the compaction request as on the requests that produced the kept thinking, and they must stay the same on the requests that follow. The exception is a tool marked `defer_loading: true` that nothing has referenced. To change them safely, see [Change the system prompt or tools](https://platform.claude.com/docs/en/build-with-claude/compaction-thinking-blocks#change-the-system-prompt-or-tools).
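
You can check the boundary rules in the second condition before you send the compaction request. The following is a minimal sketch, assuming your history is a list of plain `{"role", "content"}` dictionaries. The helper `split_for_compaction` is hypothetical and isn’t part of any SDK.

```python
from typing import Any

Message = dict[str, Any]


# Hypothetical helper, not an SDK function.
def split_for_compaction(
    history: list[Message], cut: int
) -> tuple[list[Message], list[Message]]:
    """Split history at `cut` into (messages to summarize, kept messages)."""
    if not 0 < cut <= len(history):
        raise ValueError("cut must be between 1 and len(history)")
    # One index for both slices, so no message is skipped or sent twice.
    summarized, kept = history[:cut], history[cut:]
    if kept:
        first_role = kept[0]["role"]
        if first_role == "system":
            raise ValueError("the first kept message can't be a system message")
        if first_role == summarized[-1]["role"]:
            raise ValueError("the first kept message repeats the last summarized role")
    return summarized, kept


history = [
    {"role": "user", "content": "First question"},
    {"role": "assistant", "content": "First answer"},
    {"role": "user", "content": "Second question"},
    {"role": "assistant", "content": "Second answer"},
]
summarized, kept = split_for_compaction(history, 2)
print([message["role"] for message in kept])  # ['user', 'assistant']
```

To compact exactly the `messages` of a request you already sent, pass that request’s message count as `cut`.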

If a condition doesn’t hold, the API still accepts the compaction block on later requests. What fails is the kept thinking, on the first later request that sends it. The compaction request runs the prefix check on the thinking blocks it carries, so a changed `system` or `tools`, or an edited message, can fail that request too. For what happens then, see [Set `prefix_mismatch_behavior`](https://platform.claude.com/docs/en/build-with-claude/preserved-thinking/prefix-checks#preserved-thinking-controls).
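
One way to catch a changed `system` or `tools` before the API does is to snapshot them when the thinking is produced and compare the snapshot on each later request. In this sketch, `prefix_snapshot`, the tool names, and the `referenced` set (which your code would maintain) are hypothetical. It counts any reordering as a change, which might be stricter than the API’s own check.

```python
import json
from typing import Any


# Hypothetical helper, not an SDK function.
def prefix_snapshot(
    system: str, tools: list[dict[str, Any]], referenced: set[str]
) -> str:
    """Serialize the parts of `system` and `tools` that must stay the same."""
    # Leave out deferred tools that nothing has referenced yet.
    counted = [
        tool
        for tool in tools
        if not tool.get("defer_loading") or tool["name"] in referenced
    ]
    # No key sorting: a reordered tool or key compares as a change.
    return json.dumps({"system": system, "tools": counted})


SYSTEM = "You help plan a recipe app's release. Keep answers short."
# Both tools are made up for this example.
search = {"name": "search_recipes", "input_schema": {"type": "object"}}
export = {
    "name": "export_plan",
    "input_schema": {"type": "object"},
    "defer_loading": True,
}

before = prefix_snapshot(SYSTEM, [search], referenced=set())
after = prefix_snapshot(SYSTEM, [search, export], referenced=set())
print(before == after)  # True
```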

## Compact again without breaking older thinking

You can [compact again](https://platform.claude.com/docs/en/build-with-claude/compaction-on-demand#compact-again) and keep turns. The new block covers the old summary and every message that follows it in the compaction request. Any turns you leave out of that request are kept turns of the new block.
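
As a rough sketch, a second compaction sends the old block along with the turns to summarize, then puts the new block in its place. Here `compact_again` and the `summarize` callback are hypothetical; the callback stands in for your compaction request and returns the response’s `content`. The placeholder blocks don’t show the real block format, and the sketch doesn’t check the role boundary.

```python
from collections.abc import Callable
from typing import Any

Message = dict[str, Any]


# Hypothetical helper, not an SDK function.
def compact_again(
    messages: list[Message],
    keep: int,
    summarize: Callable[[list[Message]], Any],
) -> list[Message]:
    """Replace the old block and older turns with a new block; keep the last `keep` messages."""
    cut = len(messages) - keep
    if not 1 < cut <= len(messages):
        raise ValueError("summarize the old block plus at least one later message")
    # messages[0] holds the old block, so the new summary covers it.
    new_content = summarize(messages[:cut])
    return [{"role": "assistant", "content": new_content}, *messages[cut:]]


messages = [
    {"role": "assistant", "content": "old block placeholder"},
    {"role": "user", "content": "Second question"},
    {"role": "assistant", "content": "Second answer"},
    {"role": "user", "content": "Third question"},
    {"role": "assistant", "content": "Third answer"},
]
# A stub replaces the API call so the example runs offline.
compacted = compact_again(messages, 2, lambda sent: f"new block over {len(sent)} messages")
print(compacted[0]["content"])  # new block over 3 messages
```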

For a turn’s thinking to stay valid through two compactions, both must have run on a model with preserved thinking.

Compactions from before a thinking block was produced don’t count against it. Thinking produced after a block is in place is bound to that block, and it stays valid through later compactions that meet the conditions.
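
If your application switches models, a small log of compactions can tell you whether the model condition holds for a given thinking block. This sketch assumes you number your requests in order and record whether each compaction ran on a model with preserved thinking. `Compaction` and `model_condition_holds` are hypothetical names, and the function covers only this one condition.

```python
from dataclasses import dataclass


# Hypothetical record that your application keeps for each compaction request.
@dataclass(frozen=True)
class Compaction:
    step: int  # Position of the request in the conversation.
    preserved_thinking: bool  # Whether its model has preserved thinking.


def model_condition_holds(produced_at: int, log: list[Compaction]) -> bool:
    """Check every compaction that ran after the thinking block was produced."""
    return all(entry.preserved_thinking for entry in log if entry.step > produced_at)


log = [Compaction(3, False), Compaction(7, True), Compaction(11, True)]
print(model_condition_holds(2, log))  # False: the step 3 compaction counts against it
print(model_condition_holds(5, log))  # True: step 3 came before the thinking
```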

## Change the system prompt or tools

A later request can use a different `system`, different `tools`, or a different model that supports on-demand compaction, and the API still accepts the block. The change can, however, invalidate the kept thinking.

To change `system` or `tools` without invalidating any kept thinking, compact the whole conversation first, so no turns are kept. Then change them on the next request.
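
The two requests might look like the following sketch, which builds keyword arguments for `client.beta.messages.create` without sending them. The helper names and the new system prompt are hypothetical, and `summary_content` stands in for the `content` of the compaction response.

```python
from typing import Any

Request = dict[str, Any]


# Hypothetical helpers, not SDK functions.
def compact_everything(base: Request, history: list[dict[str, Any]]) -> Request:
    """Summarize the whole history under the current system and tools."""
    return {**base, "messages": list(history), "compaction": {"type": "summarize"}}


def first_request_after(
    base: Request, summary_content: Any, user_text: str, **changes: Any
) -> Request:
    """Apply the changes on the next request, which has no kept turns."""
    messages = [
        {"role": "assistant", "content": summary_content},
        {"role": "user", "content": user_text},
    ]
    return {**base, **changes, "messages": messages}


base = {
    "model": "claude-fable-5-1",
    "max_tokens": 16000,
    "betas": ["compact-2026-09-04"],
    "system": "You help plan a recipe app's release. Keep answers short.",
}
history = [
    {"role": "user", "content": "First question"},
    {"role": "assistant", "content": "First answer"},
]
compaction = compact_everything(base, history)
follow_up = first_request_after(
    base, "block placeholder", "Draft the release notes.", system="You write release notes."
)
print(compaction["system"] == base["system"], follow_up["system"])
```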

To add an instruction or change the available tools without touching `system` or `tools`, append the change to `messages`, as described in [Change tools or instructions without failing the prefix check](https://platform.claude.com/docs/en/build-with-claude/preserved-thinking/change-tools-or-instructions).

The summarized turns can include mid-conversation system messages, which are `role: "system"` entries in `messages`. They’re summarized with the rest, so their text instructions and [per-message effort](https://platform.claude.com/docs/en/build-with-claude/effort-per-message) levels stop applying (see [Limits and interactions with other features](https://platform.claude.com/docs/en/build-with-claude/compaction-on-demand#how-it-fits-with-the-rest-of-the-api)). Their tool changes can carry over:

1. Send the `inline-tools-2026-09-15` beta header on the compaction request. The returned block then records the changes in a `tool_changes` field.
2. Send the block back unmodified. The API then applies the recorded changes on each request that includes the block. If the field is missing, the API accepts the block but applies nothing, so state the changes again.
3. Send the same header on every request that includes the block.
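
These steps can be sketched as two small guards. The sketch assumes the response `content` is a list of dictionaries and that `tool_changes` is a top-level key on the block; it treats the field’s value as opaque. Both helper names and the placeholder blocks are hypothetical.

```python
from typing import Any

INLINE_TOOLS_BETA = "inline-tools-2026-09-15"


# Hypothetical helpers, not SDK functions.
def with_inline_tools_beta(betas: list[str]) -> list[str]:
    """Use on the compaction request and on every request that includes the block."""
    return betas if INLINE_TOOLS_BETA in betas else [*betas, INLINE_TOOLS_BETA]


def must_restate_tool_changes(
    summary_content: list[dict[str, Any]], had_tool_changes: bool
) -> bool:
    """Return True when the summarized turns changed tools but no block recorded it."""
    # Assumption: `tool_changes` is a top-level key, and null means missing.
    recorded = any(block.get("tool_changes") is not None for block in summary_content)
    return had_tool_changes and not recorded


print(with_inline_tools_beta(["compact-2026-09-04"]))
# Placeholder blocks: only the presence of the field matters here.
print(must_restate_tool_changes([{"tool_changes": "opaque"}], True))  # False
print(must_restate_tool_changes([{}], True))  # True
```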

You can state an instruction, an effort level, or a tool change again. Put it in a `role: "system"` message directly after the new `user` message of your next request. The request’s `messages` then run in this order:

1. The compaction block.
2. The kept turns, if any.
3. Your `user` message.
4. The `role: "system"` message.

On later requests, leave those entries as they are, and add new turns after the system message. Don’t put the system message before or between the kept turns, because it then invalidates every kept thinking block after it.
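
A minimal sketch of that order, assuming a text instruction can be restated as a plain string in the system message’s `content`. The helper `build_messages` and the sample text are hypothetical.

```python
from typing import Any, Optional

Message = dict[str, Any]


# Hypothetical helper, not an SDK function.
def build_messages(
    summary_content: Any,
    kept: list[Message],
    user_text: str,
    restated: Optional[str] = None,
) -> list[Message]:
    """Order: block, kept turns, new user message, then the system message."""
    messages = [
        {"role": "assistant", "content": summary_content},
        *kept,
        {"role": "user", "content": user_text},
    ]
    if restated is not None:
        # Assumption: string content is enough for a text instruction.
        messages.append({"role": "system", "content": restated})
    return messages


kept = [
    {"role": "user", "content": "Second question"},
    {"role": "assistant", "content": "Second answer"},
]
messages = build_messages("block placeholder", kept, "Third question", "Use metric units.")
print([message["role"] for message in messages])
# ['assistant', 'user', 'assistant', 'user', 'system']

# Later requests only append, so the earlier entries stay as they are.
later = [
    *messages,
    {"role": "assistant", "content": "Third answer"},
    {"role": "user", "content": "Fourth question"},
]
```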

## When your code writes the summary

This section applies wherever the [prefix check runs](https://platform.claude.com/docs/en/build-with-claude/preserved-thinking/prefix-checks#enforcement), with or without on-demand compaction.

If your code writes the summary, the thinking in turns you keep after it fails the [prefix check](https://platform.claude.com/docs/en/build-with-claude/preserved-thinking/prefix-checks#prefix-check), because your summary replaced the messages that thinking came after. To keep that thinking, have the API write the summary.

Thinking also fails the check in turns you keep by [pausing after compaction](https://platform.claude.com/docs/en/build-with-claude/compaction-threshold#pausing-after-compaction) at a token threshold, in turns Claude produced while your code summarized in the background, and in turns after a cut.

Remove those turns’ `thinking` and [`redacted_thinking`](https://platform.claude.com/docs/en/build-with-claude/thinking/reference/blocks#redacted-thinking-blocks) blocks and keep their other blocks, or set `prefix_mismatch_behavior` to [`"drop_block"`](https://platform.claude.com/docs/en/build-with-claude/preserved-thinking/prefix-checks#preserved-thinking-controls) on every request that includes them. Either way, Claude reads those turns without that thinking, and [output tokens can increase](https://platform.claude.com/docs/en/build-with-claude/preserved-thinking/fix-bound-to-a-different-conversation#drop-block-cost).
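
Removing the blocks yourself could look like this sketch, which assumes content blocks are dictionaries with a `type` key. The helper `strip_thinking` is hypothetical. Raising an error when a message would end up empty is a choice made for this example, so that your code decides how to handle that case.

```python
from typing import Any

Message = dict[str, Any]
THINKING_TYPES = {"thinking", "redacted_thinking"}


# Hypothetical helper, not an SDK function.
def strip_thinking(messages: list[Message]) -> list[Message]:
    """Return copies of the messages without their thinking blocks."""
    result = []
    for message in messages:
        content = message["content"]
        # String content holds no blocks, so only lists need filtering.
        if message["role"] == "assistant" and isinstance(content, list):
            content = [block for block in content if block["type"] not in THINKING_TYPES]
            if not content:
                raise ValueError("no blocks would remain in this assistant message")
        result.append({**message, "content": content})
    return result


kept = [
    {"role": "user", "content": "Second question"},
    {
        "role": "assistant",
        "content": [
            {"type": "thinking", "thinking": "placeholder", "signature": "placeholder"},
            {"type": "text", "text": "Second answer"},
        ],
    },
]
stripped = strip_thinking(kept)
print([block["type"] for block in stripped[1]["content"]])  # ['text']
```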

If you send only your summary and the next instruction as one `user` message, the request carries no earlier thinking that could fail the check, and thinking produced after it is valid.
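
For example, a restart from your own summary might be built like this. The helper `restart_from_summary` and the label in front of the summary are hypothetical; any wording that separates the summary from the instruction should serve.

```python
# Hypothetical helper, not an SDK function.
def restart_from_summary(summary: str, instruction: str) -> list[dict[str, str]]:
    """Build a one-message history that carries no earlier thinking."""
    # The label is an arbitrary choice for this example.
    text = f"Summary of the conversation so far:\n{summary}\n\n{instruction}"
    return [{"role": "user", "content": text}]


messages = restart_from_summary(
    "We listed the app's main entities.", "Which day should the release go out?"
)
print(len(messages), messages[0]["role"])  # 1 user
```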

## Check that the kept thinking held

The compaction response doesn’t say whether the kept thinking holds. The first request that sends the block and the kept turns does. To check in your tests:

1. Have a short conversation with thinking on. Use a [model that runs the prefix check](https://platform.claude.com/docs/en/build-with-claude/preserved-thinking/prefix-checks#enforcement), and use it for every step, because a model that can’t read a thinking block drops it with no error.
2. Compact the older turns, and keep at least one turn that holds a thinking block.
3. Send the next request with the block first, then the kept turn, then a new `user` message. Set `thinking.block_binding.prefix_mismatch_behavior` to `"error"`.
4. Read the result. A 200 response whose `input_transformations` array is empty means no thinking block failed the prefix check or was dropped. A [400 error](https://platform.claude.com/docs/en/api/errors#thinking-block-conversation-mismatch) that says the block is bound to a different conversation means at least one block failed the check. The message starts with the path of the first block that failed, as [Error: The block is bound to a different conversation](https://platform.claude.com/docs/en/build-with-claude/preserved-thinking/fix-bound-to-a-different-conversation#prefix-mismatch-error) shows.
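
If your tests work with raw HTTP responses, step 4 can be sketched as one function. It assumes the error text is at `error.message` in the response body and contains the phrase matched below; confirm the exact wording against the error page. The helper `kept_thinking_held` and the sample bodies are hypothetical.

```python
from typing import Any

# Assumption: the 400 message contains this phrase.
MISMATCH_PHRASE = "bound to a different conversation"


# Hypothetical helper, not an SDK function.
def kept_thinking_held(status: int, body: dict[str, Any]) -> bool:
    """Interpret the first response after the block is in place."""
    if status == 200:
        # An empty array means nothing failed or was dropped.
        return not body["input_transformations"]
    message = body.get("error", {}).get("message", "")
    if status == 400 and MISMATCH_PHRASE in message:
        return False
    # Any other error says nothing about the kept thinking.
    raise RuntimeError(f"Unrelated error {status}: {message}")


print(kept_thinking_held(200, {"input_transformations": []}))  # True
# Placeholder body, not a real API error.
print(kept_thinking_held(400, {"error": {"message": MISMATCH_PHRASE}}))  # False
```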

The `prefix_mismatch_behavior` setting needs the `thinking-binding-controls-2026-08-01` beta header in addition to the [`compact-2026-09-04` beta header](https://platform.claude.com/docs/en/build-with-claude/compaction-on-demand#request-a-summary).

The following program runs the four steps. It prints how many thinking blocks the kept turn holds and how many entries `input_transformations` has. If the kept turn holds at least one thinking block, no entries means the kept thinking held:

<CodeGroup exclude="shell:cURL, shell:CLI">
  <CodeGroupItem language="cURL">
    This workflow needs more logic than a single shell command. Use the Anthropic SDK to run it.
  </CodeGroupItem>

  <CodeGroupItem language="CLI">
    This workflow needs more logic than a single shell command. Use the Anthropic SDK to run it.
  </CodeGroupItem>

  ```python Python
  import anthropic
  from anthropic.types.beta import BetaMessageParam, BetaThinkingConfigParam

  client = anthropic.Anthropic()

  # Claude Fable 5.1 is the first model that checks sent-back thinking against the conversation.
  MODEL = "claude-fable-5-1"
  BETAS = ["compact-2026-09-04", "thinking-binding-controls-2026-08-01"]
  SYSTEM = "You help plan a recipe app's release. Keep answers short."
  # With "error", a thinking block that fails the prefix check makes the request fail with a 400.
  THINKING: BetaThinkingConfigParam = {
      "type": "adaptive",
      "block_binding": {"prefix_mismatch_behavior": "error"},
  }

  # 1. Have a short conversation with thinking on.
  history: list[BetaMessageParam] = [
      {"role": "user", "content": "What are the main entities in the app's data model?"}
  ]
  first = client.beta.messages.create(
      model=MODEL,
      max_tokens=8192,
      system=SYSTEM,
      betas=BETAS,
      thinking=THINKING,
      messages=history,
  )
  history += [
      {"role": "assistant", "content": first.content},
      {
          "role": "user",
          "content": "Testing starts on Tuesday, March 3, 2026, takes 10 weekdays, and pauses on March 9 and March 16. On which date does it end?",
      },
  ]
  second = client.beta.messages.create(
      model=MODEL,
      max_tokens=8192,
      system=SYSTEM,
      betas=BETAS,
      thinking=THINKING,
      messages=history,
  )
  history.append({"role": "assistant", "content": second.content})
  thinking_blocks = sum(block.type == "thinking" for block in second.content)
  print(f"Thinking blocks in the kept turn: {thinking_blocks}")

  # 2. Summarize the first turn. The second turn stays out of the request.
  summary = client.beta.messages.create(
      model=MODEL,
      max_tokens=16000,
      system=SYSTEM,
      betas=BETAS,
      thinking=THINKING,
      messages=history[:2],
      compaction={"type": "summarize"},
  )
  if summary.stop_reason != "compaction":
      raise SystemExit(f"No summary: {summary.stop_reason}")

  # 3. Put the block in front of the kept turn and ask the next question.
  history = [
      {"role": "assistant", "content": summary.content},
      *history[2:],
      {"role": "user", "content": "Which day should the release go out?"},
  ]
  third = client.beta.messages.create(
      model=MODEL,
      max_tokens=8192,
      system=SYSTEM,
      betas=BETAS,
      thinking=THINKING,
      messages=history,
  )

  # 4. A 200 with no dropped blocks means the kept thinking held.
  print(f"Dropped thinking blocks: {len(third.input_transformations or [])}")
  ```

  ```typescript TypeScript
  import Anthropic from "@anthropic-ai/sdk";

  const client = new Anthropic();

  // Claude Fable 5.1 is the first model that checks sent-back thinking against the conversation.
  const model: Anthropic.Model = "claude-fable-5-1";
  const betas: Anthropic.Beta.AnthropicBeta[] = [
    "compact-2026-09-04",
    "thinking-binding-controls-2026-08-01"
  ];
  const systemPrompt = "You help plan a recipe app's release. Keep answers short.";
  // With "error", a thinking block that fails the prefix check makes the request fail with a 400.
  const thinking: Anthropic.Beta.Messages.BetaThinkingConfigParam = {
    type: "adaptive",
    block_binding: { prefix_mismatch_behavior: "error" }
  };

  // 1. Have a short conversation with thinking on.
  let history: Anthropic.Beta.Messages.BetaMessageParam[] = [
    { role: "user", content: "What are the main entities in the app's data model?" }
  ];
  const first = await client.beta.messages.create({
    model,
    max_tokens: 8192,
    system: systemPrompt,
    betas,
    thinking,
    messages: history
  });
  history.push(
    { role: "assistant", content: first.content },
    {
      role: "user",
      content:
        "Testing starts on Tuesday, March 3, 2026, takes 10 weekdays, and pauses on March 9 and March 16. On which date does it end?"
    }
  );
  const second = await client.beta.messages.create({
    model,
    max_tokens: 8192,
    system: systemPrompt,
    betas,
    thinking,
    messages: history
  });
  history.push({ role: "assistant", content: second.content });
  const thinkingBlocks = second.content.filter((block) => block.type === "thinking").length;
  console.log(`Thinking blocks in the kept turn: ${thinkingBlocks}`);

  // 2. Summarize the first turn. The second turn stays out of the request.
  const summary = await client.beta.messages.create({
    model,
    max_tokens: 16000,
    system: systemPrompt,
    betas,
    thinking,
    messages: history.slice(0, 2),
    compaction: { type: "summarize" }
  });
  if (summary.stop_reason !== "compaction") {
    throw new Error(`No summary: ${summary.stop_reason}`);
  }

  // 3. Put the block in front of the kept turn and ask the next question.
  history = [
    { role: "assistant", content: summary.content },
    ...history.slice(2),
    { role: "user", content: "Which day should the release go out?" }
  ];
  const third = await client.beta.messages.create({
    model,
    max_tokens: 8192,
    system: systemPrompt,
    betas,
    thinking,
    messages: history
  });

  // 4. A 200 with no dropped blocks means the kept thinking held.
  console.log(`Dropped thinking blocks: ${third.input_transformations?.length ?? 0}`);
  ```

  ```csharp C#
  using Anthropic;
  using Anthropic.Models.Beta;
  using Anthropic.Models.Beta.Messages;
  using Model = Anthropic.Models.Messages.Model;

  AnthropicClient client = new();

  // Claude Fable 5.1 is the first model that checks sent-back thinking against the conversation.
  const Model ModelId = Model.ClaudeFable5_1;
  AnthropicBeta[] betas = [AnthropicBeta.Compact2026_09_04, AnthropicBeta.ThinkingBindingControls2026_08_01];
  const string SystemPrompt = "You help plan a recipe app's release. Keep answers short.";
  // With "error", a thinking block that fails the prefix check makes the request fail with a 400.
  BetaThinkingConfigAdaptive thinking = new()
  {
      BlockBinding = new() { PrefixMismatchBehavior = BetaThinkingPrefixMismatchBehavior.Error },
  };

  // 1. Have a short conversation with thinking on.
  List<BetaMessageParam> history =
  [
      new BetaUserMessageParam { Content = "What are the main entities in the app's data model?" },
  ];
  var first = await client.Beta.Messages.Create(new MessageCreateParams
  {
      Model = ModelId,
      MaxTokens = 8192,
      System = SystemPrompt,
      Betas = [.. betas],
      Thinking = thinking,
      Messages = history,
  });
  history.AddRange(
  [
      new BetaAssistantMessageParam
      {
          Content = first.Content.Select(block => new BetaContentBlockParam(block.Json)).ToList(),
      },
      new BetaUserMessageParam
      {
          Content = "Testing starts on Tuesday, March 3, 2026, takes 10 weekdays, and pauses on March 9 and March 16. On which date does it end?",
      },
  ]);
  var second = await client.Beta.Messages.Create(new MessageCreateParams
  {
      Model = ModelId,
      MaxTokens = 8192,
      System = SystemPrompt,
      Betas = [.. betas],
      Thinking = thinking,
      Messages = history,
  });
  history.Add(new BetaAssistantMessageParam
  {
      Content = second.Content.Select(block => new BetaContentBlockParam(block.Json)).ToList(),
  });
  var thinkingBlocks = second.Content.Count(block => block.TryPickThinking(out _));
  Console.WriteLine($"Thinking blocks in the kept turn: {thinkingBlocks}");

  // 2. Summarize the first turn. The second turn stays out of the request.
  var summary = await client.Beta.Messages.Create(new MessageCreateParams
  {
      Model = ModelId,
      MaxTokens = 16000,
      System = SystemPrompt,
      Betas = [.. betas],
      Thinking = thinking,
      Messages = history[..2],
      Compaction = new BetaCompactionConfig(), // type defaults to "summarize"
  });
  if (summary.StopReason != BetaStopReason.Compaction)
  {
      throw new InvalidOperationException($"No summary: {summary.StopReason?.Raw()}");
  }

  // 3. Put the block in front of the kept turn and ask the next question.
  history =
  [
      new BetaAssistantMessageParam
      {
          Content = summary.Content.Select(block => new BetaContentBlockParam(block.Json)).ToList(),
      },
      .. history[2..],
      new BetaUserMessageParam { Content = "Which day should the release go out?" },
  ];
  var third = await client.Beta.Messages.Create(new MessageCreateParams
  {
      Model = ModelId,
      MaxTokens = 8192,
      System = SystemPrompt,
      Betas = [.. betas],
      Thinking = thinking,
      Messages = history,
  });

  // 4. A 200 with no dropped blocks means the kept thinking held.
  Console.WriteLine($"Dropped thinking blocks: {third.InputTransformations?.Count ?? 0}");
  ```

  ```go Go
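  // Place this code inside func main(). It imports "context", "fmt", "log", "slices",
  // and "github.com/anthropics/anthropic-sdk-go/v2".
  ctx := context.Background()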
  client := anthropic.NewClient()

  // Claude Fable 5.1 is the first model that checks sent-back thinking against the conversation.
  const model = anthropic.ModelClaudeFable5_1
  betas := []anthropic.AnthropicBeta{
  	anthropic.AnthropicBetaCompact2026_09_04,
  	anthropic.AnthropicBetaThinkingBindingControls2026_08_01,
  }
  system := []anthropic.BetaTextBlockParam{{Text: "You help plan a recipe app's release. Keep answers short."}}
  // With "error", a thinking block that fails the prefix check makes the request fail with a 400.
  thinking := anthropic.BetaThinkingConfigParamUnion{
  	OfAdaptive: &anthropic.BetaThinkingConfigAdaptiveParam{
  		BlockBinding: anthropic.BetaThinkingBlockBindingParam{
  			PrefixMismatchBehavior: anthropic.BetaThinkingPrefixMismatchBehaviorError,
  		},
  	},
  }

  // 1. Have a short conversation with thinking on.
  history := []anthropic.BetaMessageParam{
  	anthropic.NewBetaUserMessage(anthropic.NewBetaTextBlock("What are the main entities in the app's data model?")),
  }
  first, err := client.Beta.Messages.New(ctx, anthropic.BetaMessageNewParams{
  	Model:     model,
  	MaxTokens: 8192,
  	System:    system,
  	Betas:     betas,
  	Thinking:  thinking,
  	Messages:  history,
  })
  if err != nil {
  	log.Fatal(err)
  }
  history = append(history,
  	first.ToParam(),
  	anthropic.NewBetaUserMessage(anthropic.NewBetaTextBlock("Testing starts on Tuesday, March 3, 2026, takes 10 weekdays, and pauses on March 9 and March 16. On which date does it end?")),
  )
  second, err := client.Beta.Messages.New(ctx, anthropic.BetaMessageNewParams{
  	Model:     model,
  	MaxTokens: 8192,
  	System:    system,
  	Betas:     betas,
  	Thinking:  thinking,
  	Messages:  history,
  })
  if err != nil {
  	log.Fatal(err)
  }
  history = append(history, second.ToParam())
  thinkingBlocks := 0
  for _, block := range second.Content {
  	if _, ok := block.AsAny().(anthropic.BetaThinkingBlock); ok {
  		thinkingBlocks++
  	}
  }
  fmt.Printf("Thinking blocks in the kept turn: %d\n", thinkingBlocks)

  // 2. Summarize the first turn. The second turn stays out of the request.
  summary, err := client.Beta.Messages.New(ctx, anthropic.BetaMessageNewParams{
  	Model:     model,
  	MaxTokens: 16000,
  	System:    system,
  	Betas:     betas,
  	Thinking:  thinking,
  	Messages:  history[:2],
  	Compaction: anthropic.BetaCompactionConfigUnionParam{
  		OfSummarize: &anthropic.BetaSummarizeCompactionParam{},
  	},
  })
  if err != nil {
  	log.Fatal(err)
  }
  if summary.StopReason != anthropic.BetaStopReasonCompaction {
  	log.Fatalf("No summary: %s", summary.StopReason)
  }

  // 3. Put the block in front of the kept turn and ask the next question.
  history = slices.Concat(
  	[]anthropic.BetaMessageParam{summary.ToParam()},
  	history[2:],
  	[]anthropic.BetaMessageParam{anthropic.NewBetaUserMessage(anthropic.NewBetaTextBlock("Which day should the release go out?"))},
  )
  third, err := client.Beta.Messages.New(ctx, anthropic.BetaMessageNewParams{
  	Model:     model,
  	MaxTokens: 8192,
  	System:    system,
  	Betas:     betas,
  	Thinking:  thinking,
  	Messages:  history,
  })
  if err != nil {
  	log.Fatal(err)
  }

  // 4. A 200 with no dropped blocks means the kept thinking held.
  fmt.Printf("Dropped thinking blocks: %d\n", len(third.InputTransformations))
  ```

  ```java Java
  import com.anthropic.client.okhttp.AnthropicOkHttpClient;
  import com.anthropic.models.beta.AnthropicBeta;
  import com.anthropic.models.beta.messages.BetaCompactionConfig;
  import com.anthropic.models.beta.messages.BetaContentBlock;
  import com.anthropic.models.beta.messages.BetaMessageParam;
  import com.anthropic.models.beta.messages.BetaStopReason;
  import com.anthropic.models.beta.messages.BetaThinkingBlockBinding;
  import com.anthropic.models.beta.messages.BetaThinkingConfigAdaptive;
  import com.anthropic.models.beta.messages.BetaThinkingPrefixMismatchBehavior;
  import com.anthropic.models.beta.messages.MessageCreateParams;
  import com.anthropic.models.messages.Model;

  // Claude Fable 5.1 is the first model that checks sent-back thinking against the conversation.
  static final Model MODEL = Model.CLAUDE_FABLE_5_1;
  static final List<AnthropicBeta> BETAS = List.of(
      AnthropicBeta.COMPACT_2026_09_04,
      AnthropicBeta.THINKING_BINDING_CONTROLS_2026_08_01
  );
  static final String SYSTEM = "You help plan a recipe app's release. Keep answers short.";
  // With "error", a thinking block that fails the prefix check makes the request fail with a 400.
  static final BetaThinkingConfigAdaptive THINKING = BetaThinkingConfigAdaptive.builder()
      .blockBinding(BetaThinkingBlockBinding.builder()
          .prefixMismatchBehavior(BetaThinkingPrefixMismatchBehavior.ERROR)
          .build())
      .build();

  void main() {
      var client = AnthropicOkHttpClient.fromEnv();

      // 1. Have a short conversation with thinking on.
      var history = new ArrayList<BetaMessageParam>();
      history.add(BetaMessageParam.ofUser("What are the main entities in the app's data model?"));
      var firstParams = MessageCreateParams.builder()
          .model(MODEL)
          .maxTokens(8192)
          .system(SYSTEM)
          .betas(BETAS)
          .thinking(THINKING)
          .messages(history)
          .build();
      var first = client.beta().messages().create(firstParams);
      history.add(first.toParam());
      history.add(BetaMessageParam.ofUser(
          "Testing starts on Tuesday, March 3, 2026, takes 10 weekdays, and pauses on March 9 and March 16. On which date does it end?"));
      var secondParams = MessageCreateParams.builder()
          .model(MODEL)
          .maxTokens(8192)
          .system(SYSTEM)
          .betas(BETAS)
          .thinking(THINKING)
          .messages(history)
          .build();
      var second = client.beta().messages().create(secondParams);
      history.add(second.toParam());
      long thinkingBlocks = second.content().stream().filter(BetaContentBlock::isThinking).count();
      IO.println("Thinking blocks in the kept turn: " + thinkingBlocks);

      // 2. Summarize the first turn. The second turn stays out of the request.
      var firstTurn = history.subList(0, 2);
      var summaryParams = MessageCreateParams.builder()
          .model(MODEL)
          .maxTokens(16000)
          .system(SYSTEM)
          .betas(BETAS)
          .thinking(THINKING)
          .messages(firstTurn)
          .compaction(BetaCompactionConfig.builder().build()) // type defaults to "summarize"
          .build();
      var summary = client.beta().messages().create(summaryParams);
      if (!summary.stopReason().map(BetaStopReason.COMPACTION::equals).orElse(false)) {
          throw new IllegalStateException("No summary: " + summary.stopReason().orElseThrow());
      }

      // 3. Put the block in front of the kept turn and ask the next question.
      firstTurn.clear(); // firstTurn is a view of history, so this removes the summarized messages from it.
      history.addFirst(summary.toParam());
      history.add(BetaMessageParam.ofUser("Which day should the release go out?"));
      var thirdParams = MessageCreateParams.builder()
          .model(MODEL)
          .maxTokens(8192)
          .system(SYSTEM)
          .betas(BETAS)
          .thinking(THINKING)
          .messages(history)
          .build();
      var third = client.beta().messages().create(thirdParams);

      // 4. A 200 with no dropped blocks means the kept thinking held.
      IO.println("Dropped thinking blocks: " + third.inputTransformations().map(List::size).orElse(0));
  }
  ```

  ```php PHP
  <?php

  require_once __DIR__ . '/vendor/autoload.php';

  use Anthropic\Beta\AnthropicBeta;
  use Anthropic\Beta\Messages\BetaCompactionConfig;
  use Anthropic\Beta\Messages\BetaMessageParam;
  use Anthropic\Beta\Messages\BetaMessageParam\Role;
  use Anthropic\Beta\Messages\BetaStopReason;
  use Anthropic\Beta\Messages\BetaThinkingBlock;
  use Anthropic\Beta\Messages\BetaThinkingBlockBinding;
  use Anthropic\Beta\Messages\BetaThinkingConfigAdaptive;
  use Anthropic\Beta\Messages\BetaThinkingPrefixMismatchBehavior;
  use Anthropic\Client;
  use Anthropic\Messages\Model;

  $client = new Client();

  // Claude Fable 5.1 is the first model that checks sent-back thinking against the conversation.
  const MODEL = Model::CLAUDE_FABLE_5_1;
  const BETAS = [AnthropicBeta::COMPACT_2026_09_04, AnthropicBeta::THINKING_BINDING_CONTROLS_2026_08_01];
  const SYSTEM = "You help plan a recipe app's release. Keep answers short.";
  // With "error", a thinking block that fails the prefix check makes the request fail with a 400.
  $thinking = BetaThinkingConfigAdaptive::with(
      blockBinding: BetaThinkingBlockBinding::with(
          prefixMismatchBehavior: BetaThinkingPrefixMismatchBehavior::ERROR,
      ),
  );

  // 1. Have a short conversation with thinking on.
  $history = [
      BetaMessageParam::with(role: Role::USER, content: "What are the main entities in the app's data model?"),
  ];
  $first = $client->beta->messages->create(
      model: MODEL,
      maxTokens: 8192,
      system: SYSTEM,
      betas: BETAS,
      thinking: $thinking,
      messages: $history,
  );
  $history[] = BetaMessageParam::with(role: Role::ASSISTANT, content: $first->content);
  $history[] = BetaMessageParam::with(
      role: Role::USER,
      content: 'Testing starts on Tuesday, March 3, 2026, takes 10 weekdays, and pauses on March 9 and March 16. On which date does it end?',
  );
  $second = $client->beta->messages->create(
      model: MODEL,
      maxTokens: 8192,
      system: SYSTEM,
      betas: BETAS,
      thinking: $thinking,
      messages: $history,
  );
  $history[] = BetaMessageParam::with(role: Role::ASSISTANT, content: $second->content);
  $thinkingBlocks = count(array_filter($second->content, fn ($block) => $block instanceof BetaThinkingBlock));
  printf("Thinking blocks in the kept turn: %d\n", $thinkingBlocks);

  // 2. Summarize the first turn. The second turn stays out of the request.
  $summary = $client->beta->messages->create(
      model: MODEL,
      maxTokens: 16000,
      system: SYSTEM,
      betas: BETAS,
      thinking: $thinking,
      messages: array_slice($history, 0, 2),
      compaction: new BetaCompactionConfig(), // type defaults to 'summarize'
  );
  if ($summary->stopReason !== BetaStopReason::COMPACTION->value) {
      throw new \RuntimeException("No summary: {$summary->stopReason}");
  }

  // 3. Put the block in front of the kept turn and ask the next question.
  $history = [
      BetaMessageParam::with(role: Role::ASSISTANT, content: $summary->content),
      ...array_slice($history, 2),
      BetaMessageParam::with(role: Role::USER, content: 'Which day should the release go out?'),
  ];
  $third = $client->beta->messages->create(
      model: MODEL,
      maxTokens: 8192,
      system: SYSTEM,
      betas: BETAS,
      thinking: $thinking,
      messages: $history,
  );

  // 4. A 200 with no dropped blocks means the kept thinking held.
  printf("Dropped thinking blocks: %d\n", count($third->inputTransformations ?? []));
  ```

  ```ruby Ruby
  require "anthropic"

  client = Anthropic::Client.new

  # Claude Fable 5.1 is the first model that checks sent-back thinking against the conversation.
  MODEL = Anthropic::Model::CLAUDE_FABLE_5_1
  BETAS = [
    Anthropic::AnthropicBeta::COMPACT_2026_09_04,
    Anthropic::AnthropicBeta::THINKING_BINDING_CONTROLS_2026_08_01
  ]
  SYSTEM = "You help plan a recipe app's release. Keep answers short."
  # With "error", a thinking block that fails the prefix check makes the request fail with a 400.
  THINKING = Anthropic::Beta::BetaThinkingConfigAdaptive.new(
    block_binding: Anthropic::Beta::BetaThinkingBlockBinding.new(
      prefix_mismatch_behavior: Anthropic::Beta::BetaThinkingPrefixMismatchBehavior::ERROR
    )
  )

  # 1. Have a short conversation with thinking on.
  history = [{ role: "user", content: "What are the main entities in the app's data model?" }]
  first = client.beta.messages.create(
    model: MODEL,
    max_tokens: 8192,
    system_: SYSTEM,
    betas: BETAS,
    thinking: THINKING,
    messages: history
  )
  history += [
    { role: "assistant", content: first.content },
    {
      role: "user",
      content: "Testing starts on Tuesday, March 3, 2026, takes 10 weekdays, and pauses on March 9 and March 16. On which date does it end?"
    }
  ]
  second = client.beta.messages.create(
    model: MODEL,
    max_tokens: 8192,
    system_: SYSTEM,
    betas: BETAS,
    thinking: THINKING,
    messages: history
  )
  history << { role: "assistant", content: second.content }
  thinking_blocks = second.content.count { it.is_a?(Anthropic::Beta::BetaThinkingBlock) }
  puts "Thinking blocks in the kept turn: #{thinking_blocks}"

  # 2. Summarize the first turn. The second turn stays out of the request.
  summary = client.beta.messages.create(
    model: MODEL,
    max_tokens: 16000,
    system_: SYSTEM,
    betas: BETAS,
    thinking: THINKING,
    messages: history.first(2),
    compaction: { type: "summarize" }
  )
  abort "No summary: #{summary.stop_reason}" unless summary.stop_reason == :compaction

  # 3. Put the block in front of the kept turn and ask the next question.
  history = [
    { role: "assistant", content: summary.content }, # replaces the two summarized messages
    *history.drop(2), # the kept turn, unchanged
    { role: "user", content: "Which day should the release go out?" }
  ]
  third = client.beta.messages.create(
    model: MODEL,
    max_tokens: 8192,
    system_: SYSTEM,
    betas: BETAS,
    thinking: THINKING,
    messages: history
  )

  # 4. A 200 with no dropped blocks means the kept thinking held.
  puts "Dropped thinking blocks: #{(third.input_transformations || []).length}"
  ```

  ```rust Rust
  use anthropic::{
      Client,
      types::{
          beta::{
              AnthropicBeta,
              messages::{
                  BetaCompactionConfig, BetaContentBlock, BetaMessageParam, BetaStopReason,
                  BetaThinkingBlockBinding, BetaThinkingConfigAdaptive,
                  BetaThinkingPrefixMismatchBehavior, MessageCreateParams,
              },
          },
          messages::Model,
      },
  };
  use anyhow::{Context, ensure};

  #[tokio::main]
  async fn main() -> anyhow::Result<()> {
      let client = Client::from_env()?;

      // With Error, a thinking block that fails the prefix check makes the request fail with a 400.
      let binding = BetaThinkingBlockBinding::new()
          .prefix_mismatch_behavior(BetaThinkingPrefixMismatchBehavior::Error);
      // Claude Fable 5.1 is the first model that checks sent-back thinking against the conversation.
      let mut params = MessageCreateParams::builder()
          .model(Model::ClaudeFable5_1)
          .max_tokens(8192)
          .messages([])
          .system("You help plan a recipe app's release. Keep answers short.")
          .add_beta(AnthropicBeta::Compact2026_09_04)
          .add_beta(AnthropicBeta::ThinkingBindingControls2026_08_01)
          .thinking(BetaThinkingConfigAdaptive::new().block_binding(binding))
          .build();

      // 1. Have a short conversation with thinking on.
      let question = BetaMessageParam::user("What are the main entities in the app's data model?");
      params = params.add_message(question);
      let first = client.beta().messages().create(&params).await?;
      let question = BetaMessageParam::user(
          "Testing starts on Tuesday, March 3, 2026, takes 10 weekdays, and pauses on March 9 and \
           March 16. On which date does it end?",
      );
      params = params.add_message(first).add_message(question);
      let second = client.beta().messages().create(&params).await?;
      let thinking_blocks = second
          .content
          .iter()
          .filter(|block| matches!(block, BetaContentBlock::Thinking(_)))
          .count();
      println!("Thinking blocks in the kept turn: {thinking_blocks}");
      params = params.add_message(second);

      // 2. Summarize the first turn. The second turn stays out of the request.
      let summary_params = params
          .clone()
          .max_tokens(16_000)
          .messages(params.messages[..2].to_vec())
          .compaction(BetaCompactionConfig::summarize());
      let summary = client.beta().messages().create(summary_params).await?;
      let reason = summary.stop_reason.as_ref().context("No stop reason")?;
      ensure!(
          *reason == BetaStopReason::Compaction,
          "No summary: {reason}"
      );

      // 3. Put the block in front of the kept turn and ask the next question.
      // The summary replaces the two summarized messages; the kept turn stays unchanged.
      params.messages.splice(..2, [summary.into()]);
      let question = BetaMessageParam::user("Which day should the release go out?");
      params = params.add_message(question);
      let third = client.beta().messages().create(params).await?;

      // 4. A 200 with no dropped blocks means the kept thinking held.
      let dropped = third.input_transformations.unwrap_or_default();
      println!("Dropped thinking blocks: {}", dropped.len());
      Ok(())
  }
  ```
</CodeGroup>

```text Output wrap
Thinking blocks in the kept turn: 1
Dropped thinking blocks: 0
```
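
The swap in step 3 is plain list handling, so you can test it without calling the API. The following is a minimal sketch, assuming messages and content blocks are Ruby hashes. The helpers `apply_compaction` and `thinking_block_count` are hypothetical, and the blocks are placeholders rather than real response content.

```ruby
# Hypothetical helper: replace the summarized messages with the compaction
# response's content and keep the later messages unchanged.
def apply_compaction(history, summarized_count, summary_content)
  [{ role: "assistant", content: summary_content }, *history.drop(summarized_count)]
end

# Hypothetical helper: count thinking blocks, skipping plain-string content.
def thinking_block_count(messages)
  messages.sum do |message|
    content = message[:content]
    content.is_a?(Array) ? content.count { |block| block[:type] == "thinking" } : 0
  end
end

# Assumption: placeholder blocks stand in for real response content.
history = [
  { role: "user", content: "First question" },
  { role: "assistant", content: [{ type: "thinking" }, { type: "text" }] },
  { role: "user", content: "Second question" },
  { role: "assistant", content: [{ type: "thinking" }, { type: "text" }] }
]
compacted = apply_compaction(history, 2, [{ type: "compaction" }])

puts compacted.map { |message| message[:role] }.join(", ") # assistant, user, assistant
puts thinking_block_count(compacted) # 1
```

The count matters for the check: if the kept turn has no thinking blocks, zero dropped blocks tells you nothing about whether kept thinking stays valid.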

In production, you can set `prefix_mismatch_behavior` (java, php: `prefixMismatchBehavior`; csharp, go: `PrefixMismatchBehavior`) to `"drop_block"`. When a condition doesn’t hold, the API then drops the thinking block that fails the prefix check and the request succeeds instead of returning a 400. The response lists each dropped block in `input_transformations` (java, php: `inputTransformations`; csharp, go: `InputTransformations`) with `reason: "prefix_binding_mismatch"`. An entry whose `path` falls in a kept turn means a condition didn’t hold for that turn’s thinking. For how to alert on those entries, see [Watch production, and find reasoning lost with no error](https://platform.claude.com/docs/en/build-with-claude/preserved-thinking/fix-bound-to-a-different-conversation#monitor).
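
One way to find the drops that affect kept turns is to filter the entries by `reason` and by message index. This is a minimal sketch, assuming entries are hashes and that `path` has the form `messages.<index>.content.<index>`. That format, the helper `drops_in_kept_turns`, and the sample entries are assumptions for illustration, so compare them with a real response first.

```ruby
# Hypothetical helper: return prefix-mismatch entries whose message index
# falls inside kept_range.
def drops_in_kept_turns(transformations, kept_range)
  (transformations || []).select do |entry|
    next false unless entry[:reason] == "prefix_binding_mismatch"

    # Assumption: path looks like "messages.<index>.content.<index>".
    match = entry[:path].to_s.match(/\Amessages\.(\d+)(?:\.|\z)/)
    raise ArgumentError, "Unexpected path: #{entry[:path].inspect}" unless match

    kept_range.cover?(match[1].to_i)
  end
end

# Assumption: made-up sample entries, not output from a real response.
entries = [
  { reason: "prefix_binding_mismatch", path: "messages.2.content.0" },
  { reason: "prefix_binding_mismatch", path: "messages.4.content.0" }
]

# In step 3, message 0 holds the summary and messages 1 and 2 are the kept turn.
lost = drops_in_kept_turns(entries, 1..2)
puts lost.map { |entry| entry[:path] }.join(", ") # messages.2.content.0
```

The helper raises on a path it can’t parse, so a wrong guess about the format shows up as an error rather than as an empty result.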

On Claude Sonnet 5.5 and Claude Haiku 5.5, `block_binding` (java, php: `blockBinding`; csharp, go: `BlockBinding`) works only with `thinking: {"type": "adaptive"}`. With any other thinking setting on those models, you can’t rely on `"drop_block"`, so either make sure every condition holds or remove the `thinking` and `redacted_thinking` blocks from the kept turns.
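
Removing those blocks could look like the following minimal sketch, which assumes messages and content blocks are Ruby hashes with a `:type` key. The helper `strip_thinking` is hypothetical, and the sample blocks are placeholders.

```ruby
THINKING_TYPES = %w[thinking redacted_thinking].freeze

# Hypothetical helper: return copies of the messages without thinking or
# redacted_thinking blocks. The input messages aren't modified.
def strip_thinking(messages)
  messages.map do |message|
    content = message[:content]
    next message unless message[:role] == "assistant" && content.is_a?(Array)

    kept_blocks = content.reject { |block| THINKING_TYPES.include?(block[:type].to_s) }
    message.merge(content: kept_blocks)
  end
end

# Assumption: placeholder blocks stand in for real response content.
kept_turns = [
  { role: "user", content: "On which date does testing end?" },
  {
    role: "assistant",
    content: [{ type: "thinking" }, { type: "redacted_thinking" }, { type: "text" }]
  }
]
stripped = strip_thinking(kept_turns)

puts stripped.last[:content].map { |block| block[:type] }.join(", ") # text
```

With those blocks gone, the kept turns have no thinking for the prefix check to reject, but the model no longer sees that reasoning. An assistant message that held only thinking ends up with empty content, which this sketch leaves for you to handle.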

## Availability

Compaction and preserved thinking are in beta on select models.

### API support

#### Claude API, [Claude Models on Google Cloud (Google managed)](https://platform.claude.com/docs/en/build-with-claude/claude-models-on-google-cloud/google-managed), [Microsoft Foundry (hosted on Anthropic)](https://platform.claude.com/docs/en/build-with-claude/claude-in-microsoft-foundry)

| API | Status | Models |
| ----- | ----- | ----- |
| [Messages API](https://platform.claude.com/docs/en/build-with-claude/working-with-messages) | Beta | [Claude Fable 5.2](https://platform.claude.com/docs/en/models/fable-5-2/overview), [Claude Mythos 5.2](https://platform.claude.com/docs/en/models/mythos-5-2/overview), [Claude Fable 5.1](https://platform.claude.com/docs/en/models/fable-5-1/overview), [Claude Mythos 5.1](https://platform.claude.com/docs/en/models/mythos-5-1/overview), [Claude Opus 5.6](https://platform.claude.com/docs/en/models/opus-5-6/overview), [Claude Opus 5.5](https://platform.claude.com/docs/en/models/opus-5-5/overview), [Claude Sonnet 5.6](https://platform.claude.com/docs/en/models/sonnet-5-6/overview), [Claude Sonnet 5.5](https://platform.claude.com/docs/en/models/sonnet-5-5/overview), [Claude Haiku 5.5](https://platform.claude.com/docs/en/models/haiku-5-5/overview) |

#### [Amazon Bedrock](https://platform.claude.com/docs/en/build-with-claude/claude-in-amazon-bedrock)

| API | Status | Models |
| ----- | ----- | ----- |
| [Messages API](https://platform.claude.com/docs/en/build-with-claude/working-with-messages) | Beta | Claude Fable 5.1, Claude Opus 5.5, Claude Sonnet 5.5, Claude Haiku 5.5 |

#### [Claude Platform on AWS](https://platform.claude.com/docs/en/build-with-claude/claude-platform-on-aws)

| API | Status | Models |
| ----- | ----- | ----- |
| [Messages API](https://platform.claude.com/docs/en/build-with-claude/working-with-messages) | Beta | Claude Fable 5.2, Claude Fable 5.1, Claude Opus 5.6, Claude Opus 5.5, Claude Sonnet 5.6, Claude Sonnet 5.5, Claude Haiku 5.5 |

#### [Microsoft Foundry (hosted on Azure)](https://platform.claude.com/docs/en/build-with-claude/claude-in-microsoft-foundry)

| API | Status | Models |
| ----- | ----- | ----- |
| [Messages API](https://platform.claude.com/docs/en/build-with-claude/working-with-messages) | Beta | Claude Opus 5.5, Claude Sonnet 5.6, Claude Sonnet 5.5, Claude Haiku 5.5 |

### Required beta headers

Beta headers give you access to experimental features and new model capabilities before they become part of the standard API. For details, see the [Beta headers overview](https://platform.claude.com/docs/en/api/beta-headers). This feature requires the following header:

* `compact-2026-09-04`
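
The SDK examples pass betas through a request option. If you call the Claude API over plain HTTP, beta names go in the `anthropic-beta` header as a comma-separated list. This minimal sketch builds the request headers without sending anything. The endpoint URL and version value are for the Claude API, and the second beta name is the one the `prefix_mismatch_behavior` setting needs, which the examples send alongside `block_binding`.

```ruby
require "net/http"

betas = [
  "compact-2026-09-04",
  # Needed for the prefix_mismatch_behavior setting.
  "thinking-binding-controls-2026-08-01"
]

# Claude API endpoint and version; other platforms may differ.
request = Net::HTTP::Post.new(URI("https://api.anthropic.com/v1/messages"))
request["content-type"] = "application/json"
request["anthropic-version"] = "2026-10-21"
request["x-api-key"] = ENV.fetch("ANTHROPIC_API_KEY", "")
request["anthropic-beta"] = betas.join(",")

puts request["anthropic-beta"] # compact-2026-09-04,thinking-binding-controls-2026-08-01
```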