---
title: Compaction at a token threshold
url: https://platform.claude.com/docs/en/build-with-claude/compaction-threshold
description: Have the API summarize older context automatically, inside an ordinary request, when the conversation reaches a token threshold you set.
featureMetadata:
  status: beta
  betaHeader: compact-2026-01-12
  zdr:
    eligibility: eligible
    note: Restrictions apply to [Covered Models](https://platform.claude.com/docs/en/manage-claude/api-and-data-retention#model-specific-data-retention-requirements). Server-side compaction results are returned and round-tripped statelessly through the API response.
  supportedModels:
    - claude-fable-5-2
    - claude-mythos-5-2
    - claude-fable-5-1
    - claude-mythos-5-1
    - claude-fable-5
    - claude-mythos-5
    - claude-mythos-preview
    - claude-opus-5-6
    - claude-opus-5-5
    - claude-opus-5
    - claude-sonnet-5-6
    - claude-sonnet-5-5
    - claude-sonnet-5
    - claude-haiku-5-5
    - claude-haiku-4-5-20251001
    - claude-opus-4-8
    - claude-opus-4-7
    - claude-opus-4-6
    - claude-sonnet-4-6
  supportedPlatforms:
    Claude API: beta
    Amazon Bedrock: beta
    Amazon Bedrock (bedrock-runtime): beta
    Claude Platform on AWS: beta
    Claude Models on Google Cloud (Anthropic managed): beta
    Claude Models on Google Cloud (Google managed): beta
    Microsoft Foundry: beta
---

**API support**: Usage differs by product.

* **Messages API**: Opt in with a `compact_20260112` edit; compaction starts at 150,000 input tokens by default.
* **Managed Agents**: Always on. It compacts the session’s conversation history to fit the context window.

Threshold compaction is the automatic form of compaction: you set a token threshold on your ordinary requests, and once the input reaches it, the API summarizes older context partway through the request. The alternative is on-demand compaction, where you decide when the summary is written (see [Compaction on demand](https://platform.claude.com/docs/en/build-with-claude/compaction-on-demand)). Both are supported. To choose between them, see [Choose how to compact](https://platform.claude.com/docs/en/build-with-claude/compaction#choose-how-to-compact).

Compaction extends the effective context length for long-running conversations and tasks by summarizing older context before the conversation reaches the context window limit. It also keeps the active context small. Response quality degrades as a conversation grows, so compaction replaces older content with a concise summary.

<Tip>
  For a deeper look at why long contexts degrade and how compaction helps, see [Effective context engineering](https://www.anthropic.com/engineering/effective-context-engineering-for-ai-agents).
</Tip>

Threshold compaction is ideal for:

* Multi-turn chat conversations that users keep open for a long time
* Task-oriented prompts whose follow-up work (often tool use) might exceed the context window

## How compaction works

With compaction enabled, Claude automatically summarizes your conversation once it reaches the configured token threshold. The API:

1. Detects when input tokens reach your specified trigger threshold.
2. Generates a summary of the current conversation.
3. Creates a `compaction` block containing the summary.
4. Continues the response with the compacted context.

Before you send the next request, append the response, including its `compaction` block, to your messages. The API automatically drops all content blocks before the `compaction` block and continues the conversation from the summary.

<Frame>
  ![Compaction flow: when input tokens reach the trigger, Claude writes a summary into a compaction block and continues](https://platform.claude.com/docs/images/compaction-flow.svg)

  * Server steps
    * Input tokens exceed trigger threshold
    * Conversation is summarized
    * Compaction block created with summary
    * Response continues with compacted context
  * Client steps
    * Append response to messages
  * Next request
    * Messages before the compaction block are dropped
</Frame>
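
You don't need to drop old blocks yourself, but a local model of the rule can help you reason about what Claude sees. This minimal sketch works on plain dictionaries. The helper `effective_messages` is hypothetical. It assumes that the most recent `compaction` block is the one that counts and that the summary is stored in the block's `content` field.

```python
def effective_messages(messages: list[dict]) -> list[dict]:
    """Hypothetical helper: approximate the context left after compaction."""
    # Assumption: the most recent compaction block wins, so scan backward.
    for i in range(len(messages) - 1, -1, -1):
        content = messages[i]["content"]
        if isinstance(content, str):
            continue  # Plain-string messages contain no blocks.
        for j in range(len(content) - 1, -1, -1):
            if content[j]["type"] == "compaction":
                # Keep the compaction block and everything after it.
                trimmed = {"role": messages[i]["role"], "content": content[j:]}
                return [trimmed] + messages[i + 1 :]
    # No compaction block yet: the whole history stays in context.
    return list(messages)


history = [
    {"role": "user", "content": "Help me build a website"},
    {"role": "assistant", "content": [{"type": "text", "text": "Which stack?"}]},
    {"role": "user", "content": "Plain HTML and CSS"},
    {
        "role": "assistant",
        "content": [
            # Assumption: the summary text lives in the "content" field.
            {"type": "compaction", "content": "User wants a plain HTML/CSS site."},
            {"type": "text", "text": "Here is a starter page."},
        ],
    },
    {"role": "user", "content": "Add a contact form"},
]

print(len(effective_messages(history)))  # 2
```

The first three messages fall away, and the conversation continues from the summary.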

## Basic usage

Enable compaction by adding the `compact_20260112` strategy to `context_management.edits` in your Messages API request.

<CodeGroup>
  ```bash cURL
  curl https://api.anthropic.com/v1/messages \
    -H "x-api-key: $ANTHROPIC_API_KEY" \
    -H "anthropic-version: 2026-10-21" \
    -H "anthropic-beta: compact-2026-01-12" \
    -H "content-type: application/json" \
    -d '{
      "model": "claude-opus-5-6",
      "max_tokens": 16000,
      "messages": [
        {
          "role": "user",
          "content": "Help me build a website"
        }
      ],
      "context_management": {
        "edits": [
          {
            "type": "compact_20260112"
          }
        ]
      }
    }'
  ```

  ```bash CLI
  ant beta:messages create --beta compact-2026-01-12 <<'YAML'
  model: claude-opus-5-6
  max_tokens: 16000
  messages:
    - role: user
      content: Help me build a website
  context_management:
    edits:
      - type: compact_20260112
  YAML
  ```

  ```python Python
  import anthropic

  client = anthropic.Anthropic()

  messages = [{"role": "user", "content": "Help me build a website"}]

  response = client.beta.messages.create(
      betas=["compact-2026-01-12"],
      model="claude-opus-5-6",
      max_tokens=16000,
      messages=messages,
      context_management={"edits": [{"type": "compact_20260112"}]},
  )

  # Append the response (including any compaction block) to continue the conversation
  messages.append({"role": "assistant", "content": response.content})
  ```

  ```typescript TypeScript
  import Anthropic from "@anthropic-ai/sdk";

  const client = new Anthropic();

  const messages: Anthropic.Beta.Messages.BetaMessageParam[] = [
    { role: "user", content: "Help me build a website" }
  ];

  const response = await client.beta.messages.create({
    betas: ["compact-2026-01-12"],
    model: "claude-opus-5-6",
    max_tokens: 16000,
    messages,
    context_management: {
      edits: [
        {
          type: "compact_20260112"
        }
      ]
    }
  });

  // Append the response (including any compaction block) to continue the conversation
  messages.push({
    role: "assistant",
    content: response.content
  });
  ```

  ```csharp C#
  AnthropicClient client = new();

  var messages = new List<BetaMessageParam>
  {
      new BetaUserMessageParam { Content = "Help me build a website" }
  };

  var parameters = new MessageCreateParams
  {
      Betas = ["compact-2026-01-12"],
      Model = Model.ClaudeOpus5_6,
      MaxTokens = 16000,
      Messages = messages,
      ContextManagement = new BetaContextManagementConfig
      {
          Edits = [new BetaCompact20260112Edit()]
      }
  };

  var response = await client.Beta.Messages.Create(parameters);

  // Append the response (including any compaction block) to continue the conversation
  messages.Add(new BetaAssistantMessageParam
  {
      Content = response.Content.Select(block => new BetaContentBlockParam(block.Json)).ToList()
  });

  Console.WriteLine(response);
  ```

  ```go Go
  client := anthropic.NewClient()

  messages := []anthropic.BetaMessageParam{
  	anthropic.NewBetaUserMessage(anthropic.NewBetaTextBlock("Help me build a website")),
  }

  response, err := client.Beta.Messages.New(context.TODO(), anthropic.BetaMessageNewParams{
  	Model:     anthropic.ModelClaudeOpus5_6,
  	MaxTokens: 16000,
  	Messages:  messages,
  	ContextManagement: anthropic.BetaContextManagementConfigParam{
  		Edits: []anthropic.BetaContextManagementConfigEditUnionParam{
  			{OfCompact20260112: &anthropic.BetaCompact20260112EditParam{}},
  		},
  	},
  	Betas: []anthropic.AnthropicBeta{"compact-2026-01-12"},
  })
  if err != nil {
  	log.Fatal(err)
  }

  // Append the response (including any compaction block) to continue the conversation
  messages = append(messages, response.ToParam())

  fmt.Println(response)
  ```

  ```java Java
  import com.anthropic.models.beta.messages.BetaContextManagementConfig;
  import com.anthropic.models.beta.messages.BetaCompact20260112Edit;
  // ...

  void main() {
      AnthropicClient client = AnthropicOkHttpClient.fromEnv();

      MessageCreateParams params = MessageCreateParams.builder()
          .addBeta("compact-2026-01-12")
          .model(Model.CLAUDE_OPUS_5_6)
          .maxTokens(16000L)
          .addUserMessage("Help me build a website")
          .contextManagement(BetaContextManagementConfig.builder()
              .addEdit(BetaCompact20260112Edit.builder().build())
              .build())
          .build();

      BetaMessage response = client.beta().messages().create(params);

      // To continue the conversation, add response.toParam() (including any
      // compaction block) to the next request's messages
      System.out.println(response);
  }
  ```

  ```php PHP
  $client = new Client();

  $messages = [
      ['role' => 'user', 'content' => 'Help me build a website']
  ];

  $response = $client->beta->messages->create(
      maxTokens: 16000,
      messages: $messages,
      model: Model::CLAUDE_OPUS_5_6,
      betas: ['compact-2026-01-12'],
      contextManagement: [
          'edits' => [
              ['type' => 'compact_20260112']
          ]
      ]
  );

  // Append the response (including any compaction block) to continue the conversation
  $messages[] = ['role' => 'assistant', 'content' => $response->content];

  echo json_encode($response, JSON_PRETTY_PRINT), PHP_EOL;
  ```

  ```ruby Ruby
  require "anthropic"

  client = Anthropic::Client.new

  messages = [
    { role: "user", content: "Help me build a website" }
  ]

  response = client.beta.messages.create(
    betas: ["compact-2026-01-12"],
    model: Anthropic::Model::CLAUDE_OPUS_5_6,
    max_tokens: 16000,
    messages: messages,
    context_management: {
      edits: [{ type: "compact_20260112" }]
    }
  )

  # Append the response (including any compaction block) to continue the conversation
  messages << { role: "assistant", content: response.content }

  puts response
  ```

  ```rust Rust
  let client = anthropic::Client::from_env()?;

  let edit = BetaCompact20260112Edit::new();
  let question = BetaMessageParam::user("Help me build a website");
  let params = MessageCreateParams::new(Model::ClaudeOpus5_6, [question], 16_000)
      .add_beta(AnthropicBeta::Compact2026_01_12)
      .context_management(BetaContextManagementConfig::new().add_edit(edit));
  let response = client.beta().messages().create(&params).await?;

  // Append the response (including any compaction block) to continue the conversation
  let params = params.add_message(response);
  ```
</CodeGroup>

The request’s `max_tokens` (Java, PHP: `maxTokens`; C#, Go: `MaxTokens`) also caps the length of the summary. If the limit is too low, the summary can be cut off or missing, and the API doesn’t return an error.
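
Because this failure is silent, you might check the response before you rely on the summary. This is a minimal sketch over a response converted to a dictionary, and `summary_status` is a hypothetical helper. It reads the summary from the compaction block's `content` field and checks only whether a summary is there, not whether it was cut off.

```python
def summary_status(response: dict) -> str:
    """Hypothetical helper: classify the compaction summary in a response."""
    blocks = [b for b in response["content"] if b["type"] == "compaction"]
    if not blocks:
        return "not_compacted"
    # Treat empty or null "content" as a missing summary.
    if not (blocks[-1].get("content") or "").strip():
        return "missing"
    return "present"


response = {
    "content": [{"type": "compaction", "content": None}],
}
print(summary_status(response))  # missing
```

On `missing`, one option is to retry the request with a higher limit instead of appending the response.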

Claude Opus 5.6 writes long summaries, so set `max_tokens` to at least 16,000 on that model. At the `xhigh` or `max` [effort level](https://platform.claude.com/docs/en/build-with-claude/effort), set it to at least 64,000 and [stream the response](https://platform.claude.com/docs/en/build-with-claude/compaction-threshold#streaming).
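
If you build requests for several models, you could apply these minimums in one place. In this sketch, `apply_summary_floor` is a hypothetical helper. It applies the Claude Opus 5.6 minimums, and it leaves other models unchanged.

```python
from typing import Optional


def apply_summary_floor(
    model: str, max_tokens: int, effort: Optional[str] = None
) -> tuple[int, bool]:
    """Hypothetical helper: return (max_tokens, should_stream) for a request."""
    # Apply the Claude Opus 5.6 minimums; leave other models unchanged.
    if model != "claude-opus-5-6":
        return max_tokens, False
    if effort in ("xhigh", "max"):
        # At xhigh or max effort, use at least 64,000 and stream the response.
        return max(max_tokens, 64_000), True
    return max(max_tokens, 16_000), False


print(apply_summary_floor("claude-opus-5-6", 4_096))  # (16000, False)
print(apply_summary_floor("claude-opus-5-6", 4_096, "max"))  # (64000, True)
```

Using `max()` raises a limit that is too low without shrinking one that is already large enough.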

## Parameters

| Parameter | Type | Default | Description |
| ----- | ----- | ----- | ----- |
| `type` | string | Required | Must be `"compact_20260112"`. |
| `trigger` | object | `{"type": "input_tokens", "value": 150000}` | When to trigger compaction. `input_tokens` is the only supported trigger type. `value` must be at least 50,000 tokens. |
| `pause_after_compaction` | boolean | `false` | Whether to pause after generating the compaction summary. |
| `instructions` | string | `null` | Custom summarization prompt. Completely replaces the default prompt when provided. |
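
The parameters can be combined in a single edit. This minimal sketch builds the edit from the fields in the table and rejects a trigger below the minimum before the request is sent. The function `compact_edit` and its argument names are hypothetical.

```python
from typing import Optional

MIN_TRIGGER_TOKENS = 50_000


def compact_edit(
    trigger_tokens: Optional[int] = None,
    pause: bool = False,
    instructions: Optional[str] = None,
) -> dict:
    """Hypothetical helper: build one entry for context_management.edits."""
    edit: dict = {"type": "compact_20260112"}
    if trigger_tokens is not None:
        if trigger_tokens < MIN_TRIGGER_TOKENS:
            raise ValueError("trigger value must be at least 50,000 tokens")
        edit["trigger"] = {"type": "input_tokens", "value": trigger_tokens}
    if pause:
        edit["pause_after_compaction"] = True
    if instructions is not None:
        # Custom instructions replace the default prompt completely.
        edit["instructions"] = instructions
    return edit


context_management = {"edits": [compact_edit(trigger_tokens=100_000, pause=True)]}
```

Fields you don't set are left out, so the API applies its own defaults.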

### Trigger configuration

Use the `trigger` parameter to set when compaction starts. These examples set the default value of 150,000 input tokens explicitly:

<CodeGroup>
  ```bash cURL
  curl https://api.anthropic.com/v1/messages \
    -H "x-api-key: $ANTHROPIC_API_KEY" \
    -H "anthropic-version: 2026-10-21" \
    -H "anthropic-beta: compact-2026-01-12" \
    -H "content-type: application/json" \
    -d '{
      "model": "claude-opus-5-6",
      "max_tokens": 16000,
      "messages": [
        {
          "role": "user",
          "content": "Help me build a website"
        }
      ],
      "context_management": {
        "edits": [
          {
            "type": "compact_20260112",
            "trigger": {
              "type": "input_tokens",
              "value": 150000
            }
          }
        ]
      }
    }'
  ```

  ```bash CLI
  ant beta:messages create --beta compact-2026-01-12 <<'YAML'
  model: claude-opus-5-6
  max_tokens: 16000
  messages:
    - role: user
      content: Help me build a website
  context_management:
    edits:
      - type: compact_20260112
        trigger:
          type: input_tokens
          value: 150000
  YAML
  ```

  ```python Python
  import anthropic

  client = anthropic.Anthropic()
  messages = [{"role": "user", "content": "Help me build a website"}]
  response = client.beta.messages.create(
      betas=["compact-2026-01-12"],
      model="claude-opus-5-6",
      max_tokens=16000,
      messages=messages,
      context_management={
          "edits": [
              {
                  "type": "compact_20260112",
                  "trigger": {"type": "input_tokens", "value": 150000},
              }
          ]
      },
  )
  ```

  ```typescript TypeScript
  import Anthropic from "@anthropic-ai/sdk";

  const client = new Anthropic();
  const messages: Anthropic.Beta.Messages.BetaMessageParam[] = [
    { role: "user", content: "Help me build a website" }
  ];

  const response = await client.beta.messages.create({
    betas: ["compact-2026-01-12"],
    model: "claude-opus-5-6",
    max_tokens: 16000,
    messages,
    context_management: {
      edits: [
        {
          type: "compact_20260112",
          trigger: {
            type: "input_tokens",
            value: 150000
          }
        }
      ]
    }
  });
  ```

  ```csharp C#
  AnthropicClient client = new();
  List<BetaMessageParam> messages = [new BetaUserMessageParam { Content = "Help me build a website" }];

  var parameters = new MessageCreateParams
  {
      Model = Model.ClaudeOpus5_6,
      MaxTokens = 16000,
      Betas = ["compact-2026-01-12"],
      Messages = messages,
      ContextManagement = new BetaContextManagementConfig
      {
          Edits = [new BetaCompact20260112Edit
          {
              Trigger = new BetaInputTokensTrigger(150000)
          }]
      }
  };

  var message = await client.Beta.Messages.Create(parameters);
  Console.WriteLine(message);
  ```

  ```go Go
  client := anthropic.NewClient()
  messages := []anthropic.BetaMessageParam{anthropic.NewBetaUserMessage(anthropic.NewBetaTextBlock("Help me build a website"))}

  response, err := client.Beta.Messages.New(context.TODO(), anthropic.BetaMessageNewParams{
  	Model:     anthropic.ModelClaudeOpus5_6,
  	MaxTokens: 16000,
  	Messages:  messages,
  	ContextManagement: anthropic.BetaContextManagementConfigParam{
  		Edits: []anthropic.BetaContextManagementConfigEditUnionParam{
  			{OfCompact20260112: &anthropic.BetaCompact20260112EditParam{
  				Trigger: anthropic.BetaInputTokensTriggerParam{Value: 150000},
  			}},
  		},
  	},
  	Betas: []anthropic.AnthropicBeta{"compact-2026-01-12"},
  })
  if err != nil {
  	log.Fatal(err)
  }
  fmt.Println(response)
  ```

  ```java Java
  import com.anthropic.models.beta.messages.BetaContextManagementConfig;
  import com.anthropic.models.beta.messages.BetaCompact20260112Edit;
  import com.anthropic.models.beta.messages.BetaInputTokensTrigger;
  // ...

  void main() {
      AnthropicClient client = AnthropicOkHttpClient.fromEnv();

      MessageCreateParams params = MessageCreateParams.builder()
          .model(Model.CLAUDE_OPUS_5_6)
          .maxTokens(16000L)
          .addBeta("compact-2026-01-12")
          .addUserMessage("Help me build a website")
          .contextManagement(BetaContextManagementConfig.builder()
              .addEdit(BetaCompact20260112Edit.builder()
                  .trigger(BetaInputTokensTrigger.builder()
                      .value(150000L)
                      .build())
                  .build())
              .build())
          .build();

      BetaMessage response = client.beta().messages().create(params);
      System.out.println(response);
  }
  ```

  ```php PHP
  $client = new Client();
  $messages = [['role' => 'user', 'content' => 'Help me build a website']];

  $message = $client->beta->messages->create(
      maxTokens: 16000,
      messages: $messages,
      model: Model::CLAUDE_OPUS_5_6,
      betas: ['compact-2026-01-12'],
      contextManagement: [
          'edits' => [
              [
                  'type' => 'compact_20260112',
                  'trigger' => [
                      'type' => 'input_tokens',
                      'value' => 150000
                  ]
              ]
          ]
      ]
  );

  echo $message;
  ```

  ```ruby Ruby
  require "anthropic"

  client = Anthropic::Client.new
  messages = [{ role: "user", content: "Help me build a website" }]

  response = client.beta.messages.create(
    betas: ["compact-2026-01-12"],
    model: Anthropic::Model::CLAUDE_OPUS_5_6,
    max_tokens: 16000,
    messages: messages,
    context_management: {
      edits: [
        {
          type: "compact_20260112",
          trigger: {
            type: "input_tokens",
            value: 150000
          }
        }
      ]
    }
  )
  puts response
  ```

  ```rust Rust
  let client = anthropic::Client::from_env()?;

  let edit = BetaCompact20260112Edit::new().trigger(BetaInputTokensTrigger::new(150_000));
  let question = BetaMessageParam::user("Help me build a website");
  let params = MessageCreateParams::new(Model::ClaudeOpus5_6, [question], 16_000)
      .add_beta(AnthropicBeta::Compact2026_01_12)
      .context_management(BetaContextManagementConfig::new().add_edit(edit));
  let response = client.beta().messages().create(params).await?;
  ```
</CodeGroup>
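
One way to pick a value is to work backward from the context window. This sketch is a heuristic, not an API rule: it leaves room for the output and for a margin of growth between requests. The helper `choose_trigger` is hypothetical, and the context window and margin in the usage line are example values. Only the 50,000-token minimum comes from the API.

```python
MIN_TRIGGER_TOKENS = 50_000


def choose_trigger(context_window: int, max_tokens: int, margin: int) -> dict:
    """Hypothetical helper: derive a trigger that leaves headroom."""
    # Heuristic: reserve space for the output and for one large new turn.
    value = context_window - max_tokens - margin
    if value < MIN_TRIGGER_TOKENS:
        raise ValueError("not enough headroom for the 50,000-token minimum")
    return {"type": "input_tokens", "value": value}


# Example values only: check the context window of the model you use.
trigger = choose_trigger(context_window=200_000, max_tokens=16_000, margin=40_000)
print(trigger["value"])  # 144000
```

A lower value compacts more often and keeps the active context smaller. A higher value keeps more of the original history before it is summarized.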

### Custom summarization instructions

The default summarization prompt varies by model. Each default instructs Claude to write a summary inside `<summary></summary>` tags with the information needed to continue the task in a future context window. For example, this is one of the default prompts:

```text wrap
You have written a partial transcript for the initial task above. Please write a summary of the transcript. The purpose of this summary is to provide continuity so you can continue to make progress towards solving the task in a future context, where the raw history above may not be accessible and will be replaced with this summary. Write down anything that would be helpful, including the state, next steps, learnings etc. You must wrap your summary in a <summary></summary> block.
```

To use your own prompt, set `instructions` (C#, Go: `Instructions`). Your prompt replaces the default prompt completely:

<CodeGroup>
  ```bash cURL
  curl https://api.anthropic.com/v1/messages \
    -H "x-api-key: $ANTHROPIC_API_KEY" \
    -H "anthropic-version: 2026-10-21" \
    -H "anthropic-beta: compact-2026-01-12" \
    -H "content-type: application/json" \
    -d '{
      "model": "claude-opus-5-6",
      "max_tokens": 16000,
      "messages": [
        {
          "role": "user",
          "content": "Help me build a website"
        }
      ],
      "context_management": {
        "edits": [
          {
            "type": "compact_20260112",
            "instructions": "Focus on preserving code snippets, variable names, and technical decisions."
          }
        ]
      }
    }'
  ```

  ```bash CLI
  ant beta:messages create --beta compact-2026-01-12 <<'YAML'
  model: claude-opus-5-6
  max_tokens: 16000
  messages:
    - role: user
      content: Help me build a website
  context_management:
    edits:
      - type: compact_20260112
        instructions: >-
          Focus on preserving code snippets, variable names, and
          technical decisions.
  YAML
  ```

  ```python Python
  import anthropic

  client = anthropic.Anthropic()
  messages = [{"role": "user", "content": "Help me build a website"}]
  response = client.beta.messages.create(
      betas=["compact-2026-01-12"],
      model="claude-opus-5-6",
      max_tokens=16000,
      messages=messages,
      context_management={
          "edits": [
              {
                  "type": "compact_20260112",
                  "instructions": "Focus on preserving code snippets, variable names, and technical decisions.",
              }
          ]
      },
  )
  ```

  ```typescript TypeScript
  import Anthropic from "@anthropic-ai/sdk";

  const client = new Anthropic();
  const messages: Anthropic.Beta.Messages.BetaMessageParam[] = [
    { role: "user", content: "Help me build a website" }
  ];

  const response = await client.beta.messages.create({
    betas: ["compact-2026-01-12"],
    model: "claude-opus-5-6",
    max_tokens: 16000,
    messages,
    context_management: {
      edits: [
        {
          type: "compact_20260112",
          instructions:
            "Focus on preserving code snippets, variable names, and technical decisions."
        }
      ]
    }
  });
  ```

  ```csharp C#
  AnthropicClient client = new();

  var parameters = new MessageCreateParams
  {
      Betas = ["compact-2026-01-12"],
      Model = Model.ClaudeOpus5_6,
      MaxTokens = 16000,
      Messages =
      [
          new BetaUserMessageParam { Content = "Help me build a Python web scraper" },
          new BetaAssistantMessageParam { Content = "I'll help you build a web scraper..." },
          new BetaUserMessageParam { Content = "Add support for JavaScript-rendered pages" }
      ],
      ContextManagement = new BetaContextManagementConfig
      {
          Edits = [new BetaCompact20260112Edit
          {
              Instructions = "Focus on preserving code snippets, variable names, and technical decisions."
          }]
      }
  };

  var message = await client.Beta.Messages.Create(parameters);
  Console.WriteLine(message);
  ```

  ```go Go
  client := anthropic.NewClient()

  response, err := client.Beta.Messages.New(context.TODO(), anthropic.BetaMessageNewParams{
  	Model:     anthropic.ModelClaudeOpus5_6,
  	MaxTokens: 16000,
  	Messages: []anthropic.BetaMessageParam{
  		anthropic.NewBetaUserMessage(anthropic.NewBetaTextBlock("Help me build a Python web scraper")),
  		{OfAssistant: &anthropic.BetaAssistantMessageParam{Content: []anthropic.BetaContentBlockParamUnion{anthropic.NewBetaTextBlock("I'll help you build a web scraper...")}}},
  		anthropic.NewBetaUserMessage(anthropic.NewBetaTextBlock("Add support for JavaScript-rendered pages")),
  	},
  	ContextManagement: anthropic.BetaContextManagementConfigParam{
  		Edits: []anthropic.BetaContextManagementConfigEditUnionParam{
  			{OfCompact20260112: &anthropic.BetaCompact20260112EditParam{
  				Instructions: anthropic.String("Focus on preserving code snippets, variable names, and technical decisions."),
  			}},
  		},
  	},
  	Betas: []anthropic.AnthropicBeta{"compact-2026-01-12"},
  })
  if err != nil {
  	log.Fatal(err)
  }
  fmt.Println(response)
  ```

  ```java Java
  import com.anthropic.models.beta.messages.BetaContextManagementConfig;
  import com.anthropic.models.beta.messages.BetaCompact20260112Edit;
  // ...

  void main() {
      AnthropicClient client = AnthropicOkHttpClient.fromEnv();

      MessageCreateParams params = MessageCreateParams.builder()
          .addBeta("compact-2026-01-12")
          .model(Model.CLAUDE_OPUS_5_6)
          .maxTokens(16000L)
          .addUserMessage("Help me build a Python web scraper")
          .addAssistantMessage("I'll help you build a web scraper...")
          .addUserMessage("Add support for JavaScript-rendered pages")
          .contextManagement(BetaContextManagementConfig.builder()
              .addEdit(BetaCompact20260112Edit.builder()
                  .instructions("Focus on preserving code snippets, variable names, and technical decisions.")
                  .build())
              .build())
          .build();

      BetaMessage response = client.beta().messages().create(params);
      System.out.println(response);
  }
  ```

  ```php PHP
  $client = new Client();

  $response = $client->beta->messages->create(
      maxTokens: 16000,
      messages: [
          ['role' => 'user', 'content' => 'Help me build a Python web scraper'],
          ['role' => 'assistant', 'content' => "I'll help you build a web scraper..."],
          ['role' => 'user', 'content' => 'Add support for JavaScript-rendered pages']
      ],
      model: Model::CLAUDE_OPUS_5_6,
      betas: ['compact-2026-01-12'],
      contextManagement: [
          'edits' => [
              [
                  'type' => 'compact_20260112',
                  'instructions' => 'Focus on preserving code snippets, variable names, and technical decisions.'
              ]
          ]
      ]
  );

  echo json_encode($response, JSON_PRETTY_PRINT), PHP_EOL;
  ```

  ```ruby Ruby
  require "anthropic"

  client = Anthropic::Client.new

  response = client.beta.messages.create(
    betas: ["compact-2026-01-12"],
    model: Anthropic::Model::CLAUDE_OPUS_5_6,
    max_tokens: 16000,
    messages: [
      { role: "user", content: "Help me build a Python web scraper" },
      { role: "assistant", content: "I'll help you build a web scraper..." },
      { role: "user", content: "Add support for JavaScript-rendered pages" }
    ],
    context_management: {
      edits: [
        {
          type: "compact_20260112",
          instructions:
            "Focus on preserving code snippets, variable names, and technical decisions."
        }
      ]
    }
  )

  puts response
  ```

  ```rust Rust
  let client = anthropic::Client::from_env()?;

  let edit = BetaCompact20260112Edit::new().instructions(
      "Focus on preserving code snippets, variable names, and technical decisions.",
  );
  let question = BetaMessageParam::user("Help me build a website");
  let params = MessageCreateParams::new(Model::ClaudeOpus5_6, [question], 16_000)
      .add_beta(AnthropicBeta::Compact2026_01_12)
      .context_management(BetaContextManagementConfig::new().add_edit(edit));
  let response = client.beta().messages().create(params).await?;
  ```
</CodeGroup>

On Claude Opus 5.6 and Claude Sonnet 5.6, the default prompt tells Claude to leave out values that your system prompt or system messages say not to reveal, while keeping the rule that protects each value. It lets the summary include what the user shared. A custom prompt replaces these instructions, so repeat them in your own prompt. A summary can still include confidential values, so don’t show it to end users.
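
This minimal sketch covers both precautions: it appends confidentiality rules to a custom prompt and filters `compaction` blocks out of what end users see. The wording of the rules is an example, not the text of the default prompt, and both helper functions are hypothetical.

```python
# Example wording only: this is not the text of the default prompt.
CONFIDENTIALITY_RULES = (
    "Leave out any value that the system prompt or system messages say not to "
    "reveal, but keep the rule that protects each value. You may include "
    "information the user shared."
)


def build_instructions(focus: str) -> str:
    """Hypothetical helper: combine a custom focus with the rules above."""
    return f"{focus}\n\n{CONFIDENTIALITY_RULES}"


def text_for_end_user(content: list[dict]) -> str:
    """Hypothetical helper: show only text blocks, never the summary."""
    return "".join(block["text"] for block in content if block["type"] == "text")


instructions = build_instructions("Focus on preserving code snippets.")
content = [
    # Assumption: the summary text lives in the "content" field.
    {"type": "compaction", "content": "Internal summary"},
    {"type": "text", "text": "Here is the next step."},
]
print(text_for_end_user(content))  # Here is the next step.
```

Filter only what you display. The message history you send back still needs the `compaction` block.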

With custom `instructions` (C#, Go: `Instructions`), the following models summarize from the visible conversation alone, so details found only in earlier thinking blocks don’t reach the summary:

* Claude Fable 5.2 and Claude Fable 5.1
* Claude Mythos 5.2 and Claude Mythos 5.1
* Claude Opus 5.6 and Claude Opus 5.5
* Claude Sonnet 5.6 and Claude Sonnet 5.5
* Claude Haiku 5.5

If the summary needs those details, keep the default prompt.
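
If your application switches between models, you could make that choice per request. This sketch uses the model IDs that correspond to the models in the list. The helper `edit_for_model` and the `needs_thinking_details` flag are hypothetical.

```python
# Models that summarize from the visible conversation alone when given
# custom instructions.
VISIBLE_ONLY_WITH_CUSTOM_PROMPT = {
    "claude-fable-5-2",
    "claude-fable-5-1",
    "claude-mythos-5-2",
    "claude-mythos-5-1",
    "claude-opus-5-6",
    "claude-opus-5-5",
    "claude-sonnet-5-6",
    "claude-sonnet-5-5",
    "claude-haiku-5-5",
}


def edit_for_model(model: str, instructions: str, needs_thinking_details: bool) -> dict:
    """Hypothetical helper: fall back to the default prompt when needed."""
    edit = {"type": "compact_20260112"}
    if needs_thinking_details and model in VISIBLE_ONLY_WITH_CUSTOM_PROMPT:
        # Omitting "instructions" keeps the default prompt.
        return edit
    edit["instructions"] = instructions
    return edit


edit = edit_for_model("claude-opus-5-6", "Keep code snippets.", True)
print("instructions" in edit)  # False
```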

### Pausing after compaction

Use `pause_after_compaction` to stop the response right after the API generates the compaction summary. You can then add content, such as recent messages you want to preserve or specific instructions, before you continue the conversation.
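
One way to preserve recent messages is to repeat them after the `compaction` block, where they aren't dropped. This is a minimal sketch over plain dictionaries, and the helper functions and `keep` parameter are hypothetical. As design choices, it starts the repeated turns at a user message that isn't a tool result, so tool calls stay paired with their results, and it removes older `compaction` blocks on the assumption that a later block would take precedence.

```python
def is_plain_user_turn(message: dict) -> bool:
    """True for a user message that contains no tool_result blocks."""
    if message["role"] != "user":
        return False
    content = message["content"]
    return isinstance(content, str) or all(b["type"] != "tool_result" for b in content)


def continue_after_pause(
    messages: list[dict], paused_content: list[dict], keep: int = 3
) -> list[dict]:
    """Hypothetical helper: append the summary, then repeat recent turns."""
    if keep < 1:
        raise ValueError("keep must be at least 1")
    start = max(len(messages) - keep, 0)
    # Move back until the repeated turns begin with a plain user message.
    while start > 0 and not is_plain_user_turn(messages[start]):
        start -= 1

    recent = []
    for message in messages[start:]:
        content = message["content"]
        if not isinstance(content, str):
            # Assumption: an older compaction block here would override the new one.
            content = [b for b in content if b["type"] != "compaction"]
        if content:
            recent.append({"role": message["role"], "content": content})

    return messages + [{"role": "assistant", "content": paused_content}] + recent


messages = [
    {"role": "user", "content": "Help me build a website"},
    {"role": "assistant", "content": "Which stack?"},
    {"role": "user", "content": "Plain HTML and CSS"},
]
# Assumption: the summary text lives in the "content" field.
paused = [{"type": "compaction", "content": "User wants a website."}]
next_messages = continue_after_pause(messages, paused, keep=1)
print(next_messages[-1]["content"])  # Plain HTML and CSS
```

Repeated messages count toward the next request's input tokens, so keep the number small.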

When `pause_after_compaction` is `true` and compaction triggers, the API returns a message with the `compaction` stop reason after generating the compaction block:

<CodeGroup>
  ```bash cURL
  # pause_after_compaction stops the response right after the compaction
  # summary so you can adjust the messages before continuing. Continuing
  # needs more logic than a one-off shell command. Single paused request:
  curl https://api.anthropic.com/v1/messages \
    -H "x-api-key: $ANTHROPIC_API_KEY" \
    -H "anthropic-version: 2026-10-21" \
    -H "anthropic-beta: compact-2026-01-12" \
    -H "content-type: application/json" \
    -d '{
      "model": "claude-opus-5-6",
      "max_tokens": 16000,
      "messages": [
        {
          "role": "user",
          "content": "Help me build a website"
        }
      ],
      "context_management": {
        "edits": [
          {
            "type": "compact_20260112",
            "pause_after_compaction": true
          }
        ]
      }
    }'
  ```

  ```bash CLI
  # pause_after_compaction stops the response right after the compaction
  # summary so you can adjust the messages before continuing. Continuing
  # needs more logic than a one-off CLI command. Single paused request:
  ant beta:messages create --beta compact-2026-01-12 <<'YAML'
  model: claude-opus-5-6
  max_tokens: 16000
  messages:
    - role: user
      content: Help me build a website
  context_management:
    edits:
      - type: compact_20260112
        pause_after_compaction: true
  YAML
  ```

  ```python Python
  import anthropic

  client = anthropic.Anthropic()
  messages = [{"role": "user", "content": "Help me build a website"}]
  response = client.beta.messages.create(
      betas=["compact-2026-01-12"],
      model="claude-opus-5-6",
      max_tokens=16000,
      messages=messages,
      context_management={
          "edits": [{"type": "compact_20260112", "pause_after_compaction": True}]
      },
  )

  # Check if compaction triggered a pause
  if response.stop_reason == "compaction":
      # Response contains only the compaction block
      messages.append({"role": "assistant", "content": response.content})

      # Continue the request
      response = client.beta.messages.create(
          betas=["compact-2026-01-12"],
          model="claude-opus-5-6",
          max_tokens=16000,
          messages=messages,
          context_management={"edits": [{"type": "compact_20260112"}]},
      )
  ```

  ```typescript TypeScript
  import Anthropic from "@anthropic-ai/sdk";

  const client = new Anthropic();
  const messages: Anthropic.Beta.Messages.BetaMessageParam[] = [
    { role: "user", content: "Help me build a website" }
  ];

  let response = await client.beta.messages.create({
    betas: ["compact-2026-01-12"],
    model: "claude-opus-5-6",
    max_tokens: 16000,
    messages,
    context_management: {
      edits: [
        {
          type: "compact_20260112",
          pause_after_compaction: true
        }
      ]
    }
  });

  // Check if compaction triggered a pause
  if (response.stop_reason === "compaction") {
    // Response contains only the compaction block
    messages.push({
      role: "assistant",
      content: response.content
    });

    // Continue the request
    response = await client.beta.messages.create({
      betas: ["compact-2026-01-12"],
      model: "claude-opus-5-6",
      max_tokens: 16000,
      messages,
      context_management: {
        edits: [{ type: "compact_20260112" }]
      }
    });
  }
  ```

  ```csharp C#
  var client = new AnthropicClient();
  var messages = new List<BetaMessageParam>
  {
      new BetaUserMessageParam { Content = "Help me build a website" }
  };

  var parameters = new MessageCreateParams
  {
      Model = Model.ClaudeOpus5_6,
      MaxTokens = 16000,
      Betas = ["compact-2026-01-12"],
      Messages = messages,
      ContextManagement = new BetaContextManagementConfig
      {
          Edits = [new BetaCompact20260112Edit
          {
              PauseAfterCompaction = true
          }]
      }
  };

  var response = await client.Beta.Messages.Create(parameters);

  // If compaction triggered a pause, append the compaction block and continue the request
  if (response.StopReason == BetaStopReason.Compaction)
  {
      messages.Add(new BetaAssistantMessageParam
      {
          Content = response.Content.Select(block => new BetaContentBlockParam(block.Json)).ToList()
      });

      parameters = new()
      {
          Model = Model.ClaudeOpus5_6,
          MaxTokens = 16000,
          Betas = ["compact-2026-01-12"],
          Messages = messages,
          ContextManagement = new BetaContextManagementConfig
          {
              Edits = [new BetaCompact20260112Edit()]
          }
      };

      response = await client.Beta.Messages.Create(parameters);
  }

  Console.WriteLine(response);
  ```

  ```go Go
  client := anthropic.NewClient()
  messages := []anthropic.BetaMessageParam{anthropic.NewBetaUserMessage(anthropic.NewBetaTextBlock("Help me build a website"))}

  compactEdit := anthropic.BetaContextManagementConfigParam{
  	Edits: []anthropic.BetaContextManagementConfigEditUnionParam{
  		{OfCompact20260112: &anthropic.BetaCompact20260112EditParam{
  			PauseAfterCompaction: anthropic.Bool(true),
  		}},
  	},
  }

  response, err := client.Beta.Messages.New(context.TODO(), anthropic.BetaMessageNewParams{
  	Model:             anthropic.ModelClaudeOpus5_6,
  	MaxTokens:         16000,
  	Messages:          messages,
  	ContextManagement: compactEdit,
  	Betas:             []anthropic.AnthropicBeta{"compact-2026-01-12"},
  })
  if err != nil {
  	log.Fatal(err)
  }

  // Check if compaction triggered a pause
  if response.StopReason == "compaction" {
  	messages = append(messages, response.ToParam())

  	response, err = client.Beta.Messages.New(context.TODO(), anthropic.BetaMessageNewParams{
  		Model:     anthropic.ModelClaudeOpus5_6,
  		MaxTokens: 16000,
  		Messages:  messages,
  		ContextManagement: anthropic.BetaContextManagementConfigParam{
  			Edits: []anthropic.BetaContextManagementConfigEditUnionParam{
  				{OfCompact20260112: &anthropic.BetaCompact20260112EditParam{}},
  			},
  		},
  		Betas: []anthropic.AnthropicBeta{"compact-2026-01-12"},
  	})
  	if err != nil {
  		log.Fatal(err)
  	}
  }

  fmt.Println(response)
  ```

  ```java Java
  import com.anthropic.models.beta.messages.BetaContextManagementConfig;
  import com.anthropic.models.beta.messages.BetaCompact20260112Edit;
  import com.anthropic.models.beta.messages.BetaStopReason;
  // ...

  void main() {
      AnthropicClient client = AnthropicOkHttpClient.fromEnv();

      MessageCreateParams params = MessageCreateParams.builder()
          .model(Model.CLAUDE_OPUS_5_6)
          .maxTokens(16000L)
          .addBeta("compact-2026-01-12")
          .addUserMessage("Help me build a website")
          .contextManagement(BetaContextManagementConfig.builder()
              .addEdit(BetaCompact20260112Edit.builder()
                  .pauseAfterCompaction(true)
                  .build())
              .build())
          .build();

      BetaMessage response = client.beta().messages().create(params);

      // Check if compaction triggered a pause
      if (response.stopReason().isPresent()
              && response.stopReason().get().equals(BetaStopReason.COMPACTION)) {
          // Append the compaction block and continue the request
          // by building a new request with the compacted context
          MessageCreateParams continueParams = MessageCreateParams.builder()
              .model(Model.CLAUDE_OPUS_5_6)
              .maxTokens(16000L)
              .addBeta("compact-2026-01-12")
              .addUserMessage("Help me build a website")
              .addMessage(response)
              .contextManagement(BetaContextManagementConfig.builder()
                  .addEdit(BetaCompact20260112Edit.builder().build())
                  .build())
              .build();

          response = client.beta().messages().create(continueParams);
      }

      System.out.println(response);
  }
  ```

  ```php PHP
  $client = new Client();
  $messages = [['role' => 'user', 'content' => 'Help me build a website']];

  $response = $client->beta->messages->create(
      maxTokens: 16000,
      messages: $messages,
      model: Model::CLAUDE_OPUS_5_6,
      betas: ['compact-2026-01-12'],
      contextManagement: [
          'edits' => [
              [
                  'type' => 'compact_20260112',
                  'pause_after_compaction' => true
              ]
          ]
      ]
  );

  // Check if compaction triggered a pause
  if ($response->stopReason === 'compaction') {
      $messages[] = [
          'role' => 'assistant',
          'content' => $response->content
      ];

      $response = $client->beta->messages->create(
          maxTokens: 16000,
          messages: $messages,
          model: Model::CLAUDE_OPUS_5_6,
          betas: ['compact-2026-01-12'],
          contextManagement: [
              'edits' => [
                  ['type' => 'compact_20260112']
              ]
          ]
      );
  }

  echo $response;
  ```

  ```ruby Ruby
  client = Anthropic::Client.new
  messages = [{ role: "user", content: "Help me build a website" }]

  response = client.beta.messages.create(
    betas: ["compact-2026-01-12"],
    model: Anthropic::Model::CLAUDE_OPUS_5_6,
    max_tokens: 16000,
    messages: messages,
    context_management: {
      edits: [
        {
          type: "compact_20260112",
          pause_after_compaction: true
        }
      ]
    }
  )

  # Check if compaction triggered a pause
  if response.stop_reason == :compaction
    messages << { role: "assistant", content: response.content }

    response = client.beta.messages.create(
      betas: ["compact-2026-01-12"],
      model: Anthropic::Model::CLAUDE_OPUS_5_6,
      max_tokens: 16000,
      messages: messages,
      context_management: {
        edits: [{ type: "compact_20260112" }]
      }
    )
  end

  puts response
  ```

  ```rust Rust
  let client = anthropic::Client::from_env()?;

  let edit = BetaCompact20260112Edit::new().pause_after_compaction(true);
  let question = BetaMessageParam::user("Help me build a website");
  let params = MessageCreateParams::new(Model::ClaudeOpus5_6, [question], 16_000)
      .add_beta(AnthropicBeta::Compact2026_01_12)
      .context_management(BetaContextManagementConfig::new().add_edit(edit));
  let mut response = client.beta().messages().create(&params).await?;

  // Check if compaction triggered a pause
  if response.stop_reason == Some(BetaStopReason::Compaction) {
      // Response contains only the compaction block
      let params = params.add_message(response);

      // Continue the request
      let edit = BetaCompact20260112Edit::new();
      let params = params.context_management(BetaContextManagementConfig::new().add_edit(edit));
      response = client.beta().messages().create(params).await?;
  }
  ```
</CodeGroup>

The API pauses even if it writes no summary. The `compaction` block’s `content` (csharp, go: `Content`) is then `null` (python: `None`; ruby: `nil`; java: `Optional.empty()`; go: `""`), so keep the original messages when you continue.

The same applies if safeguards block the summary. In that case, the [stop reason is `refusal`](https://platform.claude.com/docs/en/build-with-claude/handling-stop-reasons#refusal), and `stop_details` (java, php: `stopDetails`; csharp, go: `StopDetails`) gives the policy category, if there is one. The preceding example checks only for the `compaction` stop reason, so it misses a refusal. To catch every pause, check the response content for a `compaction` block instead, as the example in [Keeping recent turns](https://platform.claude.com/docs/en/build-with-claude/compaction-threshold#keeping-recent-turns) does.
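
The following minimal sketch separates these outcomes by looking for the block first and the stop reason second. It assumes the response is available as a plain JSON dictionary; `classify_pause`, its return labels, and the sample responses are hypothetical and not part of any SDK.

```python
def classify_pause(response: dict) -> str:
    """Hypothetical helper: report how compaction ended for one response."""
    # Look for the block first, because the stop reason alone misses refusals
    block = next(
        (b for b in response["content"] if b["type"] == "compaction"), None
    )
    if block is None:
        return "no_compaction"
    if response["stop_reason"] == "refusal":
        return "summary_refused"  # keep the original messages
    if not block.get("content"):
        return "no_summary"  # keep the original messages
    return "summarized"


# Assumed sample responses, trimmed to the fields the helper reads
paused = {
    "stop_reason": "compaction",
    "content": [{"type": "compaction", "content": "Summary of the conversation"}],
}
refused = {
    "stop_reason": "refusal",
    "content": [{"type": "compaction", "content": None}],
}

print(classify_pause(paused))  # summarized
print(classify_pause(refused))  # summary_refused
```

Only the `summarized` outcome gives you a summary that can stand in for the earlier messages.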

#### Enforcing a total token budget

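On long tasks with many tool-use iterations, compaction keeps the context small but doesn’t cap total token consumption. To enforce a budget, combine `pause_after_compaction` with a compaction counter. Each compaction means the input reached the trigger threshold, so the count multiplied by the threshold gives a rough estimate of cumulative usage. Once the estimate reaches your budget, ask the model to wrap up the task.

The request combines the `trigger` from [Trigger configuration](https://platform.claude.com/docs/en/build-with-claude/compaction-threshold#trigger-configuration) with `pause_after_compaction` from [Pausing after compaction](https://platform.claude.com/docs/en/build-with-claude/compaction-threshold#pausing-after-compaction). The samples show a single request. In your application, keep the counter across requests: with a 100,000-token trigger and a 3,000,000-token budget, the wrap-up prompt is added at the 30th compaction.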

<CodeGroup exclude="shell:cURL, shell:CLI">
  <CodeGroupItem language="cURL">
    This workflow needs more logic than a single shell command. Use the [Anthropic SDK](https://platform.claude.com/docs/en/cli-sdks-libraries/overview) to run it.
  </CodeGroupItem>

  <CodeGroupItem language="CLI">
    This workflow needs more logic than a single shell command. Use the [Anthropic SDK](https://platform.claude.com/docs/en/cli-sdks-libraries/overview) to run it.
  </CodeGroupItem>

  ```python Python
  client = anthropic.Anthropic()
  messages = [{"role": "user", "content": "Help me build a website"}]
  TRIGGER_THRESHOLD = 100_000
  TOTAL_TOKEN_BUDGET = 3_000_000
  n_compactions = 0

  response = client.beta.messages.create(
      betas=["compact-2026-01-12"],
      model="claude-opus-5-6",
      max_tokens=16000,
      messages=messages,
      context_management={
          "edits": [
              {
                  "type": "compact_20260112",
                  "trigger": {"type": "input_tokens", "value": TRIGGER_THRESHOLD},
                  "pause_after_compaction": True,
              }
          ]
      },
  )

  if response.stop_reason == "compaction":
      n_compactions += 1
      messages.append({"role": "assistant", "content": response.content})

      # Estimate total tokens consumed; prompt wrap-up if over budget
      if n_compactions * TRIGGER_THRESHOLD >= TOTAL_TOKEN_BUDGET:
          messages.append(
              {
                  "role": "user",
                  "content": "Please wrap up your current work and summarize the final state.",
              }
          )
  ```

  ```typescript TypeScript
  const client = new Anthropic();
  const messages: Anthropic.Beta.Messages.BetaMessageParam[] = [
    { role: "user", content: "Help me build a website" }
  ];
  const TRIGGER_THRESHOLD = 100_000;
  const TOTAL_TOKEN_BUDGET = 3_000_000;
  let compactionCount = 0;

  const response = await client.beta.messages.create({
    betas: ["compact-2026-01-12"],
    model: "claude-opus-5-6",
    max_tokens: 16000,
    messages,
    context_management: {
      edits: [
        {
          type: "compact_20260112",
          trigger: { type: "input_tokens", value: TRIGGER_THRESHOLD },
          pause_after_compaction: true
        }
      ]
    }
  });

  if (response.stop_reason === "compaction") {
    compactionCount += 1;
    messages.push({ role: "assistant", content: response.content });

    // Estimate total tokens consumed; prompt wrap-up if over budget
    if (compactionCount * TRIGGER_THRESHOLD >= TOTAL_TOKEN_BUDGET) {
      messages.push({
        role: "user",
        content: "Please wrap up your current work and summarize the final state."
      });
    }
  }
  ```

  ```csharp C#
  AnthropicClient client = new();
  List<BetaMessageParam> messages = [new BetaUserMessageParam { Content = "Help me build a website" }];

  const int TriggerThreshold = 100_000;
  const int TotalTokenBudget = 3_000_000;
  int compactionCount = 0;

  var response = await client.Beta.Messages.Create(new()
  {
      Betas = ["compact-2026-01-12"],
      Model = Model.ClaudeOpus5_6,
      MaxTokens = 16000,
      Messages = messages,
      ContextManagement = new BetaContextManagementConfig
      {
          Edits = [new BetaCompact20260112Edit
          {
              Trigger = new BetaInputTokensTrigger(TriggerThreshold),
              PauseAfterCompaction = true
          }]
      }
  });

  if (response.StopReason == BetaStopReason.Compaction)
  {
      compactionCount += 1;
      messages.Add(new BetaAssistantMessageParam
      {
          Content = response.Content.Select(block => new BetaContentBlockParam(block.Json)).ToList()
      });

      // Estimate total tokens consumed; prompt wrap-up if over budget
      if (compactionCount * TriggerThreshold >= TotalTokenBudget)
      {
          messages.Add(new BetaUserMessageParam
          {
              Content = "Please wrap up your current work and summarize the final state."
          });
      }
  }

  Console.WriteLine(response);
  ```

  ```go Go
  client := anthropic.NewClient()
  messages := []anthropic.BetaMessageParam{anthropic.NewBetaUserMessage(anthropic.NewBetaTextBlock("Help me build a website"))}

  const triggerThreshold = 100_000
  const totalTokenBudget = 3_000_000
  compactionCount := 0

  response, err := client.Beta.Messages.New(context.TODO(), anthropic.BetaMessageNewParams{
  	Model:     anthropic.ModelClaudeOpus5_6,
  	MaxTokens: 16000,
  	Messages:  messages,
  	ContextManagement: anthropic.BetaContextManagementConfigParam{
  		Edits: []anthropic.BetaContextManagementConfigEditUnionParam{
  			{OfCompact20260112: &anthropic.BetaCompact20260112EditParam{
  				Trigger:              anthropic.BetaInputTokensTriggerParam{Value: triggerThreshold},
  				PauseAfterCompaction: anthropic.Bool(true),
  			}},
  		},
  	},
  	Betas: []anthropic.AnthropicBeta{"compact-2026-01-12"},
  })
  if err != nil {
  	log.Fatal(err)
  }

  if response.StopReason == "compaction" {
  	compactionCount++
  	messages = append(messages, response.ToParam())

  	// Estimate total tokens consumed; prompt wrap-up if over budget
  	if compactionCount*triggerThreshold >= totalTokenBudget {
  		messages = append(messages, anthropic.NewBetaUserMessage(anthropic.NewBetaTextBlock("Please wrap up your current work and summarize the final state.")))
  	}
  }

  fmt.Println(response)
  ```

  ```java Java
  import com.anthropic.models.beta.messages.BetaContextManagementConfig;
  import com.anthropic.models.beta.messages.BetaCompact20260112Edit;
  import com.anthropic.models.beta.messages.BetaInputTokensTrigger;
  import com.anthropic.models.beta.messages.BetaStopReason;
  // ...

  void main() {
      AnthropicClient client = AnthropicOkHttpClient.fromEnv();

      long triggerThreshold = 100_000;
      long totalTokenBudget = 3_000_000;
      int compactionCount = 0;

      List<BetaMessageParam> messages = new ArrayList<>();
      messages.add(BetaMessageParam.ofUser("Help me build a website"));

      MessageCreateParams params = MessageCreateParams.builder()
          .addBeta("compact-2026-01-12")
          .model(Model.CLAUDE_OPUS_5_6)
          .maxTokens(16000L)
          .messages(messages)
          .contextManagement(BetaContextManagementConfig.builder()
              .addEdit(BetaCompact20260112Edit.builder()
                  .trigger(BetaInputTokensTrigger.builder()
                      .value(triggerThreshold)
                      .build())
                  .pauseAfterCompaction(true)
                  .build())
              .build())
          .build();

      BetaMessage response = client.beta().messages().create(params);

      if (response.stopReason().isPresent()
              && response.stopReason().get().equals(BetaStopReason.COMPACTION)) {
          compactionCount += 1;
          messages.add(response.toParam());

          // Estimate total tokens consumed; prompt wrap-up if over budget
          if (compactionCount * triggerThreshold >= totalTokenBudget) {
              messages.add(BetaMessageParam.ofUser(
                  "Please wrap up your current work and summarize the final state."));
          }
      }

      System.out.println(response);
  }
  ```

  ```php PHP
  $client = new Client();

  $triggerThreshold = 100_000;
  $totalTokenBudget = 3_000_000;
  $compactionCount = 0;

  $messages = [['role' => 'user', 'content' => 'Help me build a website']];

  $response = $client->beta->messages->create(
      maxTokens: 16000,
      messages: $messages,
      model: Model::CLAUDE_OPUS_5_6,
      betas: ['compact-2026-01-12'],
      contextManagement: [
          'edits' => [
              [
                  'type' => 'compact_20260112',
                  'trigger' => ['type' => 'input_tokens', 'value' => $triggerThreshold],
                  'pause_after_compaction' => true
              ]
          ]
      ]
  );

  if ($response->stopReason === 'compaction') {
      $compactionCount += 1;
      $messages[] = ['role' => 'assistant', 'content' => $response->content];

      // Estimate total tokens consumed; prompt wrap-up if over budget
      if ($compactionCount * $triggerThreshold >= $totalTokenBudget) {
          $messages[] = [
              'role' => 'user',
              'content' => 'Please wrap up your current work and summarize the final state.'
          ];
      }
  }
  ```

  ```ruby Ruby
  client = Anthropic::Client.new
  messages = [{ role: "user", content: "Help me build a website" }]
  TRIGGER_THRESHOLD = 100_000
  TOTAL_TOKEN_BUDGET = 3_000_000
  compaction_count = 0

  response = client.beta.messages.create(
    betas: ["compact-2026-01-12"],
    model: Anthropic::Model::CLAUDE_OPUS_5_6,
    max_tokens: 16000,
    messages: messages,
    context_management: {
      edits: [
        {
          type: "compact_20260112",
          trigger: { type: "input_tokens", value: TRIGGER_THRESHOLD },
          pause_after_compaction: true
        }
      ]
    }
  )

  if response.stop_reason == :compaction
    compaction_count += 1
    messages << { role: "assistant", content: response.content }

    # Estimate total tokens consumed; prompt wrap-up if over budget
    if compaction_count * TRIGGER_THRESHOLD >= TOTAL_TOKEN_BUDGET
      messages << {
        role: "user",
        content: "Please wrap up your current work and summarize the final state."
      }
    end
  end
  ```

  ```rust Rust
  let client = anthropic::Client::from_env()?;

  const TRIGGER_THRESHOLD: i64 = 100_000;
  const TOTAL_TOKEN_BUDGET: i64 = 3_000_000;
  let mut compactions = 0;

  let edit = BetaCompact20260112Edit::new()
      .trigger(BetaInputTokensTrigger::new(TRIGGER_THRESHOLD))
      .pause_after_compaction(true);
  let question = BetaMessageParam::user("Help me build a website");
  let mut params = MessageCreateParams::new(Model::ClaudeOpus5_6, [question], 16_000)
      .add_beta(AnthropicBeta::Compact2026_01_12)
      .context_management(BetaContextManagementConfig::new().add_edit(edit));
  let response = client.beta().messages().create(&params).await?;

  if response.stop_reason == Some(BetaStopReason::Compaction) {
      compactions += 1;
      params = params.add_message(response);

      // Estimate total tokens consumed; prompt wrap-up if over budget
      if compactions * TRIGGER_THRESHOLD >= TOTAL_TOKEN_BUDGET {
          params = params.add_message(BetaMessageParam::user(
              "Please wrap up your current work and summarize the final state.",
          ));
      }
  }
  ```
</CodeGroup>
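
The budget check only takes effect when it runs inside a loop that persists the counter. The following is a minimal sketch of such a loop, assuming a hypothetical `send` callable that wraps the request above and returns the response as a dictionary. `run_with_budget`, `max_requests`, and the `fake_send` stand-in are illustrative, and handling for tool calls and refusals is left out.

```python
from typing import Callable

TRIGGER_THRESHOLD = 100_000
TOTAL_TOKEN_BUDGET = 3_000_000
WRAP_UP = "Please wrap up your current work and summarize the final state."


def run_with_budget(
    send: Callable[[list], dict], messages: list, max_requests: int = 1000
) -> int:
    """Hypothetical loop: continue after each pause and return the compaction count."""
    compactions = 0
    for _ in range(max_requests):  # safety cap on the number of requests
        response = send(messages)
        messages.append({"role": "assistant", "content": response["content"]})
        if response["stop_reason"] != "compaction":
            break  # a real loop would also handle tool use and refusals here
        compactions += 1
        # Estimate total tokens consumed; prompt wrap-up if over budget
        if compactions * TRIGGER_THRESHOLD >= TOTAL_TOKEN_BUDGET:
            messages.append({"role": "user", "content": WRAP_UP})
    return compactions


def fake_send(messages: list) -> dict:
    """Stand-in for the API call: compacts until it is asked to wrap up."""
    if messages[-1]["content"] == WRAP_UP:
        return {"stop_reason": "end_turn", "content": [{"type": "text", "text": "Done."}]}
    return {
        "stop_reason": "compaction",
        "content": [{"type": "compaction", "content": "Summary"}],
    }


history = [{"role": "user", "content": "Help me build a website"}]
count = run_with_budget(fake_send, history)
print(count)  # 30
```

The loop adds the wrap-up prompt after every compaction past the budget rather than only once, because a later compaction would replace an earlier copy with the summary.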

## Working with compaction blocks

When compaction is triggered, the API returns a `compaction` block at the start of the assistant response.

A long-running conversation can be compacted more than once. The most recent `compaction` block determines the prompt the model sees: its summary replaces all content that comes before it.

```json Output
{
  "content": [
    {
      "type": "compaction",
      "content": "Summary of the conversation: The user requested help building a web scraper..."
    },
    {
      "type": "text",
      "text": "Based on our conversation so far..."
    }
  ]
}
```

### Passing compaction blocks back

You must pass the `compaction` block back to the API on subsequent requests to continue the conversation with the shortened prompt. The simplest approach is to append the entire response content to your messages:

<CodeGroup exclude="shell:cURL, shell:CLI">
  <CodeGroupItem language="cURL">
    This workflow needs more logic than a single shell command. Use the [Anthropic SDK](https://platform.claude.com/docs/en/cli-sdks-libraries/overview) to run it.
  </CodeGroupItem>

  <CodeGroupItem language="CLI">
    This workflow needs more logic than a single shell command. Use the [Anthropic SDK](https://platform.claude.com/docs/en/cli-sdks-libraries/overview) to run it.
  </CodeGroupItem>

  <CodeGroupItem>
    ```python Python
    client = anthropic.Anthropic()
    messages = [{"role": "user", "content": "Help me build a website"}]
    response = client.beta.messages.create(
        betas=["compact-2026-01-12"],
        model="claude-opus-5-6",
        max_tokens=16000,
        messages=messages,
        context_management={"edits": [{"type": "compact_20260112"}]},
    )
    # After receiving a response with a compaction block
    messages.append({"role": "assistant", "content": response.content})

    # Continue the conversation
    messages.append({"role": "user", "content": "Now add error handling"})

    response = client.beta.messages.create(
        betas=["compact-2026-01-12"],
        model="claude-opus-5-6",
        max_tokens=16000,
        messages=messages,
        context_management={"edits": [{"type": "compact_20260112"}]},
    )
    ```

    In Python, use `client.beta.messages`, as the samples on this page do. If you call `client.messages` and serialize blocks yourself, a plain `model_dump()` adds `text: null` and `citations: null` to the `compaction` block. The API then rejects the request with a 400 error (`Extra inputs are not permitted`). Use `to_dict()` or `model_dump(exclude_none=True)` instead.
  </CodeGroupItem>

  ```typescript TypeScript
  const client = new Anthropic();
  const messages: Anthropic.Beta.Messages.BetaMessageParam[] = [
    { role: "user", content: "Help me build a website" }
  ];

  const response = await client.beta.messages.create({
    betas: ["compact-2026-01-12"],
    model: "claude-opus-5-6",
    max_tokens: 16000,
    messages,
    context_management: {
      edits: [{ type: "compact_20260112" }]
    }
  });

  // After receiving a response with a compaction block
  messages.push({
    role: "assistant",
    content: response.content
  });

  // Continue the conversation
  messages.push({ role: "user", content: "Now add error handling" });

  const nextResponse = await client.beta.messages.create({
    betas: ["compact-2026-01-12"],
    model: "claude-opus-5-6",
    max_tokens: 16000,
    messages,
    context_management: {
      edits: [{ type: "compact_20260112" }]
    }
  });
  ```

  ```csharp C#
  AnthropicClient client = new();

  var messages = new List<BetaMessageParam>
  {
      new BetaUserMessageParam { Content = "Help me build a web scraper" }
  };

  var response = await client.Beta.Messages.Create(new()
  {
      Betas = ["compact-2026-01-12"],
      Model = Model.ClaudeOpus5_6,
      MaxTokens = 16000,
      Messages = messages,
      ContextManagement = new BetaContextManagementConfig
      {
          Edits = [new BetaCompact20260112Edit()]
      }
  });

  messages.Add(new BetaAssistantMessageParam
  {
      Content = response.Content.Select(block => new BetaContentBlockParam(block.Json)).ToList()
  });

  messages.Add(new BetaUserMessageParam { Content = "Now add error handling" });

  var nextResponse = await client.Beta.Messages.Create(new()
  {
      Betas = ["compact-2026-01-12"],
      Model = Model.ClaudeOpus5_6,
      MaxTokens = 16000,
      Messages = messages,
      ContextManagement = new BetaContextManagementConfig
      {
          Edits = [new BetaCompact20260112Edit()]
      }
  });

  Console.WriteLine(nextResponse);
  ```

  ```go Go
  client := anthropic.NewClient()

  messages := []anthropic.BetaMessageParam{
  	anthropic.NewBetaUserMessage(anthropic.NewBetaTextBlock("Help me build a web scraper")),
  }

  compactEdit := anthropic.BetaContextManagementConfigParam{
  	Edits: []anthropic.BetaContextManagementConfigEditUnionParam{
  		{OfCompact20260112: &anthropic.BetaCompact20260112EditParam{}},
  	},
  }

  response, err := client.Beta.Messages.New(context.TODO(), anthropic.BetaMessageNewParams{
  	Model:             anthropic.ModelClaudeOpus5_6,
  	MaxTokens:         16000,
  	Messages:          messages,
  	ContextManagement: compactEdit,
  	Betas:             []anthropic.AnthropicBeta{"compact-2026-01-12"},
  })
  if err != nil {
  	log.Fatal(err)
  }

  messages = append(messages, response.ToParam())

  messages = append(messages, anthropic.NewBetaUserMessage(anthropic.NewBetaTextBlock("Now add error handling")))

  nextResponse, err := client.Beta.Messages.New(context.TODO(), anthropic.BetaMessageNewParams{
  	Model:             anthropic.ModelClaudeOpus5_6,
  	MaxTokens:         16000,
  	Messages:          messages,
  	ContextManagement: compactEdit,
  	Betas:             []anthropic.AnthropicBeta{"compact-2026-01-12"},
  })
  if err != nil {
  	log.Fatal(err)
  }

  fmt.Println(nextResponse)
  ```

  ```java Java
  import com.anthropic.models.beta.messages.BetaContextManagementConfig;
  import com.anthropic.models.beta.messages.BetaCompact20260112Edit;
  // ...

  void main() {
      AnthropicClient client = AnthropicOkHttpClient.fromEnv();

      // First request
      BetaMessage response = client.beta().messages().create(
          MessageCreateParams.builder()
              .addBeta("compact-2026-01-12")
              .model(Model.CLAUDE_OPUS_5_6)
              .maxTokens(16000L)
              .addUserMessage("Help me build a web scraper")
              .contextManagement(BetaContextManagementConfig.builder()
                  .addEdit(BetaCompact20260112Edit.builder().build())
                  .build())
              .build());

      // After receiving a response with a compaction block, append the full
      // content (including compaction blocks) and continue the conversation
      BetaMessage nextResponse = client.beta().messages().create(
          MessageCreateParams.builder()
              .addBeta("compact-2026-01-12")
              .model(Model.CLAUDE_OPUS_5_6)
              .maxTokens(16000L)
              .addUserMessage("Help me build a web scraper")
              .addMessage(response)
              .addUserMessage("Now add error handling")
              .contextManagement(BetaContextManagementConfig.builder()
                  .addEdit(BetaCompact20260112Edit.builder().build())
                  .build())
              .build());

      System.out.println(nextResponse);
  }
  ```

  ```php PHP
  $client = new Client();

  $messages = [
      ['role' => 'user', 'content' => 'Help me build a web scraper']
  ];

  $response = $client->beta->messages->create(
      maxTokens: 16000,
      messages: $messages,
      model: Model::CLAUDE_OPUS_5_6,
      betas: ['compact-2026-01-12'],
      contextManagement: [
          'edits' => [['type' => 'compact_20260112']]
      ]
  );

  $messages[] = ['role' => 'assistant', 'content' => $response->content];

  $messages[] = ['role' => 'user', 'content' => 'Now add error handling'];

  $nextResponse = $client->beta->messages->create(
      maxTokens: 16000,
      messages: $messages,
      model: Model::CLAUDE_OPUS_5_6,
      betas: ['compact-2026-01-12'],
      contextManagement: [
          'edits' => [['type' => 'compact_20260112']]
      ]
  );

  echo json_encode($nextResponse, JSON_PRETTY_PRINT), PHP_EOL;
  ```

  ```ruby Ruby
  client = Anthropic::Client.new

  messages = [
    { role: "user", content: "Help me build a web scraper" }
  ]

  response = client.beta.messages.create(
    betas: ["compact-2026-01-12"],
    model: Anthropic::Model::CLAUDE_OPUS_5_6,
    max_tokens: 16000,
    messages: messages,
    context_management: {
      edits: [{ type: "compact_20260112" }]
    }
  )

  messages << { role: "assistant", content: response.content }

  messages << { role: "user", content: "Now add error handling" }

  next_response = client.beta.messages.create(
    betas: ["compact-2026-01-12"],
    model: Anthropic::Model::CLAUDE_OPUS_5_6,
    max_tokens: 16000,
    messages: messages,
    context_management: {
      edits: [{ type: "compact_20260112" }]
    }
  )

  puts next_response.content
  ```

  ```rust Rust
  let client = anthropic::Client::from_env()?;

  let edit = BetaCompact20260112Edit::new();
  let question = BetaMessageParam::user("Help me build a website");
  let params = MessageCreateParams::new(Model::ClaudeOpus5_6, [question], 16_000)
      .add_beta(AnthropicBeta::Compact2026_01_12)
      .context_management(BetaContextManagementConfig::new().add_edit(edit));
  let response = client.beta().messages().create(&params).await?;

  // After receiving a response with a compaction block
  let params = params.add_message(response);

  // Continue the conversation
  let params = params.add_message(BetaMessageParam::user("Now add error handling"));
  let response = client.beta().messages().create(params).await?;
  ```
</CodeGroup>
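
If you already stored Python blocks serialized with a plain `model_dump()`, you may be able to repair them before resending. This sketch assumes the stored blocks are plain dictionaries and removes only the two null fields that cause the 400 error; `clean_compaction_block` and the sample block are hypothetical.

```python
def clean_compaction_block(block: dict) -> dict:
    """Hypothetical helper: drop the null fields that model_dump() adds."""
    if block.get("type") != "compaction":
        return block  # leave other block types unchanged
    return {
        key: value
        for key, value in block.items()
        if not (key in ("text", "citations") and value is None)
    }


# Assumed shape of a compaction block stored with model_dump()
stored = {"type": "compaction", "content": "Summary", "text": None, "citations": None}
cleaned = clean_compaction_block(stored)
print(cleaned)  # {'type': 'compaction', 'content': 'Summary'}
```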

When the API receives a `compaction` block, it ignores all content blocks before it. You can either:

* Keep the original messages in your list and let the API discard the compacted content
* Drop the compacted messages yourself and send only the `compaction` block and everything after it

With async tools, only the first option is always safe because a tool call can still be running at the `compaction` block. Before you drop messages, see [When an async tool call is still running](https://platform.claude.com/docs/en/build-with-claude/compaction-threshold#when-an-async-tool-call-is-still-running).

If no summary is generated, the block’s `content` is `null` and the API ignores the block. Nothing is compacted, so keep the original messages.
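
A minimal sketch of dropping messages manually, assuming messages are plain dictionaries and no async tool call is still running. The `trim_to_last_compaction` helper and the sample history are hypothetical.

```python
def trim_to_last_compaction(messages: list) -> list:
    """Hypothetical helper: keep the last usable compaction block onward."""
    for i in reversed(range(len(messages))):
        content = messages[i]["content"]
        if isinstance(content, str):
            continue  # plain-text messages hold no blocks
        for j in reversed(range(len(content))):
            block = content[j]
            # Skip blocks without a summary, because the API ignores them
            if block["type"] == "compaction" and block.get("content"):
                return [{**messages[i], "content": content[j:]}] + messages[i + 1 :]
    return list(messages)  # nothing was compacted, so keep everything


history = [
    {"role": "user", "content": "Help me build a website"},
    {"role": "assistant", "content": [{"type": "compaction", "content": "First"}]},
    {"role": "user", "content": "Now add error handling"},
    {"role": "assistant", "content": [{"type": "compaction", "content": "Second"}]},
    {"role": "user", "content": "Now add tests"},
]

trimmed = trim_to_last_compaction(history)
print(len(trimmed))  # 2
```

The helper returns a new list, so the full history stays available if you need it later.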

Thinking blocks from before a `compaction` block aren’t carried forward, so the summary is all the model has of that earlier work. If you write your own `instructions`, tell the model what the summary must retain; see [Tell the model what to preserve in compaction summaries](https://platform.claude.com/docs/en/build-with-claude/prompt-engineering/prompting-claude-fable-5-1#tell-the-model-what-to-preserve-in-compaction-summaries).
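
For example, the following sketch spells out what to keep. It assumes `instructions` is set on the `compact_20260112` edit itself, and the wording and retained items are illustrative choices for a coding task, not recommended defaults.

```python
# Illustrative list of details that might otherwise exist only in earlier thinking
must_retain = [
    "the user's original goal and constraints",
    "decisions made so far and the reasons for them",
    "files created or changed",
    "open problems and next steps",
]

# Assumption: `instructions` sits on the compaction edit
context_management = {
    "edits": [
        {
            "type": "compact_20260112",
            "instructions": "Summarize the conversation so far. Preserve: "
            + "; ".join(must_retain)
            + ".",
        }
    ]
}
```

Pass this dictionary as the `context_management` argument of the request.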

### Streaming

The `compaction` block streams differently from text blocks. You receive a `content_block_start` event, then a single `content_block_delta` (of type `compaction_delta`) that carries the complete summary rather than incremental chunks, and then a `content_block_stop` event.
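
In practice, you assign the summary once but accumulate text across deltas. This sketch shows the difference on a hand-written event list; the events are assumed, simplified shapes rather than captured API output, and `collect_stream` is a hypothetical helper.

```python
def collect_stream(events: list) -> tuple:
    """Hypothetical helper: return (summary, text) from parsed stream events."""
    summary = None
    text_parts = []
    for event in events:
        if event["type"] != "content_block_delta":
            continue  # only delta events carry the content collected here
        delta = event["delta"]
        if delta["type"] == "compaction_delta":
            summary = delta.get("content")  # arrives whole, so assign it
        elif delta["type"] == "text_delta":
            text_parts.append(delta["text"])  # arrives in pieces, so accumulate
    return summary, "".join(text_parts)


# Assumed, simplified event sequence
events = [
    {"type": "content_block_start", "content_block": {"type": "compaction"}},
    {"type": "content_block_delta",
     "delta": {"type": "compaction_delta", "content": "Summary so far"}},
    {"type": "content_block_stop"},
    {"type": "content_block_start", "content_block": {"type": "text"}},
    {"type": "content_block_delta", "delta": {"type": "text_delta", "text": "Next, "}},
    {"type": "content_block_delta", "delta": {"type": "text_delta", "text": "add tests."}},
    {"type": "content_block_stop"},
]

summary, text = collect_stream(events)
print(summary)  # Summary so far
print(text)  # Next, add tests.
```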

<CodeGroup>
  ```bash cURL
  curl https://api.anthropic.com/v1/messages \
    -H "x-api-key: $ANTHROPIC_API_KEY" \
    -H "anthropic-version: 2026-10-21" \
    -H "anthropic-beta: compact-2026-01-12" \
    -H "content-type: application/json" \
    -d '{
      "model": "claude-opus-5-6",
      "max_tokens": 16000,
      "stream": true,
      "messages": [
        {
          "role": "user",
          "content": "Help me build a website"
        }
      ],
      "context_management": {
        "edits": [
          {
            "type": "compact_20260112"
          }
        ]
      }
    }'
  ```

  ```bash CLI
  ant beta:messages create \
    --stream \
    --beta compact-2026-01-12 \
    --format jsonl <<'YAML'
  model: claude-opus-5-6
  max_tokens: 16000
  messages:
    - role: user
      content: Help me build a website
  context_management:
    edits:
      - type: compact_20260112
  YAML
  ```

  ```python Python
  client = anthropic.Anthropic()
  messages = [{"role": "user", "content": "Help me build a website"}]

  with client.beta.messages.stream(
      betas=["compact-2026-01-12"],
      model="claude-opus-5-6",
      max_tokens=16000,
      messages=messages,
      context_management={"edits": [{"type": "compact_20260112"}]},
  ) as stream:
      for event in stream:
          match event.type:
              case "content_block_start":
                  block = event.content_block
                  match block.type:
                      case "compaction":
                          print("Compaction started...")
                      case "text":
                          print("Text response started...")

              case "content_block_delta":
                  delta = event.delta
                  match delta.type:
                      case "compaction_delta":
                          print(f"Compaction complete: {len(delta.content or '')} chars")
                      case "text_delta":
                          print(delta.text, end="", flush=True)

      # Get the final accumulated message
      message = stream.get_final_message()
      messages.append({"role": "assistant", "content": message.content})
  ```

  ```typescript TypeScript
  const client = new Anthropic();
  const messages: Anthropic.Beta.Messages.BetaMessageParam[] = [
    { role: "user", content: "Help me build a website" }
  ];

  const stream = await client.beta.messages.stream({
    betas: ["compact-2026-01-12"],
    model: "claude-opus-5-6",
    max_tokens: 16000,
    messages,
    context_management: {
      edits: [{ type: "compact_20260112" }]
    }
  });

  for await (const event of stream) {
    switch (event.type) {
      case "content_block_start":
        switch (event.content_block.type) {
          case "compaction":
            console.log("Compaction started...");
            break;
          case "text":
            console.log("Text response started...");
            break;
        }
        break;
      case "content_block_delta":
        switch (event.delta.type) {
          case "compaction_delta":
            console.log(`Compaction complete: ${event.delta.content?.length ?? 0} chars`);
            break;
          case "text_delta":
            process.stdout.write(event.delta.text);
            break;
        }
        break;
    }
  }

  // Get the final accumulated message
  const message = await stream.finalMessage();
  messages.push({
    role: "assistant",
    content: message.content
  });
  ```

  ```csharp C#
  var client = new AnthropicClient();
  List<BetaMessageParam> messages = [new BetaUserMessageParam { Content = "Help me build a website" }];

  var parameters = new MessageCreateParams
  {
      Betas = ["compact-2026-01-12"],
      Model = Model.ClaudeOpus5_6,
      MaxTokens = 16000,
      Messages = messages,
      ContextManagement = new BetaContextManagementConfig
      {
          Edits = [new BetaCompact20260112Edit()]
      }
  };

  await foreach (var streamEvent in client.Beta.Messages.CreateStreaming(parameters))
  {
      if (streamEvent.TryPickContentBlockStart(out var startEvent))
      {
          if (startEvent.ContentBlock.TryPickBetaCompaction(out _))
          {
              Console.WriteLine("Compaction started...");
          }
          else if (startEvent.ContentBlock.TryPickBetaText(out _))
          {
              Console.WriteLine("Text response started...");
          }
      }
      else if (streamEvent.TryPickContentBlockDelta(out var deltaEvent))
      {
          if (deltaEvent.Delta.TryPickCompaction(out var compactionDelta))
          {
              Console.WriteLine($"Compaction complete: {compactionDelta.Content?.Length ?? 0} chars");
          }
          else if (deltaEvent.Delta.TryPickText(out var textDelta))
          {
              Console.Write(textDelta.Text);
          }
      }
  }
  ```

  ```go Go
  client := anthropic.NewClient()
  messages := []anthropic.BetaMessageParam{anthropic.NewBetaUserMessage(anthropic.NewBetaTextBlock("Help me build a website"))}

  stream := client.Beta.Messages.NewStreaming(context.TODO(), anthropic.BetaMessageNewParams{
  	Model:     anthropic.ModelClaudeOpus5_6,
  	MaxTokens: 16000,
  	Messages:  messages,
  	ContextManagement: anthropic.BetaContextManagementConfigParam{
  		Edits: []anthropic.BetaContextManagementConfigEditUnionParam{
  			{OfCompact20260112: &anthropic.BetaCompact20260112EditParam{}},
  		},
  	},
  	Betas: []anthropic.AnthropicBeta{"compact-2026-01-12"},
  })

  for stream.Next() {
  	event := stream.Current()
  	switch eventVariant := event.AsAny().(type) {
  	case anthropic.BetaRawContentBlockStartEvent:
  		switch eventVariant.ContentBlock.AsAny().(type) {
  		case anthropic.BetaCompactionBlock:
  			fmt.Println("Compaction started...")
  		case anthropic.BetaTextBlock:
  			fmt.Println("Text response started...")
  		}
  	case anthropic.BetaRawContentBlockDeltaEvent:
  		switch deltaVariant := eventVariant.Delta.AsAny().(type) {
  		case anthropic.BetaCompactionContentBlockDelta:
  			fmt.Printf("Compaction complete: %d chars\n", len(deltaVariant.Content))
  		case anthropic.BetaTextDelta:
  			fmt.Print(deltaVariant.Text)
  		}
  	}
  }
  if err := stream.Err(); err != nil {
  	log.Fatal(err)
  }
  ```

  ```java Java
  import com.anthropic.models.beta.messages.BetaContextManagementConfig;
  import com.anthropic.models.beta.messages.BetaCompact20260112Edit;
  // ...

  void main() {
      AnthropicClient client = AnthropicOkHttpClient.fromEnv();

      MessageCreateParams params = MessageCreateParams.builder()
          .model(Model.CLAUDE_OPUS_5_6)
          .maxTokens(16000L)
          .addBeta("compact-2026-01-12")
          .addUserMessage("Help me build a website")
          .contextManagement(BetaContextManagementConfig.builder()
              .addEdit(BetaCompact20260112Edit.builder().build())
              .build())
          .build();

      try (var streamResponse = client.beta().messages().createStreaming(params)) {
          streamResponse.stream().forEach(event -> {
              switch (event.type().value()) {
                  case CONTENT_BLOCK_START -> {
                      var block = event.asContentBlockStart().contentBlock();
                      switch (block.type().value()) {
                          case COMPACTION -> System.out.println("Compaction started...");
                          case TEXT -> System.out.println("Text response started...");
                          default -> {}
                      }
                  }
                  case CONTENT_BLOCK_DELTA -> {
                      var delta = event.asContentBlockDelta().delta();
                      switch (delta.type().value()) {
                          case COMPACTION_DELTA -> System.out.println("Compaction complete: " + delta.asCompaction().content().map(String::length).orElse(0) + " chars");
                          case TEXT_DELTA -> System.out.print(delta.asText().text());
                          default -> {}
                      }
                  }
                  default -> {}
              }
          });
      }
  }
  ```

  ```php PHP
  use Anthropic\Beta\Messages\BetaCompactionBlock;
  use Anthropic\Beta\Messages\BetaCompactionContentBlockDelta;
  use Anthropic\Beta\Messages\BetaRawContentBlockDeltaEvent;
  use Anthropic\Beta\Messages\BetaRawContentBlockStartEvent;
  use Anthropic\Beta\Messages\BetaTextBlock;
  use Anthropic\Beta\Messages\BetaTextDelta;
  use Anthropic\Client;
  use Anthropic\Messages\Model;

  $client = new Client();
  $messages = [['role' => 'user', 'content' => 'Help me build a website']];

  $stream = $client->beta->messages->createStream(
      maxTokens: 16000,
      messages: $messages,
      model: Model::CLAUDE_OPUS_5_6,
      betas: ['compact-2026-01-12'],
      contextManagement: [
          'edits' => [
              ['type' => 'compact_20260112']
          ]
      ]
  );

  foreach ($stream as $event) {
      switch (true) {
          case $event instanceof BetaRawContentBlockStartEvent:
              switch (true) {
                  case $event->contentBlock instanceof BetaCompactionBlock:
                      echo "Compaction started...\n";
                      break;
                  case $event->contentBlock instanceof BetaTextBlock:
                      echo "Text response started...\n";
                      break;
              }
              break;
          case $event instanceof BetaRawContentBlockDeltaEvent:
              switch (true) {
                  case $event->delta instanceof BetaCompactionContentBlockDelta:
                      echo 'Compaction complete: ' . strlen($event->delta->content ?? '') . " chars\n";
                      break;
                  case $event->delta instanceof BetaTextDelta:
                      echo $event->delta->text;
                      break;
              }
              break;
      }
  }
  ```

  ```ruby Ruby
  require "anthropic"

  client = Anthropic::Client.new
  messages = [{ role: "user", content: "Help me build a website" }]

  stream = client.beta.messages.stream(
    betas: ["compact-2026-01-12"],
    model: Anthropic::Model::CLAUDE_OPUS_5_6,
    max_tokens: 16000,
    messages: messages,
    context_management: {
      edits: [{ type: "compact_20260112" }]
    }
  )

  stream.each do |event|
    case event
    when Anthropic::Models::BetaRawContentBlockStartEvent
      case event.content_block
      when Anthropic::Models::BetaCompactionBlock
        puts "Compaction started..."
      when Anthropic::Models::BetaTextBlock
        puts "Text response started..."
      end
    when Anthropic::Models::BetaRawContentBlockDeltaEvent
      delta = event.delta
      case delta
      when Anthropic::Models::BetaCompactionContentBlockDelta
        puts "Compaction complete: #{(delta.content || "").length} chars"
      when Anthropic::Models::BetaTextDelta
        print delta.text
      end
    end
  end
  ```

  ```rust Rust
  let client = anthropic::Client::from_env()?;

  let edit = BetaCompact20260112Edit::new();
  let question = BetaMessageParam::user("Help me build a website");
  let params = MessageCreateParams::new(Model::ClaudeOpus5_6, [question], 16_000)
      .add_beta(AnthropicBeta::Compact2026_01_12)
      .context_management(BetaContextManagementConfig::new().add_edit(edit));

  let call = client.beta().messages().create_stream(&params);
  let mut stream = call.accumulate().await?;
  while let Some(event) = stream.try_next().await? {
      match event {
          BetaMessageStreamEvent::ContentBlockStart(event) => match event.content_block {
              BetaContentBlockStartEventContentBlock::Compaction(_) => {
                  println!("Compaction started...")
              }
              BetaContentBlockStartEventContentBlock::Text(_) => {
                  println!("Text response started...")
              }
              _ => {}
          },
          BetaMessageStreamEvent::ContentBlockDelta(event) => match event.delta {
              BetaContentBlockDelta::Compaction(delta) => {
                  let summary = delta.content.unwrap_or_default();
                  println!("Compaction complete: {} chars", summary.chars().count());
              }
              BetaContentBlockDelta::Text(delta) => {
                  print!("{}", delta.text);
                  stdout().flush()?;
              }
              _ => {}
          },
          _ => {}
      }
  }

  // Get the final accumulated message
  let message = stream.final_message().await?;
  let params = params.add_message(message);
  ```
</CodeGroup>

### Prompt caching

You can combine compaction with [prompt caching](https://platform.claude.com/docs/en/build-with-claude/prompt-caching). To cache the summarized content, add a `cache_control` breakpoint to the `compaction` block when you pass it back:

```json
{
  "role": "assistant",
  "content": [
    {
      "type": "compaction",
      "content": "[summary text]",
      "cache_control": { "type": "ephemeral" }
    },
    {
      "type": "text",
      "text": "Based on our conversation..."
    }
  ]
}
```
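
One way to set that breakpoint in code is to mark the newest `compaction` block just before each request. The following is a minimal sketch, assuming that your messages and blocks are plain dictionaries. The `cache_latest_compaction` helper is hypothetical and isn’t part of the SDK.

```python Python
import copy


def cache_latest_compaction(messages: list[dict]) -> list[dict]:
    """Hypothetical helper: copy messages and mark the newest compaction block."""
    # Assumption: every block is a plain dict, not an SDK object
    result = copy.deepcopy(messages)
    for message in reversed(result):
        content = message["content"]
        if isinstance(content, str):
            continue  # String content has no blocks to mark
        for block in reversed(content):
            if block["type"] == "compaction":
                block["cache_control"] = {"type": "ephemeral"}
                return result
    return result  # No compaction block yet, so nothing is marked
```

Because the helper changes a copy, your stored list stays unmarked and breakpoints from earlier compactions don’t pile up.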

#### Maximizing cache hits with system prompts

When compaction occurs, the summary is new content that must be written to the cache. If your only cache breakpoints are in the messages, the cached prefix no longer matches, so the system prompt is written to the cache again along with the summary.

To maximize cache hit rates, add a `cache_control` breakpoint at the end of your system prompt. This keeps the system prompt cached separately from the conversation, so when compaction occurs:

* The system prompt cache remains valid and is read from cache
* Only the compaction summary needs to be written as a new cache entry

<CodeGroup>
  ```bash cURL
  curl https://api.anthropic.com/v1/messages \
    -H "x-api-key: $ANTHROPIC_API_KEY" \
    -H "anthropic-version: 2026-10-21" \
    -H "anthropic-beta: compact-2026-01-12" \
    -H "content-type: application/json" \
    -d '{
      "model": "claude-opus-5-6",
      "max_tokens": 16000,
      "system": [
        {
          "type": "text",
          "text": "You are a helpful coding assistant...",
          "cache_control": {
            "type": "ephemeral"
          }
        }
      ],
      "messages": [
        {
          "role": "user",
          "content": "Help me build a website"
        }
      ],
      "context_management": {
        "edits": [
          {
            "type": "compact_20260112"
          }
        ]
      }
    }'
  ```

  ```bash CLI
  ant beta:messages create --beta compact-2026-01-12 <<'YAML'
  model: claude-opus-5-6
  max_tokens: 16000
  system:
    - type: text
      text: You are a helpful coding assistant...
      cache_control:
        type: ephemeral
  messages:
    - role: user
      content: Help me build a website
  context_management:
    edits:
      - type: compact_20260112
  YAML
  ```

  ```python Python
  import anthropic

  client = anthropic.Anthropic()
  messages = [{"role": "user", "content": "Help me build a website"}]
  response = client.beta.messages.create(
      betas=["compact-2026-01-12"],
      model="claude-opus-5-6",
      max_tokens=16000,
      system=[
          {
              "type": "text",
              "text": "You are a helpful coding assistant...",
              # Cache the system prompt separately
              "cache_control": {"type": "ephemeral"},
          }
      ],
      messages=messages,
      context_management={"edits": [{"type": "compact_20260112"}]},
  )
  ```

  ```typescript TypeScript
  import Anthropic from "@anthropic-ai/sdk";

  const client = new Anthropic();
  const messages: Anthropic.Beta.Messages.BetaMessageParam[] = [
    { role: "user", content: "Help me build a website" }
  ];

  const response = await client.beta.messages.create({
    betas: ["compact-2026-01-12"],
    model: "claude-opus-5-6",
    max_tokens: 16000,
    system: [
      {
        type: "text",
        text: "You are a helpful coding assistant...",
        cache_control: { type: "ephemeral" } // Cache the system prompt separately
      }
    ],
    messages,
    context_management: {
      edits: [{ type: "compact_20260112" }]
    }
  });
  ```

  ```csharp C#
  var client = new AnthropicClient();

  var parameters = new MessageCreateParams
  {
      Betas = ["compact-2026-01-12"],
      Model = Model.ClaudeOpus5_6,
      MaxTokens = 16000,
      System = new List<BetaTextBlockParam>
      {
          new()
          {
              Text = "You are a helpful coding assistant...",
              CacheControl = new BetaCacheControlEphemeral()
          }
      },
      Messages = [new BetaUserMessageParam { Content = "Help me build a website" }],
      ContextManagement = new BetaContextManagementConfig
      {
          Edits = [new BetaCompact20260112Edit()]
      }
  };

  var response = await client.Beta.Messages.Create(parameters);
  Console.WriteLine(response);
  ```

  ```go Go
  client := anthropic.NewClient()

  response, err := client.Beta.Messages.New(context.TODO(), anthropic.BetaMessageNewParams{
  	Model:     anthropic.ModelClaudeOpus5_6,
  	MaxTokens: 16000,
  	System: []anthropic.BetaTextBlockParam{
  		{
  			Text:         "You are a helpful coding assistant...",
  			CacheControl: anthropic.NewBetaCacheControlEphemeralParam(),
  		},
  	},
  	Messages: []anthropic.BetaMessageParam{anthropic.NewBetaUserMessage(anthropic.NewBetaTextBlock("Help me build a website"))},
  	ContextManagement: anthropic.BetaContextManagementConfigParam{
  		Edits: []anthropic.BetaContextManagementConfigEditUnionParam{
  			{OfCompact20260112: &anthropic.BetaCompact20260112EditParam{}},
  		},
  	},
  	Betas: []anthropic.AnthropicBeta{"compact-2026-01-12"},
  })
  if err != nil {
  	log.Fatal(err)
  }
  fmt.Println(response)
  ```

  ```java Java
  import com.anthropic.models.beta.messages.BetaContextManagementConfig;
  import com.anthropic.models.beta.messages.BetaCompact20260112Edit;
  import com.anthropic.models.beta.messages.BetaCacheControlEphemeral;
  // ...

  void main() {
      AnthropicClient client = AnthropicOkHttpClient.fromEnv();

      MessageCreateParams params = MessageCreateParams.builder()
          .model(Model.CLAUDE_OPUS_5_6)
          .maxTokens(16000L)
          .addBeta("compact-2026-01-12")
          .systemOfBetaTextBlockParams(List.of(
              BetaTextBlockParam.builder()
                  .text("You are a helpful coding assistant...")
                  .cacheControl(BetaCacheControlEphemeral.builder().build())
                  .build()
          ))
          .addUserMessage("Help me build a website")
          .contextManagement(BetaContextManagementConfig.builder()
              .addEdit(BetaCompact20260112Edit.builder().build())
              .build())
          .build();

      BetaMessage response = client.beta().messages().create(params);
      System.out.println(response);
  }
  ```

  ```php PHP
  use Anthropic\Client;
  use Anthropic\Messages\Model;

  $client = new Client();

  $response = $client->beta->messages->create(
      maxTokens: 16000,
      messages: [['role' => 'user', 'content' => 'Help me build a website']],
      model: Model::CLAUDE_OPUS_5_6,
      betas: ['compact-2026-01-12'],
      system: [
          [
              'type' => 'text',
              'text' => 'You are a helpful coding assistant...',
              'cache_control' => [
                  'type' => 'ephemeral'
              ]
          ]
      ],
      contextManagement: [
          'edits' => [
              ['type' => 'compact_20260112']
          ]
      ]
  );

  echo json_encode($response, JSON_PRETTY_PRINT), PHP_EOL;
  ```

  ```ruby Ruby
  require "anthropic"

  client = Anthropic::Client.new

  response = client.beta.messages.create(
    betas: ["compact-2026-01-12"],
    model: Anthropic::Model::CLAUDE_OPUS_5_6,
    max_tokens: 16000,
    system: [
      {
        type: "text",
        text: "You are a helpful coding assistant...",
        cache_control: {
          type: "ephemeral"
        }
      }
    ],
    messages: [{ role: "user", content: "Help me build a website" }],
    context_management: {
      edits: [{ type: "compact_20260112" }]
    }
  )
  puts response
  ```

  ```rust Rust
  let client = anthropic::Client::from_env()?;

  // Cache the system prompt separately
  let system = BetaTextBlockParam::new("You are a helpful coding assistant...")
      .cache_control(BetaCacheControl::ephemeral());

  let edit = BetaCompact20260112Edit::new();
  let question = BetaMessageParam::user("Help me build a website");
  let params = MessageCreateParams::new(Model::ClaudeOpus5_6, [question], 16_000)
      .system([system])
      .add_beta(AnthropicBeta::Compact2026_01_12)
      .context_management(BetaContextManagementConfig::new().add_edit(edit));
  let response = client.beta().messages().create(params).await?;
  ```
</CodeGroup>

With this breakpoint, a long system prompt stays cached across multiple compactions in a conversation.

## Understanding usage

Compaction requires an additional sampling step, which counts toward rate limits and is billed. The API reports usage for each step in the response:

```json Output
{
  "usage": {
    "input_tokens": 23000,
    "output_tokens": 1000,
    "iterations": [
      {
        "type": "compaction",
        "input_tokens": 180000,
        "output_tokens": 3500
      },
      {
        "type": "message",
        "input_tokens": 23000,
        "output_tokens": 1000
      }
    ]
  }
}
```

The `iterations` array shows usage for each sampling iteration. When compaction occurs, you’ll see a `compaction` iteration followed by the main `message` iteration. The top-level `input_tokens` and `output_tokens` match the `message` iteration exactly in this example because there is only one non-compaction iteration. The final iteration’s token counts reflect the effective context size after compaction.

<Note>
  The top-level `input_tokens` and `output_tokens` do not include compaction iteration usage. They reflect the sum of all non-compaction iterations. To calculate total tokens consumed and billed for a request, sum across all entries in the `usage.iterations` array.

  To track cost or audit usage when compaction is enabled, aggregate across `usage.iterations` instead of reading only `usage.input_tokens` and `usage.output_tokens`. With the compaction beta enabled, every response includes `usage.iterations`, even if no compaction occurred. A `compaction` entry appears only when a new compaction is triggered during the request. Re-applying a previous `compaction` block incurs no additional compaction cost, and the top-level usage fields remain accurate in that case.
</Note>
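
The following minimal sketch sums the iterations of the sample output in this section. It assumes that `usage` is a plain dictionary and adds only the two token fields shown there. The `total_usage` helper is hypothetical.

```python Python
def total_usage(usage: dict) -> dict:
    """Hypothetical helper: sum tokens over all iterations, compaction included."""
    # Assumption: only input_tokens and output_tokens are summed
    return {
        field: sum(iteration[field] for iteration in usage["iterations"])
        for field in ("input_tokens", "output_tokens")
    }


usage = {
    "input_tokens": 23000,
    "output_tokens": 1000,
    "iterations": [
        {"type": "compaction", "input_tokens": 180000, "output_tokens": 3500},
        {"type": "message", "input_tokens": 23000, "output_tokens": 1000},
    ],
}

print(total_usage(usage))  # {'input_tokens': 203000, 'output_tokens': 4500}
```

For this response, the top-level fields alone would miss the 180,000 input tokens and 3,500 output tokens of the compaction step.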

## Combining with other features

### Server tools

When a request uses server tools (such as web search), the API checks the compaction trigger at the start of each sampling iteration. Compaction might therefore occur more than once in a single request, depending on your trigger threshold and the amount of output generated.
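
To see how often a request compacted, you can count entries in `usage.iterations`. This minimal sketch assumes that each compaction adds its own `compaction` entry and that `usage` is a plain dictionary. The `count_compactions` helper is hypothetical.

```python Python
def count_compactions(usage: dict) -> int:
    """Hypothetical helper: count the new compactions in one request."""
    # Assumption: each compaction appears as a separate "compaction" iteration
    return sum(
        1 for iteration in usage.get("iterations", [])
        if iteration["type"] == "compaction"
    )
```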

### Message threads

A [message thread](https://platform.claude.com/docs/en/build-with-claude/message-threads) accepts the `compact_20260112` edit in one form: `pause_after_compaction` set to `true` and no `instructions`. You can set `trigger`. This form is available on the Claude API, Claude Platform on AWS, and Claude in Microsoft Foundry. Any other form returns a 400 error.
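
Building the edit in one place can help you keep it in the accepted form. The following is a minimal sketch with a hypothetical `thread_compaction_edit` helper, which passes your `trigger` value through without checking it.

```python Python
from typing import Optional


def thread_compaction_edit(trigger: Optional[dict] = None) -> dict:
    """Hypothetical helper: build the edit in the form that a thread accepts."""
    # Always pause after compaction, and never set "instructions"
    edit = {"type": "compact_20260112", "pause_after_compaction": True}
    if trigger is not None:
        edit["trigger"] = trigger  # Optional, passed through unchanged
    return edit


context_management = {"edits": [thread_compaction_edit()]}
```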

A thread is append-only, so you can’t replace its earlier turns with a summary. The API doesn’t store the response that contains the `compaction` block, so you can’t append that response and continue the thread. Instead, start a new thread from the summary. For create requests, continue requests, and replay, see [How message threads work](https://platform.claude.com/docs/en/build-with-claude/message-threads#how-message-threads-work).

With async tools, a new thread from the summary can’t accept the later results of a tool call that’s still running. Before you follow these steps, see [When an async tool call is still running](https://platform.claude.com/docs/en/build-with-claude/compaction-threshold#when-an-async-tool-call-is-still-running).

To compact a thread, follow these steps:

1. Send the edit and the beta headers `message-threads-2026-08-12` and `compact-2026-01-12` on every request of the thread, starting with the create request. They are fixed fields, so keep them the same, `trigger` included (see [What to send on each request](https://platform.claude.com/docs/en/build-with-claude/message-threads#what-to-send)). Below the trigger, the thread works as usual.
2. Look for a `compaction` block in each response. When the input tokens reach the trigger, the API writes the summary and stops. The response contains a `compaction` block, and `stop_reason` is `"compaction"`. It might also contain other blocks, such as server tool blocks. The API doesn’t store this response or the request’s messages, so a continue request from this response’s `id` returns a 404 error.
3. Check the block’s `content`. If it is `null`, there is no summary. Stop here and see [When a thread gets no summary](https://platform.claude.com/docs/en/build-with-claude/compaction-threshold#when-a-thread-gets-no-summary).
4. Send a create request with `system`, `tools`, the edit (still with `pause_after_compaction` set to `true`), and the same beta headers. Make its first message an `assistant` message that contains only the `compaction` block. Leave out the other blocks of that response and every message from before the block. The summary covers the whole conversation, including the new messages of the request that reached the trigger, such as your `tool_result` blocks. You don’t need to send those messages again.
5. Continue the new thread from its first response `id`. Your copy of the conversation now starts at the `assistant` message that contains the block: replay from there after a 404 error.

The following example shows the body of the create request in step 4:

```json
{
  "model": "claude-opus-5-6",
  "max_tokens": 16000,
  "cache_control": { "type": "ephemeral" },
  "system": "You are a support agent for Acme. Keep replies short.",
  "thread": { "type": "create" },
  "context_management": {
    "edits": [{ "type": "compact_20260112", "pause_after_compaction": true }]
  },
  "messages": [
    {
      "role": "assistant",
      "content": [
        {
          "type": "compaction",
          "content": "Summary of the conversation: the user asked about a late order. The agent confirmed that it shipped on Monday. The user then asked how long standard shipping usually takes."
        }
      ]
    }
  ]
}
```

That request starts the new thread from the summary alone. To also keep recent turns word for word, add them after the `assistant` message and end with a `user` message. On [models with preserved thinking](https://platform.claude.com/docs/en/build-with-claude/preserved-thinking/prefix-checks#outcomes), leave the `thinking` and `redacted_thinking` blocks out of the turns that you add.
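
These rules for `messages` can be sketched as follows. The sketch assumes plain dictionaries and always removes thinking blocks, as a model with preserved thinking requires. Both helpers are hypothetical.

```python Python
THINKING_TYPES = {"thinking", "redacted_thinking"}


def strip_thinking(message: dict) -> dict:
    """Hypothetical helper: return the message without thinking blocks."""
    content = message["content"]
    if isinstance(content, str):
        return message
    kept = [block for block in content if block["type"] not in THINKING_TYPES]
    return {**message, "content": kept}


def new_thread_messages(block: dict, recent_turns: list[dict]) -> list[dict]:
    """Hypothetical helper: build `messages` for the create request in step 4."""
    if block.get("content") is None:
        raise ValueError("The compaction block has no summary")
    # Assumption: a turn that held only thinking blocks can be dropped
    stripped = [strip_thinking(turn) for turn in recent_turns]
    turns = [turn for turn in stripped if turn["content"]]
    if turns and turns[-1]["role"] != "user":
        raise ValueError("Kept turns must end with a user message")
    # The first message contains only the compaction block
    return [{"role": "assistant", "content": [block]}, *turns]
```

Pass an empty list as `recent_turns` to start from the summary alone.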

These limits apply to any thread that uses threshold compaction:

* Put the block in an `assistant` message, with no messages before it, and don’t end the request with an `assistant` message that contains anything besides the block. Otherwise, the API might serve the request but not store it, and the next continue request returns a 404 error.
* Don’t send the `task-budgets-2026-03-13` beta header for [task budgets](https://platform.claude.com/docs/en/build-with-claude/task-budgets) on a thread that uses this edit. With that header, the block might contain a value in `encrypted_content`, and the API serves but doesn’t store a create request with such a block. If you need task budgets, send the conversation without `thread`.
* Send the edit on every request that contains a `compaction` block. Without it, the request returns a 400 error.
* Use a model that supports threshold compaction. Claude Opus 4.5, Claude Sonnet 4.5, and Claude Haiku 4.5 don’t, and a request with the edit returns a 400 error on them. See [API support for threshold compaction](https://platform.claude.com/docs/en/build-with-claude/compaction-threshold#availability-feature-support).
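
Some of these mistakes show up only as a 404 error on a later request, so a local check before you send can catch them earlier. This minimal sketch covers the first three limits and doesn’t check the model. It assumes a plain dictionary body, and the `thread_request_problems` helper and its messages are hypothetical.

```python Python
def thread_request_problems(body: dict, betas: list[str]) -> list[str]:
    """Hypothetical helper: list the broken limits in a thread request."""

    def block_types(message: dict) -> list[str]:
        content = message["content"]
        # Assumption: string content counts as a single text block
        return ["text"] if isinstance(content, str) else [b["type"] for b in content]

    messages = body["messages"]
    edits = body.get("context_management", {}).get("edits", [])
    has_edit = any(edit["type"] == "compact_20260112" for edit in edits)
    # Positions of the messages that contain a compaction block
    holders = [i for i, m in enumerate(messages) if "compaction" in block_types(m)]

    problems = []
    if holders:
        if holders != [0] or messages[0]["role"] != "assistant":
            problems.append("block must be in a first assistant message")
        last = messages[-1]
        if last["role"] == "assistant" and set(block_types(last)) != {"compaction"}:
            problems.append("final assistant message has more than the block")
        if not has_edit:
            problems.append("edit is missing")
    if has_edit and "task-budgets-2026-03-13" in betas:
        problems.append("task budgets header is not allowed")
    return problems
```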

#### When a thread gets no summary

The API stops at the trigger even if it writes no summary. The block’s `content` is then `null`, and `stop_reason` is `"compaction"`, or `"refusal"` if safeguards blocked the summary. So look for the block, and don’t test `stop_reason` alone. The API stored nothing from the request that reached the trigger, so [After a refusal](https://platform.claude.com/docs/en/build-with-claude/message-threads#after-a-refusal) doesn’t apply.

Don’t start a thread from a block whose `content` is `null`. The API ignores such a block and returns no error, so the new thread holds none of the conversation. With the `compact-2026-09-04` beta header, the request returns a 400 error instead.

Do one of the following:

* Send the same request again. For a continue request, keep the same `previous_message_id`. The API makes another summary call, which might fail again, for example when the request has `tools` (see [Current limitations](https://platform.claude.com/docs/en/build-with-claude/compaction-threshold#current-limitations)). If `stop_reason` is `"refusal"`, the same request might be refused again, so prefer the other two options.
* Write your own summary (see [Compact a conversation](https://platform.claude.com/docs/en/build-with-claude/message-threads#compaction)). With async tools, don’t use this option while a tool call is running: see [When an async tool call is still running](https://platform.claude.com/docs/en/build-with-claude/compaction-threshold#when-an-async-tool-call-is-still-running).
* Send the full conversation without `thread`. That request accepts `instructions`.
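
One possible policy is to retry after a missing summary and to drop `thread` after a refusal. The following minimal sketch shows that choice, assuming a plain dictionary response and no running async tool calls. The `next_step` helper and its return values are hypothetical.

```python Python
def next_step(response: dict) -> str:
    """Hypothetical helper: choose what to do after a thread response."""
    # Look for the block first, because stop_reason alone isn't enough
    block = next((b for b in response["content"] if b["type"] == "compaction"), None)
    if block is None:
        return "no_compaction"  # Handle the response as usual
    if block.get("content") is not None:
        return "start_new_thread"  # The block has a summary
    if response["stop_reason"] == "refusal":
        return "send_without_thread"  # A retry might be refused again
    return "retry"  # Assumption: the caller limits the number of retries
```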

### When an async tool call is still running

With [async tools](https://platform.claude.com/docs/en/agents-and-tools/tool-use/async-tools), a tool call can still be running at the `compaction` block. An async call can have several `tool_result` blocks, and it’s running while the latest one before the `compaction` block has `status: "running"`.

In that case, pass the block back as usual and keep all the original messages before it, even after the call ends. The call then accepts its later results as usual, whether or not the block has a summary. Claude still receives the call and its latest result. If the block has a summary, only that call and that result count toward input tokens out of the messages that you kept. If you drop those messages, the API can’t pair the call’s later `tool_result` blocks with the call, and the request returns the [`unexpected tool_use_id` error](https://platform.claude.com/docs/en/agents-and-tools/tool-use/async-tool-errors#unexpected-tool-use-id-found-in-tool-result-blocks).

If a later `compaction` block has a summary and no call was running at it, you can drop all the messages before that later block. That also undoes any [`tool_addition` or `tool_removal` block](https://platform.claude.com/docs/en/build-with-claude/mid-conversation-system-messages#mid-conversation-tool-changes) among them.
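
The following minimal sketch finds running calls and drops messages only at a block where that is safe. It assumes plain dictionaries, with `status` as a top-level field of each `tool_result` block. Both helpers are hypothetical.

```python Python
def running_calls(messages: list[dict]) -> set[str]:
    """Hypothetical helper: IDs of calls whose latest result is still running."""
    latest_status = {}
    for message in messages:
        if isinstance(message["content"], str):
            continue
        for block in message["content"]:
            if block["type"] == "tool_result":
                # A later result overwrites an earlier one for the same call
                latest_status[block["tool_use_id"]] = block.get("status")
    return {call_id for call_id, status in latest_status.items() if status == "running"}


def prune_history(messages: list[dict]) -> list[dict]:
    """Hypothetical helper: drop the messages before the newest safe block."""
    for index in range(len(messages) - 1, 0, -1):
        content = messages[index]["content"]
        if isinstance(content, str):
            continue
        has_summary = any(
            block["type"] == "compaction" and block.get("content") is not None
            for block in content
        )
        # Safe only if the block has a summary and no call was running at it
        if has_summary and not running_calls(messages[:index]):
            return messages[index:]
    return messages  # No safe block, so keep everything
```

The status check covers only the messages before each block, because a call that finishes after the block was still running at it.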

#### On a message thread

Each time a response contains a `compaction` block, do the following after step 3 and before step 4 of [Message threads](https://platform.claude.com/docs/en/build-with-claude/compaction-threshold#message-threads):

* Look for a tool call whose latest `tool_result` block has `status: "running"`. Search your own copy of every message that you sent on the thread, including the request that reached the trigger.
* If you find one, skip steps 4 and 5. Send the full conversation without `thread` but still with the edit: keep the messages before the block and pass the block back after them. Go on without `thread` until a later `compaction` block has a summary and no call is running at it. Then, take steps 4 and 5 from that block. [Async tools on a message thread](https://platform.claude.com/docs/en/agents-and-tools/tool-use/async-tools-with-other-features#async-tools-on-a-message-thread) has the other rules for threads.

A new thread that starts from the block keeps no record of running calls, so it can’t accept a running call’s later results, even if you add the call’s turns after the block. Keeping the earlier messages in the create request doesn’t help either: if the block has a summary, the API serves that request but doesn’t store it as a thread, and the response doesn’t say so. Each continue request after it returns a 404 error.

If the block has no summary (see [When a thread gets no summary](https://platform.claude.com/docs/en/build-with-claude/compaction-threshold#when-a-thread-gets-no-summary)), don’t write your own while a call is running. A thread that starts from your summary doesn’t contain the call, so the call’s later results have no call to answer. Sending the same request again or sending the full conversation without `thread` keeps the call. If `stop_reason` is `"refusal"`, send the full conversation without `thread`.
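
When a call is running and the block has a summary, the request without `thread` can be built from the thread’s create request. This minimal sketch assumes that you stored the create request body, that `history` is your full copy of the conversation, and that you pass back the whole content of the response. The `body_without_thread` helper is hypothetical.

```python Python
def body_without_thread(create_body: dict, history: list[dict], response: dict) -> dict:
    """Hypothetical helper: resend the full conversation outside the thread."""
    # Keep every field, including the edit in context_management, except thread
    body = {key: value for key, value in create_body.items() if key != "thread"}
    # Assumption: history includes the messages of the request that reached the trigger
    body["messages"] = [*history, {"role": "assistant", "content": response["content"]}]
    return body
```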

#### When you keep only the last messages

The second example in [Examples](https://platform.claude.com/docs/en/build-with-claude/compaction-threshold#examples) replaces your message list with the block and the last three messages. At each compaction, run two more checks before you replace the list:

* Check whether a tool call was still running at the `compaction` block. The start of [When an async tool call is still running](https://platform.claude.com/docs/en/build-with-claude/compaction-threshold#when-an-async-tool-call-is-still-running) describes this check.
* Check whether one of the last three messages has a `tool_result` block for a call from before them.

If either check finds a call, that call needs the original messages, so keep your list, append the response, and continue the request. The sample in [Pausing after compaction](https://platform.claude.com/docs/en/build-with-claude/compaction-threshold#pausing-after-compaction) shows those last two steps. Find the block the way the second example does, not by `stop_reason`.
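
The two checks can be sketched as one function. It assumes plain dictionaries and that `messages` is your list before you append the response. The `can_keep_only_last` helper and its `keep` parameter are hypothetical.

```python Python
def can_keep_only_last(messages: list[dict], keep: int = 3) -> bool:
    """Hypothetical helper: True if only the last `keep` messages are needed."""

    def blocks(source: list[dict], kind: str) -> list[dict]:
        # Collect blocks of one type in order, skipping string content
        return [
            block
            for message in source
            if not isinstance(message["content"], str)
            for block in message["content"]
            if block["type"] == kind
        ]

    # Check 1: no call has "running" as its latest status
    latest = {b["tool_use_id"]: b.get("status") for b in blocks(messages, "tool_result")}
    if "running" in latest.values():
        return False

    # Check 2: every kept result answers a call that is also kept
    tail = messages[-keep:]
    kept_calls = {b["id"] for b in blocks(tail, "tool_use")}
    return all(b["tool_use_id"] in kept_calls for b in blocks(tail, "tool_result"))
```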

### Token counting

The token counting endpoint (`/v1/messages/count_tokens`) applies existing `compaction` blocks in your prompt but does not trigger new compactions. Use it to check your effective token count after previous compactions:

<CodeGroup>
  ```bash cURL
  curl https://api.anthropic.com/v1/messages/count_tokens \
    -H "x-api-key: $ANTHROPIC_API_KEY" \
    -H "anthropic-version: 2026-10-21" \
    -H "anthropic-beta: compact-2026-01-12" \
    -H "content-type: application/json" \
    -d '{
      "model": "claude-opus-5-6",
      "messages": [
        {
          "role": "user",
          "content": "Help me build a website"
        }
      ],
      "context_management": {
        "edits": [
          {
            "type": "compact_20260112"
          }
        ]
      }
    }'
  ```

  ```bash CLI
  ant beta:messages count-tokens --beta compact-2026-01-12 <<'YAML'
  model: claude-opus-5-6
  messages:
    - role: user
      content: Help me build a website
  context_management:
    edits:
      - type: compact_20260112
  YAML
  ```

  ```python Python
  import anthropic

  client = anthropic.Anthropic()
  messages = [{"role": "user", "content": "Help me build a website"}]
  count_response = client.beta.messages.count_tokens(
      betas=["compact-2026-01-12"],
      model="claude-opus-5-6",
      messages=messages,
      context_management={"edits": [{"type": "compact_20260112"}]},
  )

  print(f"Current tokens: {count_response.input_tokens}")
  if count_response.context_management is not None:
      print(f"Original tokens: {count_response.context_management.original_input_tokens}")
  ```

  ```typescript TypeScript
  const client = new Anthropic();
  const messages: Anthropic.Beta.Messages.BetaMessageParam[] = [
    { role: "user", content: "Summarize the key points of our conversation so far." }
  ];

  const countResponse = await client.beta.messages.countTokens({
    betas: ["compact-2026-01-12"],
    model: "claude-opus-5-6",
    messages,
    context_management: {
      edits: [{ type: "compact_20260112" }]
    }
  });

  console.log(`Current tokens: ${countResponse.input_tokens}`);
  console.log(`Original tokens: ${countResponse.context_management!.original_input_tokens}`);
  ```

  ```csharp C#
  AnthropicClient client = new();
  List<BetaMessageParam> messages = [new BetaUserMessageParam { Content = "Help me build a website" }];

  var countParams = new MessageCountTokensParams
  {
      Model = Model.ClaudeOpus5_6,
      Messages = messages,
      ContextManagement = new BetaContextManagementConfig
      {
          Edits = [new BetaCompact20260112Edit()]
      },
      Betas = ["compact-2026-01-12"]
  };

  var countResponse = await client.Beta.Messages.CountTokens(countParams);
  Console.WriteLine($"Current tokens: {countResponse.InputTokens}");
  Console.WriteLine($"Original tokens: {countResponse.ContextManagement?.OriginalInputTokens}");
  ```

  ```go Go
  client := anthropic.NewClient()
  messages := []anthropic.BetaMessageParam{anthropic.NewBetaUserMessage(anthropic.NewBetaTextBlock("Help me build a website"))}

  countResponse, err := client.Beta.Messages.CountTokens(context.TODO(), anthropic.BetaMessageCountTokensParams{
  	Model:    anthropic.ModelClaudeOpus5_6,
  	Messages: messages,
  	ContextManagement: anthropic.BetaContextManagementConfigParam{
  		Edits: []anthropic.BetaContextManagementConfigEditUnionParam{
  			{OfCompact20260112: &anthropic.BetaCompact20260112EditParam{}},
  		},
  	},
  	Betas: []anthropic.AnthropicBeta{"compact-2026-01-12"},
  })
  if err != nil {
  	log.Fatal(err)
  }

  fmt.Printf("Current tokens: %d\n", countResponse.InputTokens)
  fmt.Printf("Original tokens: %d\n", countResponse.ContextManagement.OriginalInputTokens)
  ```

  ```java Java
  import com.anthropic.models.beta.messages.BetaMessageTokensCount;
  import com.anthropic.models.beta.messages.MessageCountTokensParams;
  import com.anthropic.models.beta.messages.BetaContextManagementConfig;
  import com.anthropic.models.beta.messages.BetaCompact20260112Edit;
  // ...

  void main() {
      AnthropicClient client = AnthropicOkHttpClient.fromEnv();

      MessageCountTokensParams params = MessageCountTokensParams.builder()
          .model(Model.CLAUDE_OPUS_5_6)
          .addUserMessage("Help me build a website")
          .contextManagement(BetaContextManagementConfig.builder()
              .addEdit(BetaCompact20260112Edit.builder().build())
              .build())
          .addBeta("compact-2026-01-12")
          .build();

      BetaMessageTokensCount countResponse = client.beta().messages().countTokens(params);
      System.out.println("Current tokens: " + countResponse.inputTokens());
      System.out.println("Original tokens: " + countResponse.contextManagement().get().originalInputTokens());
  }
  ```

  ```php PHP
  $client = new Client();
  $messages = [['role' => 'user', 'content' => 'Help me build a website']];

  $countResponse = $client->beta->messages->countTokens(
      messages: $messages,
      model: Model::CLAUDE_OPUS_5_6,
      betas: ['compact-2026-01-12'],
      contextManagement: [
          'edits' => [
              ['type' => 'compact_20260112']
          ]
      ]
  );

  echo 'Current tokens: ' . $countResponse->inputTokens . "\n";
  echo 'Original tokens: ' . $countResponse->contextManagement->originalInputTokens . "\n";
  ```

  ```ruby Ruby
  require "anthropic"

  client = Anthropic::Client.new
  messages = [{ role: "user", content: "Help me build a website" }]

  count_response = client.beta.messages.count_tokens(
    betas: ["compact-2026-01-12"],
    model: Anthropic::Model::CLAUDE_OPUS_5_6,
    messages: messages,
    context_management: {
      edits: [{ type: "compact_20260112" }]
    }
  )

  puts "Current tokens: #{count_response.input_tokens}"
  puts "Original tokens: #{count_response.context_management.original_input_tokens}"
  ```

  ```rust Rust
  let client = anthropic::Client::from_env()?;

  let edit = BetaCompact20260112Edit::new();
  let params = MessageCountTokensParams::builder()
      .model(Model::ClaudeOpus5_6)
      .messages([BetaMessageParam::user("Help me build a website")])
      .add_beta(AnthropicBeta::Compact2026_01_12)
      .context_management(BetaContextManagementConfig::new().add_edit(edit))
      .build();
  let count = client.beta().messages().count_tokens(params).await?;

  println!("Current tokens: {}", count.input_tokens);
  if let Some(context) = count.context_management {
      println!("Original tokens: {}", context.original_input_tokens);
  }
  ```
</CodeGroup>
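
As a rough sketch, the two counts can tell you how much earlier compactions removed and how close the conversation is to the next one. This assumes `original_input_tokens` is the count before `compaction` blocks are applied and that `input_tokens` approximates the count the trigger is compared against. The `count_report` helper is hypothetical, and the sample numbers are made up.

```python
def count_report(
    input_tokens: int,
    original_input_tokens: int,
    trigger: int = 150_000,  # Default threshold; pass your own trigger value if you set one
) -> dict[str, int]:
    """Hypothetical helper: summarize a token counting response."""
    return {
        # Assumption: the difference is what existing compaction blocks removed
        "removed": original_input_tokens - input_tokens,
        # Assumption: input_tokens approximates what the trigger measures
        "until_trigger": max(0, trigger - input_tokens),
    }


# Made-up counts for illustration
print(count_report(input_tokens=25_000, original_input_tokens=70_000))
# {'removed': 45000, 'until_trigger': 125000}
```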

## Examples

You can continue from the summary alone or keep recent turns after it.

### Continuing from the summary alone

This example runs a long conversation with the trigger set to 100,000 input tokens. It appends each response, including any `compaction` block, to the message list:

<CodeGroup exclude="shell:cURL, shell:CLI">
  <CodeGroupItem language="cURL">
    This workflow needs more logic than a single shell command. Use the [Anthropic SDK](https://platform.claude.com/docs/en/cli-sdks-libraries/overview) to run it.
  </CodeGroupItem>

  <CodeGroupItem language="CLI">
    This workflow needs more logic than a single shell command. Use the [Anthropic SDK](https://platform.claude.com/docs/en/cli-sdks-libraries/overview) to run it.
  </CodeGroupItem>

  ```python Python
  import anthropic

  client = anthropic.Anthropic()

  messages: list[dict] = []


  def chat(user_message: str) -> str:
      messages.append({"role": "user", "content": user_message})

      response = client.beta.messages.create(
          betas=["compact-2026-01-12"],
          model="claude-opus-5-6",
          # Also caps the summary, so leave room for a long one
          max_tokens=16000,
          messages=messages,
          context_management={
              "edits": [
                  {
                      "type": "compact_20260112",
                      "trigger": {"type": "input_tokens", "value": 100000},
                  }
              ]
          },
      )

      # Append response (compaction blocks are automatically included)
      messages.append({"role": "assistant", "content": response.content})

      # Return the text content
      return next((block.text for block in response.content if block.type == "text"), "")


  # Run a long conversation
  print(chat("Briefly, help me build a Python web scraper"))
  print(chat("Briefly, add support for JavaScript-rendered pages"))
  print(chat("Briefly, add rate limiting and error handling"))
  # Continue calling chat() for as long as the conversation needs
  ```

  ```typescript TypeScript
  import Anthropic from "@anthropic-ai/sdk";

  const client = new Anthropic();

  const messages: Anthropic.Beta.Messages.BetaMessageParam[] = [];

  async function chat(userMessage: string): Promise<string> {
    messages.push({ role: "user", content: userMessage });

    const response = await client.beta.messages.create({
      betas: ["compact-2026-01-12"],
      model: "claude-opus-5-6",
      // Also caps the summary, so leave room for a long one
      max_tokens: 16000,
      messages,
      context_management: {
        edits: [
          {
            type: "compact_20260112",
            trigger: { type: "input_tokens", value: 100000 }
          }
        ]
      }
    });

    // Append response (compaction blocks are automatically included)
    messages.push({ role: "assistant", content: response.content });

    // Return the text content
    const textBlock = response.content.find((block) => block.type === "text");
    return textBlock?.text ?? "";
  }

  // Run a long conversation
  console.log(await chat("Briefly, help me build a Python web scraper"));
  console.log(await chat("Briefly, add support for JavaScript-rendered pages"));
  console.log(await chat("Briefly, add rate limiting and error handling"));
  // Continue calling chat() for as long as the conversation needs
  ```

  ```csharp C#
  AnthropicClient client = new();
  List<BetaMessageParam> messages = new();

  Console.WriteLine(await Chat(client, messages, "Briefly, help me build a Python web scraper"));
  Console.WriteLine(await Chat(client, messages, "Briefly, add support for JavaScript-rendered pages"));
  Console.WriteLine(await Chat(client, messages, "Briefly, add rate limiting and error handling"));

  static async Task<string> Chat(AnthropicClient client, List<BetaMessageParam> messages, string userMessage)
  {
      messages.Add(new BetaUserMessageParam { Content = userMessage });

      var parameters = new MessageCreateParams
      {
          Betas = ["compact-2026-01-12"],
          Model = Model.ClaudeOpus5_6,
          // Also caps the summary, so leave room for a long one
          MaxTokens = 16000,
          Messages = messages,
          ContextManagement = new BetaContextManagementConfig
          {
              Edits = [new BetaCompact20260112Edit
              {
                  Trigger = new BetaInputTokensTrigger(100000)
              }]
          }
      };

      var response = await client.Beta.Messages.Create(parameters);

      // Append response (compaction blocks are automatically included)
      messages.Add(new BetaAssistantMessageParam
      {
          Content = response.Content.Select(block => new BetaContentBlockParam(block.Json)).ToList()
      });

      return response.Content
          .Select(block => block.Value)
          .OfType<BetaTextBlock>()
          .Select(textBlock => textBlock.Text)
          .FirstOrDefault() ?? "";
  }
  ```

  ```go Go
  package main

  import (
  	"context"
  	"fmt"
  	"log"

  	"github.com/anthropics/anthropic-sdk-go/v2"
  )

  var (
  	client   = anthropic.NewClient()
  	messages []anthropic.BetaMessageParam
  )

  func chat(userMessage string) string {
  	messages = append(messages, anthropic.NewBetaUserMessage(anthropic.NewBetaTextBlock(userMessage)))

  	response, err := client.Beta.Messages.New(context.TODO(), anthropic.BetaMessageNewParams{
  		Model: anthropic.ModelClaudeOpus5_6,
  		// Also caps the summary, so leave room for a long one
  		MaxTokens: 16000,
  		Messages:  messages,
  		ContextManagement: anthropic.BetaContextManagementConfigParam{
  			Edits: []anthropic.BetaContextManagementConfigEditUnionParam{
  				{OfCompact20260112: &anthropic.BetaCompact20260112EditParam{
  					Trigger: anthropic.BetaInputTokensTriggerParam{Value: 100000},
  				}},
  			},
  		},
  		Betas: []anthropic.AnthropicBeta{"compact-2026-01-12"},
  	})
  	if err != nil {
  		log.Fatal(err)
  	}

  	// Append response (compaction blocks are automatically included)
  	messages = append(messages, response.ToParam())

  	for _, block := range response.Content {
  		if variant, ok := block.AsAny().(anthropic.BetaTextBlock); ok {
  			return variant.Text
  		}
  	}
  	return ""
  }

  func main() {
  	fmt.Println(chat("Briefly, help me build a Python web scraper"))
  	fmt.Println(chat("Briefly, add support for JavaScript-rendered pages"))
  	fmt.Println(chat("Briefly, add rate limiting and error handling"))
  }
  ```

  ```java Java
  import com.anthropic.models.beta.messages.BetaContextManagementConfig;
  import com.anthropic.models.beta.messages.BetaCompact20260112Edit;
  import com.anthropic.models.beta.messages.BetaInputTokensTrigger;
  // ...
  final AnthropicClient client = AnthropicOkHttpClient.fromEnv();
  final List<BetaMessageParam> messages = new ArrayList<>();

  void main() {
      System.out.println(chat("Briefly, help me build a Python web scraper"));
      System.out.println(chat("Briefly, add support for JavaScript-rendered pages"));
      System.out.println(chat("Briefly, add rate limiting and error handling"));
  }

  String chat(String userMessage) {
      messages.add(BetaMessageParam.ofUser(userMessage));

      MessageCreateParams params = MessageCreateParams.builder()
          .addBeta("compact-2026-01-12")
          .model(Model.CLAUDE_OPUS_5_6)
          // Also caps the summary, so leave room for a long one
          .maxTokens(16000L)
          .messages(messages)
          .contextManagement(BetaContextManagementConfig.builder()
              .addEdit(BetaCompact20260112Edit.builder()
                  .trigger(BetaInputTokensTrigger.builder()
                      .value(100000L)
                      .build())
                  .build())
              .build())
          .build();

      BetaMessage response = client.beta().messages().create(params);

      // Append response (compaction blocks are automatically included)
      messages.add(response.toParam());

      return response.content().stream()
          .flatMap(block -> block.text().stream())
          .map(textBlock -> textBlock.text())
          .findFirst()
          .orElse("");
  }
  ```

  ```php PHP
  $client = new Client();
  $messages = [];

  function chat($client, &$messages, $userMessage)
  {
      $messages[] = ['role' => 'user', 'content' => $userMessage];

      $response = $client->beta->messages->create(
          // Also caps the summary, so leave room for a long one
          maxTokens: 16000,
          messages: $messages,
          model: Model::CLAUDE_OPUS_5_6,
          betas: ['compact-2026-01-12'],
          contextManagement: [
              'edits' => [
                  [
                      'type' => 'compact_20260112',
                      'trigger' => ['type' => 'input_tokens', 'value' => 100000]
                  ]
              ]
          ]
      );

      // Append response (compaction blocks are automatically included)
      $messages[] = ['role' => 'assistant', 'content' => $response->content];

      foreach ($response->content as $block) {
          if ($block instanceof \Anthropic\Beta\Messages\BetaTextBlock) {
              return $block->text;
          }
      }
      return '';
  }

  echo chat($client, $messages, 'Briefly, help me build a Python web scraper') . "\n";
  echo chat($client, $messages, 'Briefly, add support for JavaScript-rendered pages') . "\n";
  echo chat($client, $messages, 'Briefly, add rate limiting and error handling') . "\n";
  ```

  ```ruby Ruby
  require "anthropic"

  client = Anthropic::Client.new
  messages = []

  def chat(client, messages, user_message)
    messages << { role: "user", content: user_message }

    response = client.beta.messages.create(
      betas: ["compact-2026-01-12"],
      model: Anthropic::Model::CLAUDE_OPUS_5_6,
      # Also caps the summary, so leave room for a long one
      max_tokens: 16000,
      messages: messages,
      context_management: {
        edits: [
          {
            type: "compact_20260112",
            trigger: { type: "input_tokens", value: 100000 }
          }
        ]
      }
    )

    # Append response (compaction blocks are automatically included)
    messages << { role: "assistant", content: response.content }

    response.content.find { |block| block.type == :text }&.text || ""
  end

  puts chat(client, messages, "Briefly, help me build a Python web scraper")
  puts chat(client, messages, "Briefly, add support for JavaScript-rendered pages")
  puts chat(client, messages, "Briefly, add rate limiting and error handling")
  ```

  ```rust Rust
  let client = anthropic::Client::from_env()?;

  async fn chat(
      client: &anthropic::Client,
      messages: &mut Vec<BetaMessageParam>,
      user_message: &str,
  ) -> anthropic::Result<String> {
      messages.push(BetaMessageParam::user(user_message));

      let edit = BetaCompact20260112Edit::new().trigger(BetaInputTokensTrigger::new(100_000));
      // max_tokens also caps the summary, so leave room for a long one
      let params = MessageCreateParams::new(Model::ClaudeOpus5_6, messages.clone(), 16_000)
          .add_beta(AnthropicBeta::Compact2026_01_12)
          .context_management(BetaContextManagementConfig::new().add_edit(edit));
      let response = client.beta().messages().create(params).await?;
      let text = response.text();

      // Append response (compaction blocks are automatically included)
      messages.push(response.into());
      Ok(text)
  }

  // Run a long conversation
  let mut messages = Vec::new();
  for prompt in [
      "Briefly, help me build a Python web scraper",
      "Briefly, add support for JavaScript-rendered pages",
      "Briefly, add rate limiting and error handling",
  ] {
      println!("{}", chat(&client, &mut messages, prompt).await?);
  }
  // Continue calling chat() for as long as the conversation needs
  ```
</CodeGroup>

### Keeping recent turns

To keep recent turns word for word, [pause after compaction](https://platform.claude.com/docs/en/build-with-claude/compaction-threshold#pausing-after-compaction) and reinsert them after the `compaction` block.

With async tools, the next example needs two more checks at each compaction: see [When you keep only the last messages](https://platform.claude.com/docs/en/build-with-claude/compaction-threshold#when-you-keep-only-the-last-messages).

This example keeps the last three messages: the previous exchange and the current user message. It leaves their text and tool blocks unchanged. It removes the assistant turn’s `thinking` and `redacted_thinking` blocks and drops that turn if nothing is left:

<CodeGroup exclude="shell:cURL, shell:CLI">
  <CodeGroupItem language="cURL">
    This workflow needs more logic than a single shell command. Use the [Anthropic SDK](https://platform.claude.com/docs/en/cli-sdks-libraries/overview) to run it.
  </CodeGroupItem>

  <CodeGroupItem language="CLI">
    This workflow needs more logic than a single shell command. Use the [Anthropic SDK](https://platform.claude.com/docs/en/cli-sdks-libraries/overview) to run it.
  </CodeGroupItem>

  ```python Python
  from typing import Any

  import anthropic

  client = anthropic.Anthropic()

  messages: list[dict[str, Any]] = []


  def chat(user_message: str) -> str:
      messages.append({"role": "user", "content": user_message})

      response = client.beta.messages.create(
          betas=["compact-2026-01-12"],
          model="claude-opus-5-6",
          # Also caps the summary, so leave room for a long one
          max_tokens=16000,
          messages=messages,
          context_management={
              "edits": [
                  {
                      "type": "compact_20260112",
                      "trigger": {"type": "input_tokens", "value": 100000},
                      "pause_after_compaction": True,
                  }
              ]
          },
      )

      # Look for the compaction block, not the stop reason:
      # stop_reason is "refusal", not "compaction", if the summary was blocked
      compaction_block = next(
          (block for block in response.content if block.type == "compaction"), None
      )

      # Replace the history only if a summary was generated
      if compaction_block is not None and compaction_block.content is not None:
          # Preserve the prior exchange + current user message (3 messages)
          # by including them after the compaction block, without thinking
          # blocks; an assistant turn left with no content is dropped
          preserved_messages = [
              {
                  **message,
                  "content": [
                      block
                      for block in message["content"]
                      if block.type not in ("thinking", "redacted_thinking")
                  ],
              }
              if message["role"] == "assistant"
              else message
              for message in messages[-3:]
          ]
          preserved_messages = [
              message for message in preserved_messages if message["content"]
          ]

          # Build new message list: compaction + preserved messages
          new_assistant_content = [compaction_block]
          messages_after_compaction = [
              {"role": "assistant", "content": new_assistant_content}
          ] + preserved_messages

          # Update the message list to reflect the compaction
          messages.clear()
          messages.extend(messages_after_compaction)

      if compaction_block is not None:
          # Continue the request, with the full history if there is no summary
          response = client.beta.messages.create(
              betas=["compact-2026-01-12"],
              model="claude-opus-5-6",
              max_tokens=16000,
              messages=messages,
              context_management={"edits": [{"type": "compact_20260112"}]},
          )

      # Append the final response
      messages.append({"role": "assistant", "content": response.content})

      # Return the text content
      return next((block.text for block in response.content if block.type == "text"), "")


  # Run a long conversation
  print(chat("Briefly, help me build a Python web scraper"))
  print(chat("Briefly, add support for JavaScript-rendered pages"))
  print(chat("Briefly, add rate limiting and error handling"))
  # Continue calling chat() for as long as the conversation needs
  ```

  ```typescript TypeScript
  import Anthropic from "@anthropic-ai/sdk";

  const client = new Anthropic();

  let messages: Anthropic.Beta.Messages.BetaMessageParam[] = [];

  async function chat(userMessage: string): Promise<string> {
    messages.push({ role: "user", content: userMessage });

    let response = await client.beta.messages.create({
      betas: ["compact-2026-01-12"],
      model: "claude-opus-5-6",
      // Also caps the summary, so leave room for a long one
      max_tokens: 16000,
      messages,
      context_management: {
        edits: [
          {
            type: "compact_20260112",
            trigger: { type: "input_tokens", value: 100000 },
            pause_after_compaction: true
          }
        ]
      }
    });

    // Look for the compaction block, not the stop reason:
    // stop_reason is "refusal", not "compaction", if the summary was blocked
    const compactionBlock = response.content.find((block) => block.type === "compaction");

    // Replace the history only if a summary was generated
    if (compactionBlock && compactionBlock.content !== null) {
      // Preserve the prior exchange + current user message (3 messages)
      // by including them after the compaction block, without thinking
      // blocks; an assistant turn left with no content is dropped
      const preservedMessages = messages
        .slice(-3)
        .map((message) =>
          message.role === "assistant" && Array.isArray(message.content)
            ? {
                ...message,
                content: message.content.filter(
                  (block) => block.type !== "thinking" && block.type !== "redacted_thinking"
                )
              }
            : message
        )
        .filter((message) => message.role !== "assistant" || message.content.length > 0);

      // Build new message list: compaction + preserved messages
      const messagesAfterCompaction: Anthropic.Beta.Messages.BetaMessageParam[] = [
        { role: "assistant", content: [compactionBlock] },
        ...preservedMessages
      ];

      // Update the message list to reflect the compaction
      messages = messagesAfterCompaction;
    }

    if (compactionBlock) {
      // Continue the request, with the full history if there is no summary
      response = await client.beta.messages.create({
        betas: ["compact-2026-01-12"],
        model: "claude-opus-5-6",
        max_tokens: 16000,
        messages,
        context_management: {
          edits: [{ type: "compact_20260112" }]
        }
      });
    }

    // Append the final response
    messages.push({ role: "assistant", content: response.content });

    // Return the text content
    const textBlock = response.content.find((block) => block.type === "text");
    return textBlock?.text ?? "";
  }

  // Run a long conversation
  console.log(await chat("Briefly, help me build a Python web scraper"));
  console.log(await chat("Briefly, add support for JavaScript-rendered pages"));
  console.log(await chat("Briefly, add rate limiting and error handling"));
  // Continue calling chat() for as long as the conversation needs
  ```

  ```csharp C#
  AnthropicClient client = new();
  List<BetaMessageParam> messages = new();

  Console.WriteLine(await Chat("Briefly, help me build a Python web scraper"));
  Console.WriteLine(await Chat("Briefly, add support for JavaScript-rendered pages"));
  Console.WriteLine(await Chat("Briefly, add rate limiting and error handling"));

  async Task<string> Chat(string userMessage)
  {
      messages.Add(new BetaUserMessageParam { Content = userMessage });

      var response = await client.Beta.Messages.Create(new()
      {
          Betas = ["compact-2026-01-12"],
          Model = Model.ClaudeOpus5_6,
          // Also caps the summary, so leave room for a long one
          MaxTokens = 16000,
          Messages = messages,
          ContextManagement = new BetaContextManagementConfig
          {
              Edits = [new BetaCompact20260112Edit
              {
                  Trigger = new BetaInputTokensTrigger(100000),
                  PauseAfterCompaction = true
              }]
          }
      });

      // Look for the compaction block, not the stop reason:
      // StopReason is Refusal, not Compaction, if the summary was blocked
      var compactionBlock = response.Content.FirstOrDefault(block => block.Value is BetaCompactionBlock);

      // Replace the history only if a summary was generated
      if (compactionBlock?.Value is BetaCompactionBlock { Content: not null })
      {
          // Preserve the prior exchange + current user message (3 messages),
          // without thinking blocks; an assistant turn left empty is dropped
          var preserved = new List<BetaMessageParam>();
          foreach (var message in messages.Skip(Math.Max(0, messages.Count - 3)))
          {
              if (!message.TryPickAssistant(out var assistant)
                  || !assistant.Content.TryPickBetaContentBlockParams(out var blocks))
              {
                  preserved.Add(message);
                  continue;
              }

              var kept = blocks
                  .Where(block => block.Type.Raw() is not ("thinking" or "redacted_thinking"))
                  .ToList();
              if (kept.Count > 0)
              {
                  preserved.Add(assistant with { Content = kept });
              }
          }

          var messagesAfterCompaction = new List<BetaMessageParam>
          {
              new BetaAssistantMessageParam
              {
                  Content = new List<BetaContentBlockParam> { new BetaContentBlockParam(compactionBlock.Json) }
              }
          };
          messagesAfterCompaction.AddRange(preserved);

          messages = messagesAfterCompaction;
      }

      if (compactionBlock is not null)
      {
          // Continue the request, with the full history if there is no summary
          response = await client.Beta.Messages.Create(new()
          {
              Betas = ["compact-2026-01-12"],
              Model = Model.ClaudeOpus5_6,
              MaxTokens = 16000,
              Messages = messages,
              ContextManagement = new BetaContextManagementConfig
              {
                  Edits = [new BetaCompact20260112Edit()]
              }
          });
      }

      messages.Add(new BetaAssistantMessageParam
      {
          Content = response.Content.Select(block => new BetaContentBlockParam(block.Json)).ToList()
      });

      return response.Content
          .Select(block => block.Value)
          .OfType<BetaTextBlock>()
          .Select(textBlock => textBlock.Text)
          .FirstOrDefault() ?? "";
  }
  ```

  ```go Go
  package main

  import (
  	"context"
  	"fmt"
  	"log"
  	"slices"

  	"github.com/anthropics/anthropic-sdk-go/v2"
  )

  var (
  	client   = anthropic.NewClient()
  	messages []anthropic.BetaMessageParam
  )

  func chat(userMessage string) string {
  	messages = append(messages, anthropic.NewBetaUserMessage(anthropic.NewBetaTextBlock(userMessage)))

  	compactEdit := anthropic.BetaContextManagementConfigParam{
  		Edits: []anthropic.BetaContextManagementConfigEditUnionParam{
  			{OfCompact20260112: &anthropic.BetaCompact20260112EditParam{
  				Trigger:              anthropic.BetaInputTokensTriggerParam{Value: 100000},
  				PauseAfterCompaction: anthropic.Bool(true),
  			}},
  		},
  	}

  	response, err := client.Beta.Messages.New(context.TODO(), anthropic.BetaMessageNewParams{
  		Model: anthropic.ModelClaudeOpus5_6,
  		// Also caps the summary, so leave room for a long one
  		MaxTokens:         16000,
  		Messages:          messages,
  		ContextManagement: compactEdit,
  		Betas:             []anthropic.AnthropicBeta{"compact-2026-01-12"},
  	})
  	if err != nil {
  		log.Fatal(err)
  	}

  	// Look for the compaction block, not the stop reason:
  	// StopReason is "refusal", not "compaction", if the summary was blocked
  	compactionIndex := slices.IndexFunc(response.Content, func(block anthropic.BetaContentBlockUnion) bool {
  		return block.Type == "compaction"
  	})

  	// Replace the history only if a summary was generated (content is not null)
  	if compactionIndex >= 0 && response.Content[compactionIndex].JSON.Content.Valid() {
  		compactionParam := response.Content[compactionIndex].ToParam()

  		// Preserve the prior exchange + current user message (3 messages),
  		// without thinking blocks; an assistant turn left empty is dropped
  		var preserved []anthropic.BetaMessageParam
  		for _, message := range messages[max(0, len(messages)-3):] {
  			if message.OfAssistant == nil {
  				preserved = append(preserved, message)
  				continue
  			}
  			var content []anthropic.BetaContentBlockParamUnion
  			for _, block := range message.OfAssistant.Content {
  				if block.OfThinking == nil && block.OfRedactedThinking == nil {
  					content = append(content, block)
  				}
  			}
  			if len(content) == 0 {
  				continue
  			}
  			preserved = append(preserved, anthropic.BetaMessageParam{OfAssistant: &anthropic.BetaAssistantMessageParam{Content: content}})
  		}

  		messagesAfterCompaction := []anthropic.BetaMessageParam{
  			{OfAssistant: &anthropic.BetaAssistantMessageParam{Content: []anthropic.BetaContentBlockParamUnion{compactionParam}}},
  		}
  		messagesAfterCompaction = append(messagesAfterCompaction, preserved...)

  		messages = messagesAfterCompaction
  	}

  	if compactionIndex >= 0 {
  		// Continue the request, with the full history if there is no summary
  		response, err = client.Beta.Messages.New(context.TODO(), anthropic.BetaMessageNewParams{
  			Model:     anthropic.ModelClaudeOpus5_6,
  			MaxTokens: 16000,
  			Messages:  messages,
  			ContextManagement: anthropic.BetaContextManagementConfigParam{
  				Edits: []anthropic.BetaContextManagementConfigEditUnionParam{
  					{OfCompact20260112: &anthropic.BetaCompact20260112EditParam{}},
  				},
  			},
  			Betas: []anthropic.AnthropicBeta{"compact-2026-01-12"},
  		})
  		if err != nil {
  			log.Fatal(err)
  		}
  	}

  	messages = append(messages, response.ToParam())

  	for _, block := range response.Content {
  		if textBlock, ok := block.AsAny().(anthropic.BetaTextBlock); ok {
  			return textBlock.Text
  		}
  	}
  	return ""
  }

  func main() {
  	fmt.Println(chat("Briefly, help me build a Python web scraper"))
  	fmt.Println(chat("Briefly, add support for JavaScript-rendered pages"))
  	fmt.Println(chat("Briefly, add rate limiting and error handling"))
  }
  ```

  ```java Java
  import com.anthropic.models.beta.messages.BetaContextManagementConfig;
  import com.anthropic.models.beta.messages.BetaCompact20260112Edit;
  import com.anthropic.models.beta.messages.BetaInputTokensTrigger;
  // ...
  final AnthropicClient client = AnthropicOkHttpClient.fromEnv();
  final List<BetaMessageParam> messages = new ArrayList<>();

  String chat(String userMessage) {
      messages.add(BetaMessageParam.ofUser(userMessage));

      MessageCreateParams params = MessageCreateParams.builder()
          .addBeta("compact-2026-01-12")
          .model(Model.CLAUDE_OPUS_5_6)
          // Also caps the summary, so leave room for a long one
          .maxTokens(16000L)
          .messages(messages)
          .contextManagement(BetaContextManagementConfig.builder()
              .addEdit(BetaCompact20260112Edit.builder()
                  .trigger(BetaInputTokensTrigger.builder()
                      .value(100000L)
                      .build())
                  .pauseAfterCompaction(true)
                  .build())
              .build())
          .build();

      BetaMessage response = client.beta().messages().create(params);

      // Look for the compaction block, not the stop reason:
      // stopReason() is REFUSAL, not COMPACTION, if the summary was blocked
      var compactionBlock = response.content().stream()
          .flatMap(block -> block.compaction().stream())
          .findFirst();

      // Replace the history only if a summary was generated
      if (compactionBlock.flatMap(block -> block.content()).isPresent()) {
          // Preserve the prior exchange + current user message (3 messages),
          // without thinking blocks; an assistant turn left empty is dropped
          List<BetaMessageParam> preservedMessages = new ArrayList<>();
          for (BetaMessageParam message : messages.subList(Math.max(0, messages.size() - 3), messages.size())) {
              if (message.isAssistant() && message.asAssistant().content().isContentBlockParams()) {
                  var keptBlocks = message.asAssistant().content().asContentBlockParams().stream()
                      .filter(block -> !block.isThinking() && !block.isRedactedThinking())
                      .toList();
                  if (keptBlocks.isEmpty()) {
                      continue;
                  }
                  message = BetaMessageParam.ofAssistantOfContentBlockParams(keptBlocks);
              }
              preservedMessages.add(message);
          }

          // Build new message list: compaction + preserved messages
          List<BetaMessageParam> messagesAfterCompaction = new ArrayList<>();
          // The paused response holds the compaction block, so it goes first
          messagesAfterCompaction.add(response.toParam());
          messagesAfterCompaction.addAll(preservedMessages);

          // Update the message list to reflect the compaction
          messages.clear();
          messages.addAll(messagesAfterCompaction);
      }

      if (compactionBlock.isPresent()) {
          // Continue the request, with the full history if there is no summary
          MessageCreateParams continueParams = MessageCreateParams.builder()
              .addBeta("compact-2026-01-12")
              .model(Model.CLAUDE_OPUS_5_6)
              .maxTokens(16000L)
              .messages(messages)
              .contextManagement(BetaContextManagementConfig.builder()
                  .addEdit(BetaCompact20260112Edit.builder().build())
                  .build())
              .build();

          response = client.beta().messages().create(continueParams);
      }

      // Append the final response
      messages.add(response.toParam());

      return response.content().stream()
          .flatMap(block -> block.text().stream())
          .map(textBlock -> textBlock.text())
          .findFirst()
          .orElse("");
  }

  void main() {
      System.out.println(chat("Briefly, help me build a Python web scraper"));
      System.out.println(chat("Briefly, add support for JavaScript-rendered pages"));
      System.out.println(chat("Briefly, add rate limiting and error handling"));
  }
  ```

  ```php PHP
  $client = new Client();
  $messages = [];

  function chat($client, &$messages, $userMessage)
  {
      $messages[] = ['role' => 'user', 'content' => $userMessage];

      $response = $client->beta->messages->create(
          // Also caps the summary, so leave room for a long one
          maxTokens: 16000,
          messages: $messages,
          model: Model::CLAUDE_OPUS_5_6,
          betas: ['compact-2026-01-12'],
          contextManagement: [
              'edits' => [
                  [
                      'type' => 'compact_20260112',
                      'trigger' => ['type' => 'input_tokens', 'value' => 100000],
                      'pause_after_compaction' => true
                  ]
              ]
          ]
      );

      // Look for the compaction block, not the stop reason:
      // stopReason is 'refusal', not 'compaction', if the summary was blocked
      $compactionBlock = null;
      foreach ($response->content as $block) {
          if ($block instanceof \Anthropic\Beta\Messages\BetaCompactionBlock) {
              $compactionBlock = $block;
              break;
          }
      }

      // Replace the history only if a summary was generated
      if ($compactionBlock?->content !== null) {
          // Preserve the prior exchange + current user message (3 messages),
          // without thinking blocks; an assistant turn left empty is dropped
          $preserved = array_values(array_filter(array_map(
              fn($message) => $message['role'] === 'assistant'
                  ? array_merge($message, ['content' => array_values(array_filter(
                      $message['content'],
                      fn($block) => !in_array($block->type, ['thinking', 'redacted_thinking'], true)
                  ))])
                  : $message,
              array_slice($messages, -3)
          ), fn($message) => $message['content'] !== []));

          $messagesAfterCompaction = array_merge(
              [['role' => 'assistant', 'content' => [$compactionBlock]]],
              $preserved
          );

          $messages = $messagesAfterCompaction;
      }

      if ($compactionBlock !== null) {
          // Continue the request, with the full history if there is no summary
          $response = $client->beta->messages->create(
              maxTokens: 16000,
              messages: $messages,
              model: Model::CLAUDE_OPUS_5_6,
              betas: ['compact-2026-01-12'],
              contextManagement: [
                  'edits' => [['type' => 'compact_20260112']]
              ]
          );
      }

      $messages[] = ['role' => 'assistant', 'content' => $response->content];

      foreach ($response->content as $block) {
          if ($block instanceof \Anthropic\Beta\Messages\BetaTextBlock) {
              return $block->text;
          }
      }
      return '';
  }

  echo chat($client, $messages, 'Briefly, help me build a Python web scraper') . "\n";
  echo chat($client, $messages, 'Briefly, add support for JavaScript-rendered pages') . "\n";
  echo chat($client, $messages, 'Briefly, add rate limiting and error handling') . "\n";
  ```

  ```ruby Ruby
  require "anthropic"

  client = Anthropic::Client.new
  messages = []

  def chat(client, messages, user_message)
    messages << { role: "user", content: user_message }

    response = client.beta.messages.create(
      betas: ["compact-2026-01-12"],
      model: Anthropic::Model::CLAUDE_OPUS_5_6,
      # Also caps the summary, so leave room for a long one
      max_tokens: 16000,
      messages: messages,
      context_management: {
        edits: [
          {
            type: "compact_20260112",
            trigger: { type: "input_tokens", value: 100000 },
            pause_after_compaction: true
          }
        ]
      }
    )

    # Look for the compaction block, not the stop reason:
    # stop_reason is :refusal, not :compaction, if the summary was blocked
    compaction_block = response.content.find { |block| block.type == :compaction }

    # Replace the history only if a summary was generated
    if compaction_block&.content
      # Preserve the prior exchange + current user message (3 messages),
      # without thinking blocks; an assistant turn left empty is dropped
      preserved = messages.last(3).map do |message|
        next message unless message[:role] == "assistant"

        message.merge(content: message[:content].reject { |block| %i[thinking redacted_thinking].include?(block.type) })
      end.reject { |message| message[:content].empty? }

      messages_after_compaction = [
        { role: "assistant", content: [compaction_block] }
      ] + preserved

      messages.clear
      messages.concat(messages_after_compaction)
    end

    if compaction_block
      # Continue the request, with the full history if there is no summary
      response = client.beta.messages.create(
        betas: ["compact-2026-01-12"],
        model: Anthropic::Model::CLAUDE_OPUS_5_6,
        max_tokens: 16000,
        messages: messages,
        context_management: {
          edits: [{ type: "compact_20260112" }]
        }
      )
    end

    messages << { role: "assistant", content: response.content }

    response.content.find { |block| block.type == :text }&.text || ""
  end

  puts chat(client, messages, "Briefly, help me build a Python web scraper")
  puts chat(client, messages, "Briefly, add support for JavaScript-rendered pages")
  puts chat(client, messages, "Briefly, add rate limiting and error handling")
  ```

  ```rust Rust
  let client = anthropic::Client::from_env()?;

  async fn chat(
      client: &anthropic::Client,
      messages: &mut Vec<BetaMessageParam>,
      user_message: &str,
  ) -> anthropic::Result<String> {
      messages.push(BetaMessageParam::user(user_message));

      let edit = BetaCompact20260112Edit::new()
          .trigger(BetaInputTokensTrigger::new(100_000))
          .pause_after_compaction(true);
      // max_tokens also caps the summary, so leave room for a long one
      let params = MessageCreateParams::new(Model::ClaudeOpus5_6, messages.clone(), 16_000)
          .add_beta(AnthropicBeta::Compact2026_01_12)
          .context_management(BetaContextManagementConfig::new().add_edit(edit));
      let mut response = client.beta().messages().create(&params).await?;

      // Look for the compaction block, not the stop reason:
      // stop_reason is Refusal, not Compaction, if the summary was blocked
      let compaction_block = response.content.iter().find_map(|block| match block {
          BetaContentBlock::Compaction(block) => Some(block.clone()),
          _ => None,
      });

      if let Some(block) = compaction_block {
          // Replace the history only if a summary was generated
          if block.content.is_some() {
              // Preserve the prior exchange + current user message (3 messages)
              // by including them after the compaction block, without thinking
              // blocks; an assistant turn left with no content is dropped
              let preserved = messages.split_off(messages.len().saturating_sub(3));
              *messages = vec![BetaMessageParam::assistant([BetaContentBlock::from(block)])];
              messages.extend(preserved.into_iter().filter_map(without_thinking));
          }

          // Continue the request, with the full history if there is no summary
          let edit = BetaCompact20260112Edit::new();
          let params = params
              .messages(messages.clone())
              .context_management(BetaContextManagementConfig::new().add_edit(edit));
          response = client.beta().messages().create(params).await?;
      }
      let text = response.text();

      // Append the final response
      messages.push(response.into());
      Ok(text)
  }

  fn without_thinking(mut message: BetaMessageParam) -> Option<BetaMessageParam> {
      if let BetaMessageParam::Assistant(reply) = &mut message
          && let BetaMessageContentParam::Blocks(blocks) = &mut reply.content
      {
          blocks.retain(|block| {
              !matches!(
                  block,
                  BetaContentBlockParam::Thinking(_) | BetaContentBlockParam::RedactedThinking(_)
              )
          });
          if blocks.is_empty() {
              return None;
          }
      }
      Some(message)
  }

  // Run a long conversation
  let mut messages = Vec::new();
  for prompt in [
      "Briefly, help me build a Python web scraper",
      "Briefly, add support for JavaScript-rendered pages",
      "Briefly, add rate limiting and error handling",
  ] {
      println!("{}", chat(&client, &mut messages, prompt).await?);
  }
  // Continue calling chat() for as long as the conversation needs
  ```
</CodeGroup>

The example removes the thinking blocks because Claude produced them with the full history present. On [models with preserved thinking](https://platform.claude.com/docs/en/build-with-claude/preserved-thinking/prefix-checks#outcomes), those blocks fail the [prefix check](https://platform.claude.com/docs/en/build-with-claude/preserved-thinking/prefix-checks#prefix-check) once a summary replaces that history. A failed check can cause a 400 error.
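
If you work with raw JSON instead of SDK types, the rebuild step can be isolated into one function. The following is a minimal sketch, assuming messages are plain dictionaries in the request shape. The `rebuild_history` helper and the sample conversation are hypothetical, and the sample blocks show only the fields the helper needs.

```python
THINKING_TYPES = {"thinking", "redacted_thinking"}


def rebuild_history(compaction_block, messages, keep=3):
    """Hypothetical helper: summary first, then the last `keep` messages."""
    rebuilt = [{"role": "assistant", "content": [compaction_block]}]
    for message in messages[max(0, len(messages) - keep):]:
        content = message["content"]
        if message["role"] == "assistant" and isinstance(content, list):
            # These blocks were produced against the history the summary replaces
            content = [b for b in content if b["type"] not in THINKING_TYPES]
            if not content:
                continue  # Drop an assistant turn left empty
        rebuilt.append({**message, "content": content})
    return rebuilt


# Assumption: simplified sample blocks, not complete API payloads
history = [
    {"role": "user", "content": "Build a scraper"},
    {"role": "assistant", "content": [{"type": "text", "text": "Done."}]},
    {"role": "user", "content": "Add JavaScript support"},
    {
        "role": "assistant",
        "content": [
            {"type": "thinking", "thinking": "Plan the change."},
            {"type": "text", "text": "Added."},
        ],
    },
    {"role": "user", "content": "Add rate limiting"},
]
summary = {"type": "compaction", "content": "Work so far: a scraper."}
rebuilt = rebuild_history(summary, history)

print([message["role"] for message in rebuilt])
# ['assistant', 'user', 'assistant', 'user']
```

The helper returns a new list and leaves `history` unchanged, so the full conversation is still available if you need it.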

To have the API drop the blocks instead, set `prefix_mismatch_behavior` (`prefixMismatchBehavior` in Java and PHP, `PrefixMismatchBehavior` in C# and Go) to `"drop_block"` in your [thinking block binding settings](https://platform.claude.com/docs/en/build-with-claude/preserved-thinking/prefix-checks#preserved-thinking-controls) and send the `thinking-binding-controls-2026-08-01` [beta header](https://platform.claude.com/docs/en/api/beta-headers). On Claude Sonnet 5.5 and Claude Haiku 5.5, this works only with `thinking: {"type": "adaptive"}`. With any other thinking setting on those models, remove the blocks yourself.
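
If your code targets several models, you can encode that rule once. This sketch decides who removes the blocks and which beta headers to send; it doesn't set `prefix_mismatch_behavior` itself. Both helpers are hypothetical.

```python
# Models where "drop_block" works only with adaptive thinking
ADAPTIVE_ONLY_MODELS = {"claude-sonnet-5-5", "claude-haiku-5-5"}


def api_can_drop_thinking(model, thinking=None):
    """Hypothetical helper: True if the API can drop mismatched blocks for you."""
    if model in ADAPTIVE_ONLY_MODELS:
        # Works only with thinking: {"type": "adaptive"} on these models
        return (thinking or {}).get("type") == "adaptive"
    return True


def betas_for(model, thinking=None):
    """Hypothetical helper: beta headers for a compacting request."""
    betas = ["compact-2026-01-12"]
    if api_can_drop_thinking(model, thinking):
        betas.append("thinking-binding-controls-2026-08-01")
    return betas


print(api_can_drop_thinking("claude-sonnet-5-5", {"type": "adaptive"}))  # True
print(api_can_drop_thinking("claude-haiku-5-5", {"type": "disabled"}))  # False
```

When `api_can_drop_thinking` returns `False`, strip the thinking blocks in your own code before continuing the request.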

## Current limitations

* **Same model for summarization:** The API writes the summary with the model specified in your request. You can't choose a different (for example, cheaper) model for the summary.

* **Compaction might fail when tools are defined:** When your request includes `tools`, the model occasionally calls a tool during the internal summarization step instead of writing a summary. When this occurs, the response contains a `compaction` block with `content: null`. To prevent this, set [`instructions`](https://platform.claude.com/docs/en/build-with-claude/compaction-threshold#custom-summarization-instructions) to a prompt that explicitly tells the model not to call tools, for example:

  ```text wrap
  Summarize the transcript inside <summary></summary> tags. Include relevant information in the summary for continuing the task in the next context window. Do not call any tools while writing this summary; respond with text only.
  ```

  A [message thread](https://platform.claude.com/docs/en/build-with-claude/message-threads) doesn’t accept `instructions`. For threads, see [When a thread gets no summary](https://platform.claude.com/docs/en/build-with-claude/compaction-threshold#when-a-thread-gets-no-summary).
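
To handle the tools limitation on ordinary requests, you can add the no-tools prompt whenever `tools` is set and still check the response for an empty summary. This is a minimal sketch, assuming response content is parsed from JSON into dictionaries. The helper names and the sample tool are hypothetical.

```python
NO_TOOLS_INSTRUCTIONS = (
    "Summarize the transcript inside <summary></summary> tags. "
    "Include relevant information in the summary for continuing the task "
    "in the next context window. Do not call any tools while writing this "
    "summary; respond with text only."
)


def compaction_edit(tools):
    """Hypothetical helper: add the no-tools prompt only when tools are defined."""
    edit = {"type": "compact_20260112"}
    if tools:
        edit["instructions"] = NO_TOOLS_INSTRUCTIONS
    return edit


def summary_missing(content):
    """Hypothetical helper: True if a compaction block has `content: null`."""
    return any(
        block["type"] == "compaction" and block.get("content") is None
        for block in content
    )


# Assumption: abbreviated tool definition, for illustration only
edit = compaction_edit([{"name": "fetch_page"}])
print("instructions" in edit)  # True
print(summary_missing([{"type": "compaction", "content": None}]))  # True
```

When `summary_missing` returns `True`, keep the full history instead of replacing it, as the examples on this page do.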

## Next steps

<CardGroup cols={3}>
  <Card title="Context editing" icon="edit" href="https://platform.claude.com/docs/en/build-with-claude/context-editing">
    Use context editing to manage conversation context automatically as it grows.
  </Card>

  <Card title="Context windows" icon="arrows-left-right" href="https://platform.claude.com/docs/en/build-with-claude/context-windows">
    Learn about context window sizes and management strategies.
  </Card>

  <Card title="Session memory compaction recipe (Claude Cookbook)" icon="book" href="https://platform.claude.com/cookbook/misc-session-memory-compaction">
    Explore a practical implementation that uses background threading and prompt caching to compact session memory instantly in long-running conversations.
  </Card>
</CardGroup>

## Availability

Threshold compaction is in beta on select models and eligible for zero data retention.

### API support

* **[Messages API](https://platform.claude.com/docs/en/build-with-claude/working-with-messages)**: Opt in with a `compact_20260112` edit in `context_management.edits`. Compaction starts when input tokens reach the trigger value, which defaults to 150,000 and must be at least 50,000.
* **[Managed Agents](https://platform.claude.com/docs/en/managed-agents/overview)**: Always on. It compacts the session’s conversation history to fit the context window, and each compaction emits an `agent.thread_context_compacted` event.
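
For the Messages API, a small builder can reject an out-of-range trigger before the request is sent. This is a minimal sketch: the field names match the examples on this page, while the `build_context_management` helper and its client-side `ValueError` are hypothetical additions.

```python
import json

MIN_TRIGGER_TOKENS = 50_000


def build_context_management(trigger_tokens=None):
    """Hypothetical helper: build the `context_management` request parameter."""
    edit = {"type": "compact_20260112"}
    # Omit the trigger to use the API default of 150,000 input tokens
    if trigger_tokens is not None:
        if trigger_tokens < MIN_TRIGGER_TOKENS:
            raise ValueError(f"trigger must be at least {MIN_TRIGGER_TOKENS} tokens")
        edit["trigger"] = {"type": "input_tokens", "value": trigger_tokens}
    return {"edits": [edit]}


print(json.dumps(build_context_management(100_000)))
# {"edits": [{"type": "compact_20260112", "trigger": {"type": "input_tokens", "value": 100000}}]}
```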

#### Claude API

| API | Status | Models |
| ----- | ----- | ----- |
| [Messages API](https://platform.claude.com/docs/en/build-with-claude/working-with-messages) | Beta | [Claude Fable 5.2](https://platform.claude.com/docs/en/models/fable-5-2/overview), [Claude Mythos 5.2](https://platform.claude.com/docs/en/models/mythos-5-2/overview), [Claude Fable 5.1](https://platform.claude.com/docs/en/models/fable-5-1/overview), [Claude Mythos 5.1](https://platform.claude.com/docs/en/models/mythos-5-1/overview), [Claude Fable 5](https://platform.claude.com/docs/en/models/fable-5/overview), [Claude Mythos 5](https://platform.claude.com/docs/en/models/mythos-5/overview), Claude Mythos Preview, [Claude Opus 5.6](https://platform.claude.com/docs/en/models/opus-5-6/overview), [Claude Opus 5.5](https://platform.claude.com/docs/en/models/opus-5-5/overview), [Claude Opus 5](https://platform.claude.com/docs/en/models/opus-5/overview), [Claude Opus 4.8](https://platform.claude.com/docs/en/models/opus-4-8/overview), [Claude Opus 4.7](https://platform.claude.com/docs/en/models/opus-4-7/overview), [Claude Opus 4.6](https://platform.claude.com/docs/en/models/opus-4-6/overview), [Claude Sonnet 5.6](https://platform.claude.com/docs/en/models/sonnet-5-6/overview), [Claude Sonnet 5.5](https://platform.claude.com/docs/en/models/sonnet-5-5/overview), [Claude Sonnet 5](https://platform.claude.com/docs/en/models/sonnet-5/overview), [Claude Sonnet 4.6](https://platform.claude.com/docs/en/models/sonnet-4-6/overview), [Claude Haiku 5.5](https://platform.claude.com/docs/en/models/haiku-5-5/overview) |
| [Managed Agents](https://platform.claude.com/docs/en/managed-agents/overview) | Beta | Claude Fable 5.2, Claude Mythos 5.2, Claude Fable 5.1, Claude Mythos 5.1, Claude Fable 5, Claude Mythos 5, Claude Mythos Preview, Claude Opus 5.6, Claude Opus 5.5, Claude Opus 5, Claude Opus 4.8, Claude Opus 4.7, Claude Opus 4.6, Claude Sonnet 5.6, Claude Sonnet 5.5, Claude Sonnet 5, Claude Sonnet 4.6, Claude Haiku 5.5, [Claude Haiku 4.5](https://platform.claude.com/docs/en/models/haiku-4-5/overview) |

#### [Amazon Bedrock](https://platform.claude.com/docs/en/build-with-claude/claude-in-amazon-bedrock)

| API | Status | Models |
| ----- | ----- | ----- |
| [Messages API](https://platform.claude.com/docs/en/build-with-claude/working-with-messages) | Beta | Claude Fable 5.1, Claude Mythos 5.1, Claude Fable 5, Claude Mythos 5, Claude Opus 5.5, Claude Opus 5, Claude Opus 4.8, Claude Opus 4.7, Claude Sonnet 5.5, Claude Sonnet 5, Claude Haiku 5.5 |

#### [Amazon Bedrock (bedrock-runtime)](https://platform.claude.com/docs/en/build-with-claude/claude-on-amazon-bedrock-legacy)

| API | Status | Models |
| ----- | ----- | ----- |
| [Messages API](https://platform.claude.com/docs/en/build-with-claude/working-with-messages) | Beta | Claude Fable 5.2, Claude Mythos 5.2, Claude Fable 5.1, Claude Mythos 5.1, Claude Fable 5, Claude Opus 5.6, Claude Opus 5.5, Claude Opus 5, Claude Opus 4.8, Claude Opus 4.7, Claude Opus 4.6, Claude Sonnet 5.6, Claude Sonnet 5.5, Claude Sonnet 5, Claude Sonnet 4.6, Claude Haiku 5.5 |

#### [Claude Platform on AWS](https://platform.claude.com/docs/en/build-with-claude/claude-platform-on-aws)

| API | Status | Models |
| ----- | ----- | ----- |
| [Messages API](https://platform.claude.com/docs/en/build-with-claude/working-with-messages) | Beta | Claude Fable 5.2, Claude Fable 5.1, Claude Fable 5, Claude Opus 5.6, Claude Opus 5.5, Claude Opus 5, Claude Opus 4.8, Claude Opus 4.7, Claude Opus 4.6, Claude Sonnet 5.6, Claude Sonnet 5.5, Claude Sonnet 5, Claude Sonnet 4.6, Claude Haiku 5.5 |
| [Managed Agents](https://platform.claude.com/docs/en/managed-agents/overview) | Beta | Claude Fable 5.2, Claude Fable 5.1, Claude Fable 5, Claude Opus 5.6, Claude Opus 5.5, Claude Opus 5, Claude Opus 4.8, Claude Opus 4.7, Claude Opus 4.6, Claude Sonnet 5.6, Claude Sonnet 5.5, Claude Sonnet 5, Claude Sonnet 4.6, Claude Haiku 5.5, Claude Haiku 4.5 |

#### [Claude Models on Google Cloud (Anthropic managed)](https://platform.claude.com/docs/en/build-with-claude/claude-models-on-google-cloud/anthropic-managed)

| API | Status | Models |
| ----- | ----- | ----- |
| [Messages API](https://platform.claude.com/docs/en/build-with-claude/working-with-messages) | Beta | Claude Fable 5.2, Claude Mythos 5.2, Claude Fable 5.1, Claude Mythos 5.1, Claude Fable 5, Claude Mythos 5, Claude Opus 5.6, Claude Opus 5.5, Claude Opus 5, Claude Opus 4.8, Claude Opus 4.7, Claude Opus 4.6, Claude Sonnet 5.6, Claude Sonnet 5.5, Claude Sonnet 5, Claude Sonnet 4.6, Claude Haiku 5.5 |
| [Managed Agents](https://platform.claude.com/docs/en/managed-agents/overview) | Beta | Claude Fable 5.2, Claude Mythos 5.2, Claude Fable 5.1, Claude Mythos 5.1, Claude Fable 5, Claude Mythos 5, Claude Opus 5.6, Claude Opus 5.5, Claude Opus 5, Claude Opus 4.8, Claude Opus 4.7, Claude Opus 4.6, Claude Sonnet 5.6, Claude Sonnet 5.5, Claude Sonnet 5, Claude Sonnet 4.6, Claude Haiku 5.5, Claude Haiku 4.5 |

#### [Claude Models on Google Cloud (Google managed)](https://platform.claude.com/docs/en/build-with-claude/claude-models-on-google-cloud/google-managed), [Microsoft Foundry (hosted on Anthropic)](https://platform.claude.com/docs/en/build-with-claude/claude-in-microsoft-foundry)

| API | Status | Models |
| ----- | ----- | ----- |
| [Messages API](https://platform.claude.com/docs/en/build-with-claude/working-with-messages) | Beta | Claude Fable 5.2, Claude Mythos 5.2, Claude Fable 5.1, Claude Mythos 5.1, Claude Fable 5, Claude Mythos 5, Claude Opus 5.6, Claude Opus 5.5, Claude Opus 5, Claude Opus 4.8, Claude Opus 4.7, Claude Opus 4.6, Claude Sonnet 5.6, Claude Sonnet 5.5, Claude Sonnet 5, Claude Sonnet 4.6, Claude Haiku 5.5 |

#### [Microsoft Foundry (hosted on Azure)](https://platform.claude.com/docs/en/build-with-claude/claude-in-microsoft-foundry)

| API | Status | Models |
| ----- | ----- | ----- |
| [Messages API](https://platform.claude.com/docs/en/build-with-claude/working-with-messages) | Beta | Claude Opus 5.5, Claude Opus 5, Claude Opus 4.8, Claude Sonnet 5.6, Claude Sonnet 5.5, Claude Sonnet 5, Claude Haiku 5.5 |

### Required beta headers

[Beta headers overview](https://platform.claude.com/docs/en/api/beta-headers)

Beta headers give you access to experimental features and new model capabilities before they become part of the standard API.

| Header | APIs |
| ----- | ----- |
| `compact-2026-01-12` | [Messages API](https://platform.claude.com/docs/en/build-with-claude/working-with-messages) |
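
Without an SDK, the value goes in the `anthropic-beta` HTTP header. The following sketch builds the request but doesn't send it. It uses the Claude API endpoint, API version `2026-10-21`, and a key in `ANTHROPIC_API_KEY`; other platforms may use different endpoints and authentication. The `build_request` helper is hypothetical.

```python
import json
import os
import urllib.request


def build_request(messages, betas=("compact-2026-01-12",)):
    """Hypothetical helper: build a Messages API request with compaction on."""
    body = {
        "model": "claude-opus-5-6",
        "max_tokens": 16000,
        "messages": messages,
        "context_management": {"edits": [{"type": "compact_20260112"}]},
    }
    # Claude API endpoint, version, and API key authentication
    return urllib.request.Request(
        "https://api.anthropic.com/v1/messages",
        data=json.dumps(body).encode("utf-8"),
        headers={
            "content-type": "application/json",
            "x-api-key": os.environ.get("ANTHROPIC_API_KEY", ""),
            "anthropic-version": "2026-10-21",
            # Multiple beta names are joined with commas
            "anthropic-beta": ",".join(betas),
        },
        method="POST",
    )


request = build_request([{"role": "user", "content": "Hello"}])
# urllib stores header names with only the first letter capitalized
print(request.get_header("Anthropic-beta"))  # compact-2026-01-12
```

Pass the result to `urllib.request.urlopen` to send it.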

### Data handling

[Data handling overview](https://platform.claude.com/docs/en/manage-claude/api-and-data-retention#feature-eligibility)

| Item | Zero data retention | HIPAA |
| ----- | ----- | ----- |
| Status | Eligible (restrictions apply to [Covered Models](https://platform.claude.com/docs/en/manage-claude/api-and-data-retention#model-specific-data-retention-requirements)) | Not eligible |
| Details | Server-side compaction results are returned and round-tripped statelessly through the API response. | — |

Applicable endpoints:

* `/v1/messages` with `context_management`