---
title: Compaction in the background
url: https://platform.claude.com/docs/en/build-with-claude/compaction-background
description: Request an on-demand compaction summary while the conversation continues on its full history, then swap the block in when it arrives.
featureMetadata:
  status: beta
  betaHeader: compact-2026-09-04
  supportedModels:
    - claude-fable-5-2
    - claude-mythos-5-2
    - claude-fable-5-1
    - claude-mythos-5-1
    - claude-fable-5
    - claude-mythos-5
    - claude-mythos-preview
    - claude-opus-5-6
    - claude-opus-5-5
    - claude-opus-5
    - claude-sonnet-5-6
    - claude-sonnet-5-5
    - claude-sonnet-5
    - claude-haiku-5-5
    - claude-opus-4-8
    - claude-opus-4-7
    - claude-opus-4-6
    - claude-sonnet-4-6
  supportedPlatforms:
    Claude API: beta
    Amazon Bedrock: beta
    Amazon Bedrock (bedrock-runtime):
      availability: beta
      note: Available through the InvokeModel API. Send the beta in the request body, as the `bedrock-runtime` page's [Send a beta through InvokeModel](https://platform.claude.com/docs/en/build-with-claude/claude-on-amazon-bedrock-legacy#send-a-beta-through-invoke-model) section shows.
    Claude Platform on AWS: beta
    Claude Models on Google Cloud (Google managed): beta
    Microsoft Foundry: beta
---

Background compaction, often called async compaction, changes two things in the [compaction loop](https://platform.claude.com/docs/en/build-with-claude/compaction-on-demand#compact-in-a-loop): the compaction request runs while the conversation continues on its full history, and the swap waits until the block arrives. [Continue from the summary](https://platform.claude.com/docs/en/build-with-claude/compaction-on-demand#continue-from-the-summary) and [Handle a missing summary or an error](https://platform.claude.com/docs/en/build-with-claude/compaction-on-demand#when-no-summary-comes-back) apply unchanged.

## How the swap works while work continues

The compaction request and the block it returns are the same as in the loop. The difference is that your history grows between sending the request and using its result, so the swap must leave those new messages in place.

1. Send the [compaction request](https://platform.claude.com/docs/en/build-with-claude/compaction-on-demand#request-a-summary) with your history as it stands, and record how many messages it held.
2. While that request runs, keep the conversation going on the full history. Append each new turn, don’t edit anything already in the history, and don’t start another compaction request until this one is swapped in or has failed.
3. When the response arrives with `stop_reason` `"compaction"`, drop exactly the messages you sent from the front of your history and put the returned message in their place. Every turn appended since step 1 stays after it.
4. Send the swapped history on the first request after the block arrives, so that thinking produced while the summary was being written stays valid.

For example, if the compaction request held messages 1 to 5 and the conversation gained messages 6 to 8 while it ran, after the swap your history is the block followed by messages 6 to 8.

<Frame>
  ![Messages 6 to 8 join the full history while messages 1 to 5 are summarized; the arriving block then replaces messages 1 to 5](https://platform.claude.com/docs/images/compaction-background-timeline.svg)

  * The message history at three moments
    * Request sent
      * messages 1–5
      * Messages of the request
        * 1
        * 2
        * 3
        * 4
        * 5
    * While it runs
      * 6–8 arrive
      * History while the request runs
        * 1
        * 2
        * 3
        * 4
        * 5
        * 6
        * 7
        * 8
      * In the background
        * compaction request: 1–5
    * After the swap
      * block, then 6–8
      * History after the swap
        * compaction block
        * 6
        * 7
        * 8
</Frame>
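The swap in this example comes down to one slice. The following minimal sketch replays it offline. The `swap` helper and the labeled placeholder messages are hypothetical stand-ins for real messages and for the message the compaction request returns.

```python
from typing import Any

Message = dict[str, Any]


def swap(history: list[Message], returned: Message, sent: int) -> list[Message]:
    """Hypothetical helper: replace the first `sent` messages with `returned`."""
    return [returned, *history[sent:]]


# Placeholder messages: real ones carry a role and content blocks.
history: list[Message] = [{"content": f"message {n}"} for n in range(1, 6)]
sent = len(history)  # Step 1: record the count when the request goes out.

# Step 2: the conversation keeps appending while the request runs.
history += [{"content": f"message {n}"} for n in range(6, 9)]

# Step 3: drop only the messages the request held.
history = swap(history, {"content": "compaction block"}, sent)
print([message["content"] for message in history])
# ['compaction block', 'message 6', 'message 7', 'message 8']
```

The count has to come from step 1. Reading `len(history)` at swap time would give 8 and drop messages 6 to 8, which the summary never covered.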

If the response has a `stop_reason` other than `"compaction"`, no summary was produced, and the request counts as failed for step 2. Keep the full history; [Handle a missing summary or an error](https://platform.claude.com/docs/en/build-with-claude/compaction-on-demand#when-no-summary-comes-back) lists the causes and what to do for each.
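One way to enforce the one-request-at-a-time rule from step 2 is a small tracker that frees its slot whether or not a summary came back. In this sketch, `CompactionSlot` is a hypothetical helper, not part of any SDK, and `"max_tokens"` is only an example of a different `stop_reason`.

```python
from typing import Any

Message = dict[str, Any]


class CompactionSlot:
    """Hypothetical helper that allows one compaction request at a time."""

    def __init__(self) -> None:
        self.sent: int | None = None  # None means nothing is pending.

    def start(self, history: list[Message]) -> list[Message]:
        if self.sent is not None:
            raise RuntimeError("a compaction request is already pending")
        self.sent = len(history)
        return list(history)  # The copy to send in the compaction request.

    def finish(self, history: list[Message], stop_reason: str, content: Any) -> list[Message]:
        if self.sent is None:
            raise RuntimeError("no compaction request is pending")
        sent, self.sent = self.sent, None  # Free the slot in both outcomes.
        if stop_reason != "compaction":
            return history  # No summary: keep the full history.
        return [{"role": "assistant", "content": content}, *history[sent:]]


slot = CompactionSlot()
history: list[Message] = [
    {"role": "user", "content": "question"},
    {"role": "assistant", "content": "answer"},
]
slot.start(history)
history = slot.finish(history, "max_tokens", [])  # Example of a missing summary.
print(len(history), slot.sent)
# 2 None
```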

## Request the summary in the background

The compaction request counts against your rate limits like any other request, and while it runs your application can have two requests open at once. The conversation keeps growing on its full history until the swap, so start the compaction request while the context window still has room for the turns that arrive in the meantime.
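A rough way to size that room is to estimate how many turns fit into the time the summary takes, then subtract their tokens from your input budget. The `compact_threshold` helper, its parameters, and all the numbers in this sketch are assumptions; replace them with measurements from your own traffic.

```python
import math


def compact_threshold(
    input_budget: int,
    tokens_per_turn: int,
    summary_seconds: float,
    turn_seconds: float,
    spare_turns: int = 1,
) -> int:
    """Hypothetical estimate of the conversation size at which to start compacting."""
    # Turns likely to start before the summary arrives, plus a safety margin.
    turns_meanwhile = math.ceil(summary_seconds / turn_seconds) + spare_turns
    return input_budget - turns_meanwhile * tokens_per_turn


# Assumed figures, for illustration only.
threshold = compact_threshold(
    input_budget=100_000,
    tokens_per_turn=3_000,
    summary_seconds=45,
    turn_seconds=20,
)
print(threshold)
# 88000
```

With these figures, three turns start while the summary is pending and one more is held in reserve, so the threshold sits 12,000 tokens below the budget.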

The following program is the loop from [Compact in a loop](https://platform.claude.com/docs/en/build-with-claude/compaction-on-demand#compact-in-a-loop) with the compaction request taken off the conversation’s path. The list after the program covers the parts that differ from the loop.

<CodeGroup exclude="shell:cURL, shell:CLI, php">
  <CodeGroupItem language="cURL">
    This workflow needs more logic than a single shell command. Use the Anthropic SDK to run it.
  </CodeGroupItem>

  <CodeGroupItem language="CLI">
    This workflow needs more logic than a single shell command. Use the Anthropic SDK to run it.
  </CodeGroupItem>

  ```python Python
  from concurrent.futures import Future, ThreadPoolExecutor

  import anthropic
  from anthropic.types.beta import BetaMessage, BetaMessageParam

  client = anthropic.Anthropic()
  executor = ThreadPoolExecutor(max_workers=1)

  # Set this near your real input budget. It is low here so a short conversation compacts.
  COMPACT_AT_TOKENS = 2000
  SYSTEM = "You help design a recipe app's data model. Keep answers short."

  QUESTIONS = [
      "What are the main entities in the data model?",
      "Which fields should Recipe have?",
      "Which fields should Ingredient have?",
      "Which fields should RecipeIngredient have?",
      "Which fields should Step have?",
      "Which indexes should these tables have?",
      "Which fields should be required?",
      "Which fields should have default values?",
  ]


  def swap_in(history: list[BetaMessageParam], summary: BetaMessage, sent: int) -> None:
      if summary.stop_reason == "compaction":
          # Replace exactly the messages the compaction request held.
          # Later turns stay after the block.
          history[:sent] = [{"role": "assistant", "content": summary.content}]
          print(f"Swapped {sent} messages")


  history: list[BetaMessageParam] = []
  pending: Future[BetaMessage] | None = None
  sent = 0
  for turn, question in enumerate(QUESTIONS, start=1):
      if pending is not None and pending.done():
          swap_in(history, pending.result(), sent)
          pending = None

      history.append({"role": "user", "content": question})
      response = client.beta.messages.create(
          model="claude-opus-5-6",
          max_tokens=8192,
          system=SYSTEM,
          betas=["compact-2026-09-04"],
          messages=history,
      )
      history.append({"role": "assistant", "content": response.content})

      # The next request sends this reply too, so count it.
      conversation_tokens = response.usage.input_tokens + response.usage.output_tokens
      if (
          conversation_tokens > COMPACT_AT_TOKENS
          and turn < len(QUESTIONS)
          and pending is None
      ):
          sent = len(history)
          pending = executor.submit(
              client.beta.messages.create,
              model="claude-opus-5-6",
              max_tokens=16000,
              system=SYSTEM,
              betas=["compact-2026-09-04"],
              messages=history.copy(),
              compaction={"type": "summarize"},
          )

  # Swap in a summary that is still on its way before you save
  # or continue the conversation.
  if pending is not None:
      swap_in(history, pending.result(), sent)
  executor.shutdown()
  ```

  ```typescript TypeScript
  import Anthropic from "@anthropic-ai/sdk";

  const client = new Anthropic();

  // Set this near your real input budget. It is low here so a short conversation compacts.
  const compactAtTokens = 2000;
  const systemPrompt = "You help design a recipe app's data model. Keep answers short.";

  const questions = [
    "What are the main entities in the data model?",
    "Which fields should Recipe have?",
    "Which fields should Ingredient have?",
    "Which fields should RecipeIngredient have?",
    "Which fields should Step have?",
    "Which indexes should these tables have?",
    "Which fields should be required?",
    "Which fields should have default values?"
  ];

  function swapIn(
    history: Anthropic.Beta.Messages.BetaMessageParam[],
    summary: Anthropic.Beta.Messages.BetaMessage,
    sent: number
  ): Anthropic.Beta.Messages.BetaMessageParam[] {
    if (summary.stop_reason !== "compaction") {
      return history;
    }
    console.log(`Swapped ${sent} messages`);
    // Replace exactly the messages the compaction request held. Later turns stay after the block.
    return [{ role: "assistant", content: summary.content }, ...history.slice(sent)];
  }

  let history: Anthropic.Beta.Messages.BetaMessageParam[] = [];
  let pending: Promise<Anthropic.Beta.Messages.BetaMessage> | undefined;
  let settled = false;
  let sent = 0;
  for (const [index, question] of questions.entries()) {
    const turn = index + 1;
    if (pending && settled) {
      history = swapIn(history, await pending, sent);
      pending = undefined;
      settled = false;
    }

    history.push({ role: "user", content: question });
    const response = await client.beta.messages.create({
      model: "claude-opus-5-6",
      max_tokens: 8192,
      system: systemPrompt,
      betas: ["compact-2026-09-04"],
      messages: history
    });
    history.push({ role: "assistant", content: response.content });

    // The next request sends this reply too, so count it.
    const conversationTokens = response.usage.input_tokens + response.usage.output_tokens;
    if (conversationTokens > compactAtTokens && turn < questions.length && !pending) {
      sent = history.length;
      pending = client.beta.messages.create({
        model: "claude-opus-5-6",
        max_tokens: 16000,
        system: systemPrompt,
        betas: ["compact-2026-09-04"],
        messages: [...history],
        compaction: { type: "summarize" }
      });
      // Mark the request settled either way. Awaiting it then returns the summary or throws.
      const markSettled = () => {
        settled = true;
      };
      pending.then(markSettled, markSettled);
    }
  }

  // Swap in a summary that is still on its way before you save or continue the conversation.
  if (pending) {
    history = swapIn(history, await pending, sent);
  }
  ```

  ```csharp C#
  using Anthropic;
  using Anthropic.Models.Beta;
  using Anthropic.Models.Beta.Messages;
  using Model = Anthropic.Models.Messages.Model;

  AnthropicClient client = new();

  // Set this near your real input budget. It is low here so a short conversation compacts.
  const int CompactAtTokens = 2000;
  const string SystemPrompt = "You help design a recipe app's data model. Keep answers short.";

  string[] questions =
  [
      "What are the main entities in the data model?",
      "Which fields should Recipe have?",
      "Which fields should Ingredient have?",
      "Which fields should RecipeIngredient have?",
      "Which fields should Step have?",
      "Which indexes should these tables have?",
      "Which fields should be required?",
      "Which fields should have default values?",
  ];

  static List<BetaMessageParam> SwapIn(List<BetaMessageParam> history, BetaMessage summary, int sent)
  {
      if (summary.StopReason != BetaStopReason.Compaction)
      {
          return history;
      }
      Console.WriteLine($"Swapped {sent} messages");
      // Replace exactly the messages the compaction request held. Later turns stay after the block.
      return
      [
          new BetaAssistantMessageParam
          {
              Content = summary.Content.Select(block => new BetaContentBlockParam(block.Json)).ToList(),
          },
          .. history[sent..],
      ];
  }

  List<BetaMessageParam> history = [];
  Task<BetaMessage>? pending = null;
  var sent = 0;
  foreach (var (index, question) in questions.Index())
  {
      var turn = index + 1;
      if (pending is { IsCompleted: true })
      {
          history = SwapIn(history, await pending, sent);
          pending = null;
      }

      history.Add(new BetaUserMessageParam { Content = question });
      var response = await client.Beta.Messages.Create(new MessageCreateParams
      {
          Model = Model.ClaudeOpus5_6,
          MaxTokens = 8192,
          System = SystemPrompt,
          Betas = [AnthropicBeta.Compact2026_09_04],
          Messages = history,
      });
      history.Add(new BetaAssistantMessageParam
      {
          Content = response.Content.Select(block => new BetaContentBlockParam(block.Json)).ToList(),
      });

      // The next request sends this reply too, so count it.
      var conversationTokens = response.Usage.InputTokens + response.Usage.OutputTokens;
      if (conversationTokens > CompactAtTokens && turn < questions.Length && pending is null)
      {
          sent = history.Count;
          pending = client.Beta.Messages.Create(new MessageCreateParams
          {
              Model = Model.ClaudeOpus5_6,
              MaxTokens = 16000,
              System = SystemPrompt,
              Betas = [AnthropicBeta.Compact2026_09_04],
              Messages = [.. history],
              Compaction = new BetaCompactionConfig(), // type defaults to "summarize"
          });
      }
  }

  // Swap in a summary that is still on its way before you save or continue the conversation.
  if (pending is not null)
  {
      history = SwapIn(history, await pending, sent);
  }
  ```

  ```go Go
  package main

  import (
  	"context"
  	"fmt"
  	"log"
  	"slices"

  	"github.com/anthropics/anthropic-sdk-go/v2"
  )

  func main() {
  	ctx := context.Background()
  	client := anthropic.NewClient()

  	// Set this near your real input budget. It is low here so a short conversation compacts.
  	const compactAtTokens = 2000
  	system := []anthropic.BetaTextBlockParam{{Text: "You help design a recipe app's data model. Keep answers short."}}

  	questions := []string{
  		"What are the main entities in the data model?",
  		"Which fields should Recipe have?",
  		"Which fields should Ingredient have?",
  		"Which fields should RecipeIngredient have?",
  		"Which fields should Step have?",
  		"Which indexes should these tables have?",
  		"Which fields should be required?",
  		"Which fields should have default values?",
  	}

  	var history []anthropic.BetaMessageParam
  	var pending chan *anthropic.BetaMessage
  	var sent int
  	swapIn := func(summary *anthropic.BetaMessage) {
  		if summary.StopReason != anthropic.BetaStopReasonCompaction {
  			return
  		}
  		fmt.Printf("Swapped %d messages\n", sent)
  		// Replace exactly the messages the compaction request held. Later turns stay after the block.
  		history = slices.Replace(history, 0, sent, summary.ToParam())
  	}

  	for i, question := range questions {
  		turn := i + 1
  		// Receiving from a nil channel never succeeds, so this skips when nothing is pending.
  		select {
  		case summary := <-pending:
  			swapIn(summary)
  			pending = nil
  		default:
  		}

  		history = append(history, anthropic.NewBetaUserMessage(anthropic.NewBetaTextBlock(question)))
  		response, err := client.Beta.Messages.New(ctx, anthropic.BetaMessageNewParams{
  			Model:     anthropic.ModelClaudeOpus5_6,
  			MaxTokens: 8192,
  			System:    system,
  			Betas:     []anthropic.AnthropicBeta{anthropic.AnthropicBetaCompact2026_09_04},
  			Messages:  history,
  		})
  		if err != nil {
  			log.Fatal(err)
  		}
  		history = append(history, response.ToParam())

  		// The next request sends this reply too, so count it.
  		conversationTokens := response.Usage.InputTokens + response.Usage.OutputTokens
  		if conversationTokens > compactAtTokens && turn < len(questions) && pending == nil {
  			sent = len(history)
  			pending = make(chan *anthropic.BetaMessage, 1)
  			go func(messages []anthropic.BetaMessageParam, result chan<- *anthropic.BetaMessage) {
  				summary, err := client.Beta.Messages.New(ctx, anthropic.BetaMessageNewParams{
  					Model:     anthropic.ModelClaudeOpus5_6,
  					MaxTokens: 16000,
  					System:    system,
  					Betas:     []anthropic.AnthropicBeta{anthropic.AnthropicBetaCompact2026_09_04},
  					Messages:  messages,
  					Compaction: anthropic.BetaCompactionConfigUnionParam{
  						OfSummarize: &anthropic.BetaSummarizeCompactionParam{},
  					},
  				})
  				if err != nil {
  					log.Fatal(err)
  				}
  				result <- summary
  			}(slices.Clone(history), pending)
  		}
  	}

  	// Swap in a summary that is still on its way before you save or continue the conversation.
  	if pending != nil {
  		swapIn(<-pending)
  	}
  }
  ```

  ```java Java
  import com.anthropic.client.okhttp.AnthropicOkHttpClient;
  import com.anthropic.models.beta.AnthropicBeta;
  import com.anthropic.models.beta.messages.BetaCompactionConfig;
  import com.anthropic.models.beta.messages.BetaMessage;
  import com.anthropic.models.beta.messages.BetaMessageParam;
  import com.anthropic.models.beta.messages.BetaStopReason;
  import com.anthropic.models.beta.messages.MessageCreateParams;
  import com.anthropic.models.messages.Model;

  // Set this near your real input budget. It is low here so a short conversation compacts.
  static final long COMPACT_AT_TOKENS = 2000;
  static final String SYSTEM = "You help design a recipe app's data model. Keep answers short.";

  void swapIn(List<BetaMessageParam> history, BetaMessage summary, int sent) {
      if (!summary.stopReason().map(BetaStopReason.COMPACTION::equals).orElse(false)) {
          return;
      }
      IO.println("Swapped " + sent + " messages");
      // Replace exactly the messages the compaction request held. Later turns stay after the block.
      history.subList(0, sent).clear();
      history.addFirst(summary.toParam());
  }

  void main() {
      var client = AnthropicOkHttpClient.fromEnv();

      var questions = List.of(
          "What are the main entities in the data model?",
          "Which fields should Recipe have?",
          "Which fields should Ingredient have?",
          "Which fields should RecipeIngredient have?",
          "Which fields should Step have?",
          "Which indexes should these tables have?",
          "Which fields should be required?",
          "Which fields should have default values?"
      );

      var history = new ArrayList<BetaMessageParam>();
      CompletableFuture<BetaMessage> pending = null;
      int sent = 0;
      for (int turn = 1; turn <= questions.size(); turn++) {
          if (pending != null && pending.isDone()) {
              swapIn(history, pending.join(), sent);
              pending = null;
          }

          history.add(BetaMessageParam.ofUser(questions.get(turn - 1)));
          var params = MessageCreateParams.builder()
              .model(Model.CLAUDE_OPUS_5_6)
              .maxTokens(8192)
              .system(SYSTEM)
              .addBeta(AnthropicBeta.COMPACT_2026_09_04)
              .messages(history)
              .build();
          var response = client.beta().messages().create(params);
          history.add(response.toParam());

          // The next request sends this reply too, so count it.
          long conversationTokens = response.usage().inputTokens() + response.usage().outputTokens();
          if (conversationTokens > COMPACT_AT_TOKENS && turn < questions.size() && pending == null) {
              sent = history.size();
              var summaryParams = MessageCreateParams.builder()
                  .model(Model.CLAUDE_OPUS_5_6)
                  .maxTokens(16000)
                  .system(SYSTEM)
                  .addBeta(AnthropicBeta.COMPACT_2026_09_04)
                  .messages(List.copyOf(history))
                  .compaction(BetaCompactionConfig.builder().build()) // type defaults to "summarize"
                  .build();
              pending = client.async().beta().messages().create(summaryParams);
          }
      }

      // Swap in a summary that is still on its way before you save or continue the conversation.
      if (pending != null) {
          swapIn(history, pending.join(), sent);
      }
      client.close();
  }
  ```

  <CodeGroupItem language="PHP">
    The PHP SDK sends requests synchronously, so it can’t run the compaction request in the background while the conversation goes on.
  </CodeGroupItem>

  ```ruby Ruby
  require "anthropic"

  client = Anthropic::Client.new

  # Set this near your real input budget. It is low here so a short conversation compacts.
  COMPACT_AT_TOKENS = 2000
  SYSTEM = "You help design a recipe app's data model. Keep answers short."

  questions = [
    "What are the main entities in the data model?",
    "Which fields should Recipe have?",
    "Which fields should Ingredient have?",
    "Which fields should RecipeIngredient have?",
    "Which fields should Step have?",
    "Which indexes should these tables have?",
    "Which fields should be required?",
    "Which fields should have default values?"
  ]

  def swap_in(history, summary, sent)
    return history unless summary.stop_reason == :compaction

    puts "Swapped #{sent} messages"
    # Replace exactly the messages the compaction request held. Later turns stay after the block.
    [{ role: "assistant", content: summary.content }, *history[sent..]]
  end

  history = []
  pending = nil
  sent = 0
  questions.each.with_index(1) do |question, turn|
    if pending && !pending.alive?
      history = swap_in(history, pending.value, sent)
      pending = nil
    end

    history << { role: "user", content: question }
    response = client.beta.messages.create(
      model: Anthropic::Model::CLAUDE_OPUS_5_6,
      max_tokens: 8192,
      system_: SYSTEM,
      betas: [Anthropic::AnthropicBeta::COMPACT_2026_09_04],
      messages: history
    )
    history << { role: "assistant", content: response.content }

    # The next request sends this reply too, so count it.
    conversation_tokens = response.usage.input_tokens + response.usage.output_tokens
    if conversation_tokens > COMPACT_AT_TOKENS && turn < questions.length && pending.nil?
      sent = history.length
      pending = Thread.new(history.dup) do |snapshot|
        client.beta.messages.create(
          model: Anthropic::Model::CLAUDE_OPUS_5_6,
          max_tokens: 16000,
          system_: SYSTEM,
          betas: [Anthropic::AnthropicBeta::COMPACT_2026_09_04],
          messages: snapshot,
          compaction: { type: "summarize" }
        )
      end
    end
  end

  # Swap in a summary that is still on its way before you save or continue the conversation.
  history = swap_in(history, pending.value, sent) if pending
  ```

  ```rust Rust
  use anthropic::{
      Client,
      types::{
          beta::{
              AnthropicBeta,
              messages::{
                  BetaCompactionConfig, BetaMessage, BetaMessageParam, BetaStopReason,
                  MessageCreateParams,
              },
          },
          messages::Model,
      },
  };
  use tokio::task::JoinHandle;

  fn swap_in(history: &mut Vec<BetaMessageParam>, summary: BetaMessage, sent: usize) {
      if summary.stop_reason == Some(BetaStopReason::Compaction) {
          // Replace exactly the messages the compaction request held.
          // Later turns stay after the block.
          history.splice(..sent, [summary.into()]);
          println!("Swapped {sent} messages");
      }
  }

  #[tokio::main]
  async fn main() -> anyhow::Result<()> {
      let client = Client::from_env()?;

      // Set this near your real input budget. It is low here so a short conversation compacts.
      const COMPACT_AT_TOKENS: i64 = 2000;
      const SYSTEM: &str = "You help design a recipe app's data model. Keep answers short.";

      let questions = [
          "What are the main entities in the data model?",
          "Which fields should Recipe have?",
          "Which fields should Ingredient have?",
          "Which fields should RecipeIngredient have?",
          "Which fields should Step have?",
          "Which indexes should these tables have?",
          "Which fields should be required?",
          "Which fields should have default values?",
      ];

      let mut params = MessageCreateParams::builder()
          .model(Model::ClaudeOpus5_6)
          .max_tokens(8192)
          .messages([])
          .system(SYSTEM)
          .add_beta(AnthropicBeta::Compact2026_09_04)
          .build();
      let mut pending: Option<JoinHandle<Result<BetaMessage, _>>> = None;
      let mut sent = 0;
      for (turn, question) in (1..).zip(questions) {
          if let Some(task) = pending.take_if(|task| task.is_finished()) {
              swap_in(&mut params.messages, task.await??, sent);
          }

          params = params.add_message(BetaMessageParam::user(question));
          let response = client.beta().messages().create(&params).await?;
          // The next request sends this reply too, so count it.
          let conversation_tokens = response.usage.input_tokens + response.usage.output_tokens;
          params = params.add_message(response);

          if conversation_tokens > COMPACT_AT_TOKENS && turn < questions.len() && pending.is_none() {
              sent = params.messages.len();
              let summary_params = params
                  .clone()
                  .max_tokens(16_000)
                  .compaction(BetaCompactionConfig::summarize());
              let call = client.beta().messages().create(summary_params);
              pending = Some(tokio::spawn(call.send()));
          }
      }

      // Swap in a summary that is still on its way before you save
      // or continue the conversation.
      if let Some(task) = pending {
          swap_in(&mut params.messages, task.await??, sent);
      }
      Ok(())
  }
  ```
</CodeGroup>

* **Deciding when to compact:** The size check also requires that no compaction request is pending.
* **Starting the request:** Where the loop waits for the compaction response, this version records how many messages the history holds, starts the request on a copy of the history with the language’s own concurrency tool, and goes on to the next turn without waiting.
* **Checking for the result:** At the top of each turn, the program checks whether the pending request has completed. If it has, the program makes the swap before it sends that turn’s request.
* **Making the swap:** Where the loop replaces the whole history with the returned message, this version’s swap function replaces only the messages the request held, counted from the front, and keeps everything appended since.
* **Ending the loop:** If the compaction request is still pending when the loop ends, the program waits for it and makes the swap, so a summary that is still on its way isn’t lost before you save or continue the conversation.

The `stop_reason` check is unchanged from the loop: a response without a block leaves the history as it was. Because nothing is pending anymore, the program can start a new compaction request the next time the size check passes.
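In the Python program, an error from the background request is raised again at `pending.result()` and stops the conversation. If you would rather keep going on the full history, one option is to treat that error like a missing summary. In this sketch, `settle` is a hypothetical helper; whether a given error is worth retrying depends on its cause.

```python
from concurrent.futures import Future
from typing import Any

Message = dict[str, Any]


def settle(history: list[Message], pending: Future, sent: int) -> list[Message]:
    """Hypothetical helper: swap on success, otherwise keep the full history."""
    error = pending.exception()  # Waits for the request; None if it succeeded.
    if error is not None:
        print(f"Compaction failed: {error}")
        return history
    response = pending.result()
    if response.stop_reason != "compaction":
        return history
    return [{"role": "assistant", "content": response.content}, *history[sent:]]


history: list[Message] = [
    {"role": "user", "content": "question"},
    {"role": "assistant", "content": "answer"},
]

# Simulate a background request that raised instead of returning.
failed: Future = Future()
failed.set_exception(ConnectionError("simulated network error"))
history = settle(history, failed, sent=2)
# Compaction failed: simulated network error
```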

## Keep thinking valid while the summary is built

Turns that arrive while the summary is being written are kept turns: the swap leaves them in place after the block. If you send thinking blocks back on a model with [preserved thinking](https://platform.claude.com/docs/en/build-with-claude/preserved-thinking), the thinking in those turns stays valid only while the [conditions for kept thinking](https://platform.claude.com/docs/en/build-with-claude/compaction-thinking-blocks#conditions-for-kept-thinking-to-stay-valid) hold.
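A local check can catch an accidental edit to those turns, which step 2 of the swap rules out. This sketch records each message as it is appended and compares the records after the swap. The `fingerprint` helper and the placeholder content and signature are hypothetical, and the check does not cover every condition on the linked page.

```python
import json
from typing import Any

Message = dict[str, Any]


def fingerprint(message: Message) -> str:
    """Hypothetical helper: a stable string form of one message."""
    return json.dumps(message, sort_keys=True)


history: list[Message] = []
recorded: list[str] = []


def append(message: Message) -> None:
    history.append(message)
    recorded.append(fingerprint(message))  # Captured before any later change.


append({"role": "user", "content": "first question"})
append({"role": "assistant", "content": "first answer"})
sent = len(history)  # The compaction request goes out here.

append({"role": "user", "content": "second question"})
append(
    {
        "role": "assistant",
        "content": [
            # Placeholder values, not a real thinking block.
            {"type": "thinking", "thinking": "placeholder", "signature": "placeholder"},
            {"type": "text", "text": "second answer"},
        ],
    }
)

swapped = [{"role": "assistant", "content": "compaction block"}, *history[sent:]]
kept_unchanged = [fingerprint(m) for m in swapped[1:]] == recorded[sent:]
print(kept_unchanged)
# True
```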

## Availability

Background compaction is in beta on select models.

### API support

#### Claude API

| API | Status | Models |
| ----- | ----- | ----- |
| [Messages API](https://platform.claude.com/docs/en/build-with-claude/working-with-messages) | Beta | [Claude Fable 5.2](https://platform.claude.com/docs/en/models/fable-5-2/overview), [Claude Mythos 5.2](https://platform.claude.com/docs/en/models/mythos-5-2/overview), [Claude Fable 5.1](https://platform.claude.com/docs/en/models/fable-5-1/overview), [Claude Mythos 5.1](https://platform.claude.com/docs/en/models/mythos-5-1/overview), [Claude Fable 5](https://platform.claude.com/docs/en/models/fable-5/overview), [Claude Mythos 5](https://platform.claude.com/docs/en/models/mythos-5/overview), Claude Mythos Preview, [Claude Opus 5.6](https://platform.claude.com/docs/en/models/opus-5-6/overview), [Claude Opus 5.5](https://platform.claude.com/docs/en/models/opus-5-5/overview), [Claude Opus 5](https://platform.claude.com/docs/en/models/opus-5/overview), [Claude Opus 4.8](https://platform.claude.com/docs/en/models/opus-4-8/overview), [Claude Opus 4.7](https://platform.claude.com/docs/en/models/opus-4-7/overview), [Claude Opus 4.6](https://platform.claude.com/docs/en/models/opus-4-6/overview), [Claude Sonnet 5.6](https://platform.claude.com/docs/en/models/sonnet-5-6/overview), [Claude Sonnet 5.5](https://platform.claude.com/docs/en/models/sonnet-5-5/overview), [Claude Sonnet 5](https://platform.claude.com/docs/en/models/sonnet-5/overview), [Claude Sonnet 4.6](https://platform.claude.com/docs/en/models/sonnet-4-6/overview), [Claude Haiku 5.5](https://platform.claude.com/docs/en/models/haiku-5-5/overview) |

#### [Amazon Bedrock](https://platform.claude.com/docs/en/build-with-claude/claude-in-amazon-bedrock)

| API | Status | Models |
| ----- | ----- | ----- |
| [Messages API](https://platform.claude.com/docs/en/build-with-claude/working-with-messages) | Beta | Claude Fable 5.1, Claude Mythos 5.1, Claude Fable 5, Claude Mythos 5, Claude Opus 5.5, Claude Opus 5, Claude Opus 4.8, Claude Opus 4.7, Claude Sonnet 5.5, Claude Sonnet 5, Claude Haiku 5.5 |

#### [Amazon Bedrock (bedrock-runtime)](https://platform.claude.com/docs/en/build-with-claude/claude-on-amazon-bedrock-legacy)

| API | Status | Models |
| ----- | ----- | ----- |
| [Messages API](https://platform.claude.com/docs/en/build-with-claude/working-with-messages) | Beta<sup>1</sup> | Claude Fable 5.2, Claude Mythos 5.2, Claude Fable 5.1, Claude Mythos 5.1, Claude Fable 5, Claude Opus 5.6, Claude Opus 5.5, Claude Opus 5, Claude Opus 4.8, Claude Opus 4.7, Claude Opus 4.6, Claude Sonnet 5.6, Claude Sonnet 5.5, Claude Sonnet 5, Claude Sonnet 4.6, Claude Haiku 5.5 |

1. Available through the InvokeModel API. Send the beta in the request body, as the `bedrock-runtime` page’s [Send a beta through InvokeModel](https://platform.claude.com/docs/en/build-with-claude/claude-on-amazon-bedrock-legacy#send-a-beta-through-invoke-model) section shows.

#### [Claude Platform on AWS](https://platform.claude.com/docs/en/build-with-claude/claude-platform-on-aws)

| API | Status | Models |
| ----- | ----- | ----- |
| [Messages API](https://platform.claude.com/docs/en/build-with-claude/working-with-messages) | Beta | Claude Fable 5.2, Claude Fable 5.1, Claude Fable 5, Claude Opus 5.6, Claude Opus 5.5, Claude Opus 5, Claude Opus 4.8, Claude Opus 4.7, Claude Opus 4.6, Claude Sonnet 5.6, Claude Sonnet 5.5, Claude Sonnet 5, Claude Sonnet 4.6, Claude Haiku 5.5 |

#### [Claude Models on Google Cloud (Google managed)](https://platform.claude.com/docs/en/build-with-claude/claude-models-on-google-cloud/google-managed), [Microsoft Foundry (hosted on Anthropic)](https://platform.claude.com/docs/en/build-with-claude/claude-in-microsoft-foundry)

| API | Status | Models |
| ----- | ----- | ----- |
| [Messages API](https://platform.claude.com/docs/en/build-with-claude/working-with-messages) | Beta | Claude Fable 5.2, Claude Mythos 5.2, Claude Fable 5.1, Claude Mythos 5.1, Claude Fable 5, Claude Mythos 5, Claude Opus 5.6, Claude Opus 5.5, Claude Opus 5, Claude Opus 4.8, Claude Opus 4.7, Claude Opus 4.6, Claude Sonnet 5.6, Claude Sonnet 5.5, Claude Sonnet 5, Claude Sonnet 4.6, Claude Haiku 5.5 |

#### [Microsoft Foundry (hosted on Azure)](https://platform.claude.com/docs/en/build-with-claude/claude-in-microsoft-foundry)

| API | Status | Models |
| ----- | ----- | ----- |
| [Messages API](https://platform.claude.com/docs/en/build-with-claude/working-with-messages) | Beta | Claude Opus 5.5, Claude Opus 5, Claude Opus 4.8, Claude Sonnet 5.6, Claude Sonnet 5.5, Claude Sonnet 5, Claude Haiku 5.5 |

### Required beta headers

[Beta headers](https://platform.claude.com/docs/en/api/beta-headers) give you access to experimental features and new model capabilities before they become part of the standard API. Background compaction requires the following beta header value:

* `compact-2026-09-04`
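
The SDK programs on this page pass the value as a beta option on each request. For a raw HTTP call to the Claude API, a minimal sketch puts it in the `anthropic-beta` header. It builds the request without sending it, assumes your key is in `ANTHROPIC_API_KEY`, and uses placeholder messages; on `bedrock-runtime`, the beta goes in the request body instead.

```python
import json
import os
import urllib.request

body = {
    "model": "claude-opus-5-6",
    "max_tokens": 16000,
    # Placeholder history: send your own messages here.
    "messages": [
        {"role": "user", "content": "What are the main entities in the data model?"},
        {"role": "assistant", "content": "Recipe, Ingredient, RecipeIngredient, and Step."},
    ],
    "compaction": {"type": "summarize"},
}

request = urllib.request.Request(
    "https://api.anthropic.com/v1/messages",
    data=json.dumps(body).encode(),
    headers={
        "content-type": "application/json",
        "x-api-key": os.environ.get("ANTHROPIC_API_KEY", ""),  # Assumed variable name.
        "anthropic-version": "2026-10-21",
        "anthropic-beta": "compact-2026-09-04",
    },
    method="POST",
)
# urllib.request.urlopen(request) would send it.
```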