---
title: Compaction on demand
url: https://platform.claude.com/docs/en/build-with-claude/compaction-on-demand
description: Ask Claude to summarize a conversation when your application chooses, then continue from the summary.
featureMetadata:
  status: beta
  betaHeader: compact-2026-09-04
  supportedModels:
    - claude-fable-5-2
    - claude-mythos-5-2
    - claude-fable-5-1
    - claude-mythos-5-1
    - claude-fable-5
    - claude-mythos-5
    - claude-mythos-preview
    - claude-opus-5-6
    - claude-opus-5-5
    - claude-opus-5
    - claude-sonnet-5-6
    - claude-sonnet-5-5
    - claude-sonnet-5
    - claude-haiku-5-5
    - claude-opus-4-8
    - claude-opus-4-7
    - claude-opus-4-6
    - claude-sonnet-4-6
  supportedPlatforms:
    Claude API: beta
    Amazon Bedrock: beta
    Amazon Bedrock (bedrock-runtime):
      availability: beta
      note: Available through the InvokeModel API. Send the beta in the request body, as the `bedrock-runtime` page's [Send a beta through InvokeModel](https://platform.claude.com/docs/en/build-with-claude/claude-on-amazon-bedrock-legacy#send-a-beta-through-invoke-model) section shows.
    Claude Platform on AWS: beta
    Claude Models on Google Cloud (Anthropic managed): beta
    Claude Models on Google Cloud (Google managed): beta
    Microsoft Foundry: beta
---

With on-demand compaction, your application determines when a conversation is summarized: you send one request with the `compaction` parameter, and Claude returns a summary in place of a reply.

## How on-demand compaction works

A compaction request is separate from your conversation turns. You send the conversation as it stands with the `compaction` parameter, and the response contains a single `compaction` block. The block holds a readable text summary and a signature. Send the block in later requests exactly as you received it.

From then on, the block takes the place of the messages it summarizes. It goes first in `messages`, you remove the summarized messages, and your next turn follows the block. Claude receives the summary where those messages were.

<Frame>
  ![A compaction request with four messages returns one compaction block, no reply; the next request opens with it in their place](https://platform.claude.com/docs/images/compaction-on-demand-swap.svg)

  Two requests and the response between them. Compaction request: four messages (user 1, asst 1, user 2, asst 2). Response: one compaction block, no reply. Next request: the compaction block first, then user 3.
</Frame>
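The swap in the diagram can be sketched with plain Python dictionaries. This is a minimal sketch that makes no API call: the message text, summary, and signature are placeholders, and `swap_in_summary` is a hypothetical helper, not an SDK function.

```python
def swap_in_summary(block: dict, next_user_text: str) -> list:
    """Hypothetical helper: build the messages for the request after a compaction."""
    return [
        {"role": "assistant", "content": [block]},  # the block goes first, unmodified
        {"role": "user", "content": next_user_text},  # the next turn follows it
    ]


# Placeholder messages, named after the four messages in the diagram.
history = [
    {"role": "user", "content": "user 1"},
    {"role": "assistant", "content": "asst 1"},
    {"role": "user", "content": "user 2"},
    {"role": "assistant", "content": "asst 2"},
]

# Placeholder for the block that a compaction request would return.
block = {"type": "compaction", "content": "Placeholder summary.", "signature": "placeholder"}

# Rebinding history drops all four summarized messages.
history = swap_in_summary(block, "user 3")
print([message["role"] for message in history])  # ['assistant', 'user']
```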

## Request a summary

Send the conversation as it stands, with `"compaction": {"type": "summarize"}` and the `compact-2026-09-04` beta header. Every later request that carries the signed block needs the header too.

Use the same system prompt and tools as in the rest of the conversation. The conversation in this example has neither:

<CodeGroup>
  ```bash cURL
  # max_tokens caps the whole call, including any thinking, so leave room for a long summary.
  curl https://api.anthropic.com/v1/messages \
    -H "x-api-key: $ANTHROPIC_API_KEY" \
    -H "anthropic-version: 2026-10-21" \
    -H "anthropic-beta: compact-2026-09-04" \
    -H "content-type: application/json" \
    -d '{
      "model": "claude-opus-5-6",
      "max_tokens": 16000,
      "messages": [
        {"role": "user", "content": "I am building a recipe app. Help me name the main entities in the data model."},
        {"role": "assistant", "content": "Start with Recipe, Ingredient, and Step. Add a RecipeIngredient entry that holds the quantity and unit for each ingredient in a recipe."},
        {"role": "user", "content": "Good. Now suggest field names for Recipe."}
      ],
      "compaction": {"type": "summarize"}
    }'
  ```

  ```bash CLI
  ant beta:messages create --beta compact-2026-09-04 <<'YAML'
  model: claude-opus-5-6
  # max_tokens caps the whole call, including any thinking, so leave room for a long summary.
  max_tokens: 16000
  messages:
    - role: user
      content: I am building a recipe app. Help me name the main entities in the data model.
    - role: assistant
      content: Start with Recipe, Ingredient, and Step. Add a RecipeIngredient entry that holds the quantity and unit for each ingredient in a recipe.
    - role: user
      content: Good. Now suggest field names for Recipe.
  compaction:
    type: summarize
  YAML
  ```

  ```python Python
  import anthropic
  from anthropic.types.beta import BetaMessageParam

  client = anthropic.Anthropic()

  history: list[BetaMessageParam] = [
      {
          "role": "user",
          "content": "I am building a recipe app. Help me name the main entities in the data model.",
      },
      {
          "role": "assistant",
          "content": "Start with Recipe, Ingredient, and Step. Add a RecipeIngredient entry that holds the quantity and unit for each ingredient in a recipe.",
      },
      {"role": "user", "content": "Good. Now suggest field names for Recipe."},
  ]

  response = client.beta.messages.create(
      model="claude-opus-5-6",
      # max_tokens caps the whole call, including any thinking, so leave room for a long summary.
      max_tokens=16000,
      betas=["compact-2026-09-04"],
      messages=history,
      compaction={"type": "summarize"},
  )
  print(f"Stop reason: {response.stop_reason}")
  ```

  ```typescript TypeScript
  import Anthropic from "@anthropic-ai/sdk";

  const client = new Anthropic();

  const history: Anthropic.Beta.Messages.BetaMessageParam[] = [
    {
      role: "user",
      content: "I am building a recipe app. Help me name the main entities in the data model."
    },
    {
      role: "assistant",
      content:
        "Start with Recipe, Ingredient, and Step. Add a RecipeIngredient entry that holds the quantity and unit for each ingredient in a recipe."
    },
    { role: "user", content: "Good. Now suggest field names for Recipe." }
  ];

  const response = await client.beta.messages.create({
    model: "claude-opus-5-6",
    // max_tokens caps the whole call, including any thinking, so leave room for a long summary.
    max_tokens: 16000,
    betas: ["compact-2026-09-04"],
    messages: history,
    compaction: { type: "summarize" }
  });
  console.log(`Stop reason: ${response.stop_reason}`);
  ```

  ```csharp C#
  using Anthropic;
  using Anthropic.Models.Beta;
  using Anthropic.Models.Beta.Messages;
  using Model = Anthropic.Models.Messages.Model;

  AnthropicClient client = new();

  List<BetaMessageParam> history =
  [
      new BetaUserMessageParam
      {
          Content = "I am building a recipe app. Help me name the main entities in the data model.",
      },
      new BetaAssistantMessageParam
      {
          Content = "Start with Recipe, Ingredient, and Step. Add a RecipeIngredient entry that holds the quantity and unit for each ingredient in a recipe.",
      },
      new BetaUserMessageParam { Content = "Good. Now suggest field names for Recipe." },
  ];

  var response = await client.Beta.Messages.Create(new MessageCreateParams
  {
      Model = Model.ClaudeOpus5_6,
      // MaxTokens caps the whole call, including any thinking, so leave room for a long summary.
      MaxTokens = 16000,
      Betas = [AnthropicBeta.Compact2026_09_04],
      Messages = history,
      Compaction = new BetaCompactionConfig(), // type defaults to "summarize"
  });

  Console.WriteLine($"Stop reason: {response.StopReason?.Raw()}");
  ```

  ```go Go
  package main

  import (
  	"context"
  	"fmt"
  	"log"

  	"github.com/anthropics/anthropic-sdk-go/v2"
  )

  func main() {
  	client := anthropic.NewClient()

  	history := []anthropic.BetaMessageParam{
  		anthropic.NewBetaUserMessage(anthropic.NewBetaTextBlock("I am building a recipe app. Help me name the main entities in the data model.")),
  		{OfAssistant: &anthropic.BetaAssistantMessageParam{
  			Content: []anthropic.BetaContentBlockParamUnion{anthropic.NewBetaTextBlock("Start with Recipe, Ingredient, and Step. Add a RecipeIngredient entry that holds the quantity and unit for each ingredient in a recipe.")},
  		}},
  		anthropic.NewBetaUserMessage(anthropic.NewBetaTextBlock("Good. Now suggest field names for Recipe.")),
  	}

  	response, err := client.Beta.Messages.New(context.TODO(), anthropic.BetaMessageNewParams{
  		Model: anthropic.ModelClaudeOpus5_6,
  		// MaxTokens caps the whole call, including any thinking, so leave room for a long summary.
  		MaxTokens: 16000,
  		Betas:     []anthropic.AnthropicBeta{anthropic.AnthropicBetaCompact2026_09_04},
  		Messages:  history,
  		Compaction: anthropic.BetaCompactionConfigUnionParam{
  			OfSummarize: &anthropic.BetaSummarizeCompactionParam{},
  		},
  	})
  	if err != nil {
  		log.Fatal(err)
  	}
  	fmt.Println("Stop reason:", response.StopReason)
  }
  ```

  ```java Java
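  import com.anthropic.client.okhttp.AnthropicOkHttpClient;
  import com.anthropic.models.beta.AnthropicBeta;
  import com.anthropic.models.beta.messages.BetaCompactionConfig;
  import com.anthropic.models.beta.messages.MessageCreateParams;
  import com.anthropic.models.messages.Model;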

  void main() {
      var client = AnthropicOkHttpClient.fromEnv();

      var params = MessageCreateParams.builder()
          .model(Model.CLAUDE_OPUS_5_6)
          // maxTokens caps the whole call, including any thinking, so leave room for a long summary.
          .maxTokens(16000)
          .addBeta(AnthropicBeta.COMPACT_2026_09_04)
          .addUserMessage("I am building a recipe app. Help me name the main entities in the data model.")
          .addAssistantMessage("Start with Recipe, Ingredient, and Step. Add a RecipeIngredient entry that holds the quantity and unit for each ingredient in a recipe.")
          .addUserMessage("Good. Now suggest field names for Recipe.")
          .compaction(BetaCompactionConfig.builder().build()) // type defaults to "summarize"
          .build();

      var response = client.beta().messages().create(params);
      response.stopReason().ifPresent(reason -> IO.println("Stop reason: " + reason));
  }
  ```

  ```php PHP
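  <?php

  require_once __DIR__ . '/vendor/autoload.php';

  use Anthropic\Beta\AnthropicBeta;
  use Anthropic\Beta\Messages\BetaCompactionConfig;
  use Anthropic\Beta\Messages\BetaMessageParam;
  use Anthropic\Beta\Messages\BetaMessageParam\Role;
  use Anthropic\Client;
  use Anthropic\Messages\Model;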

  $client = new Client();

  $history = [
      BetaMessageParam::with(
          role: Role::USER,
          content: 'I am building a recipe app. Help me name the main entities in the data model.',
      ),
      BetaMessageParam::with(
          role: Role::ASSISTANT,
          content: 'Start with Recipe, Ingredient, and Step. Add a RecipeIngredient entry that holds the quantity and unit for each ingredient in a recipe.',
      ),
      BetaMessageParam::with(role: Role::USER, content: 'Good. Now suggest field names for Recipe.'),
  ];

  $response = $client->beta->messages->create(
      model: Model::CLAUDE_OPUS_5_6,
      // maxTokens caps the whole call, including any thinking, so leave room for a long summary.
      maxTokens: 16000,
      betas: [AnthropicBeta::COMPACT_2026_09_04],
      messages: $history,
      compaction: BetaCompactionConfig::with(), // type defaults to 'summarize'
  );

  echo "Stop reason: {$response->stopReason}", PHP_EOL;
  ```

  ```ruby Ruby
  require "anthropic"

  client = Anthropic::Client.new

  history = [
    {
      role: "user",
      content: "I am building a recipe app. Help me name the main entities in the data model."
    },
    {
      role: "assistant",
      content: "Start with Recipe, Ingredient, and Step. Add a RecipeIngredient entry that holds the quantity and unit for each ingredient in a recipe."
    },
    { role: "user", content: "Good. Now suggest field names for Recipe." }
  ]

  response = client.beta.messages.create(
    model: Anthropic::Model::CLAUDE_OPUS_5_6,
    # max_tokens caps the whole call, including any thinking, so leave room for a long summary.
    max_tokens: 16000,
    betas: [Anthropic::AnthropicBeta::COMPACT_2026_09_04],
    messages: history,
    compaction: { type: "summarize" }
  )
  puts "Stop reason: #{response.stop_reason}"
  ```

  ```rust Rust
  use anthropic::types::{
      beta::{
          AnthropicBeta,
          messages::{BetaCompactionConfig, BetaMessageParam, MessageCreateParams},
      },
      messages::Model,
  };

  // Assumption: Tokio is the async runtime.
  #[tokio::main]
  async fn main() -> Result<(), Box<dyn std::error::Error>> {
      let client = anthropic::Client::from_env()?;

      let history = [
          BetaMessageParam::user(
              "I am building a recipe app. Help me name the main entities in the data model.",
          ),
          BetaMessageParam::assistant(
              "Start with Recipe, Ingredient, and Step. Add a RecipeIngredient entry that holds \
               the quantity and unit for each ingredient in a recipe.",
          ),
          BetaMessageParam::user("Good. Now suggest field names for Recipe."),
      ];

      // max_tokens caps the whole call, including any thinking, so leave room for a long summary.
      let params = MessageCreateParams::new(Model::ClaudeOpus5_6, history, 16_000)
          .add_beta(AnthropicBeta::Compact2026_09_04)
          .compaction(BetaCompactionConfig::summarize());
      let response = client.beta().messages().create(params).await?;
      if let Some(stop_reason) = response.stop_reason {
          println!("Stop reason: {stop_reason}");
      }
      Ok(())
  }
  ```
</CodeGroup>
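When a conversation does have a system prompt and tools, one way to keep them identical is to derive the compaction request from the request body you use for normal turns. The following is a minimal sketch on raw request dictionaries. Both helpers and the `lookup_unit` tool are hypothetical, and the list of carried fields is an assumption to adapt to your own requests.

```python
# Assumption: these are the only fields your application carries over from a normal turn.
CARRIED_FIELDS = ("model", "system", "tools", "thinking", "messages")


def build_compaction_request(turn_request: dict, max_tokens: int = 16000) -> dict:
    """Hypothetical helper: reuse the turn's settings and ask for a summary."""
    request = {key: turn_request[key] for key in CARRIED_FIELDS if key in turn_request}
    request["max_tokens"] = max_tokens
    request["compaction"] = {"type": "summarize"}
    return request


def needs_beta_header(request: dict) -> bool:
    """Hypothetical helper: True if the request compacts or carries a compaction block."""
    if "compaction" in request:
        return True
    return any(
        block.get("type") == "compaction"
        for message in request["messages"]
        if isinstance(message["content"], list)  # string content holds no blocks
        for block in message["content"]
    )


turn_request = {
    "model": "claude-opus-5-6",
    "max_tokens": 2048,
    "system": "You help design a recipe app's data model.",
    # Hypothetical tool, included only to show that it is carried over unchanged.
    "tools": [{"name": "lookup_unit", "input_schema": {"type": "object"}}],
    "messages": [{"role": "user", "content": "Name the main entities."}],
}

compaction_request = build_compaction_request(turn_request)
print(needs_beta_header(turn_request), needs_beta_header(compaction_request))  # False True
```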

The API summarizes every message in the request once. It returns the block alone, with no reply or thinking, and the stop reason is `"compaction"`:

```json Response
{
  "id": "msg_013Zva2CMHLNnXjNJJKqJ2EF",
  "type": "message",
  "role": "assistant",
  "model": "claude-opus-5-6",
  "content": [
    {
      "type": "compaction",
      "content": "Summary of the conversation: the user is designing the data model for a recipe app. The entities agreed so far are Recipe, Ingredient, Step, and RecipeIngredient, which holds the quantity and unit. The user then asked for field names for Recipe.",
      "signature": "EuYBCkQY..."
    }
  ],
  "stop_reason": "compaction",
  "usage": {
    "input_tokens": 0,
    "output_tokens": 0,
    "iterations": [{ "type": "compaction", "input_tokens": 144, "output_tokens": 276 }]
  }
}
```

The summarization call uses the request’s model, system prompt, tools, and thinking settings. It reads the tool definitions but never runs a tool. [Count compaction usage](https://platform.claude.com/docs/en/build-with-claude/compaction-on-demand#understanding-usage) shows how the call is billed.
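In the sample response, the top-level token counts are zero and the summarization call’s tokens appear under `usage.iterations`. The following minimal sketch reads a response of that shape as a parsed JSON dictionary. Both helpers are hypothetical, and the summary text is shortened to a placeholder.

```python
from typing import Optional


def compaction_block(response: dict) -> Optional[dict]:
    """Hypothetical helper: return the block, or None if no summary came back."""
    if response["stop_reason"] != "compaction":
        return None
    return next((b for b in response["content"] if b["type"] == "compaction"), None)


def compaction_tokens(response: dict) -> tuple:
    """Hypothetical helper: sum input and output tokens over compaction iterations."""
    iterations = [
        item
        for item in response["usage"].get("iterations", [])
        if item["type"] == "compaction"
    ]
    return (
        sum(item["input_tokens"] for item in iterations),
        sum(item["output_tokens"] for item in iterations),
    )


# Same shape and token counts as the sample response; the summary is a placeholder.
response = {
    "content": [{"type": "compaction", "content": "Placeholder.", "signature": "placeholder"}],
    "stop_reason": "compaction",
    "usage": {
        "input_tokens": 0,
        "output_tokens": 0,
        "iterations": [{"type": "compaction", "input_tokens": 144, "output_tokens": 276}],
    },
}

print(compaction_tokens(response))  # (144, 276)
```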

When you stream the response, the block arrives whole. You get one `content_block_start` event carrying the complete block, then `content_block_stop`, with no `content_block_delta` events. `ping` events can arrive before or between them.
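Because there are no deltas to accumulate, a stream handler can take the block straight from the start event. This is a minimal sketch over already-parsed event dictionaries. `block_from_stream` is a hypothetical helper, and the sketch assumes the stop reason arrives in a `message_delta` event, as it does for other streamed messages.

```python
from typing import Iterable, Optional


def block_from_stream(events: Iterable[dict]) -> Optional[dict]:
    """Hypothetical helper: return the streamed compaction block, or None."""
    block, stop_reason = None, None
    for event in events:
        if event["type"] == "content_block_start":
            if event["content_block"]["type"] == "compaction":
                block = event["content_block"]  # already complete
        elif event["type"] == "message_delta":
            # Assumption: the stop reason is reported here.
            stop_reason = event["delta"].get("stop_reason")
        # Every other event type, including ping, is ignored.
    return block if stop_reason == "compaction" else None


# Abbreviated placeholder stream.
events = [
    {"type": "ping"},
    {
        "type": "content_block_start",
        "index": 0,
        "content_block": {"type": "compaction", "content": "Placeholder.", "signature": "sig"},
    },
    {"type": "ping"},
    {"type": "content_block_stop", "index": 0},
    {"type": "message_delta", "delta": {"stop_reason": "compaction"}},
]

print(block_from_stream(events)["type"])  # compaction
```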

### Leave room for the summary

The request’s `max_tokens` (java, php: `maxTokens`; csharp, go: `MaxTokens`) caps the whole call, including any thinking before the summary. A call that reaches the limit [returns no summary](https://platform.claude.com/docs/en/build-with-claude/compaction-on-demand#when-no-summary-comes-back). The example allows 16,000 tokens.

Claude Opus 5.6 writes long summaries, so set the limit to at least 16,000 on that model. At the `xhigh` or `max` [effort level](https://platform.claude.com/docs/en/build-with-claude/effort), set it to at least 64,000 and [stream the response](https://platform.claude.com/docs/en/build-with-claude/streaming).
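These minimums can be applied as a floor on whatever limit your application requests. The following is a minimal sketch: `compaction_settings` is a hypothetical helper, and it assumes that both minimums apply to Claude Opus 5.6 only, so it leaves other models unchanged.

```python
from typing import Optional


def compaction_settings(model: str, max_tokens: int, effort: Optional[str] = None) -> tuple:
    """Hypothetical helper: return (max_tokens, should_stream) for a compaction call."""
    # Assumption: the minimums apply to this model only.
    if model != "claude-opus-5-6":
        return max_tokens, False
    if effort in ("xhigh", "max"):
        return max(max_tokens, 64000), True  # higher floor, and stream the response
    return max(max_tokens, 16000), False


print(compaction_settings("claude-opus-5-6", 8192))  # (16000, False)
print(compaction_settings("claude-opus-5-6", 8192, effort="max"))  # (64000, True)
```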

### Check the request before you send it

A compaction request has these requirements:

* **Model:** The model must support on-demand compaction. To check, call the [Models API](https://platform.claude.com/docs/en/api/beta/models/list) with the beta header and read the model’s `capabilities.compaction` (csharp, go: `Capabilities.Compaction`).
* **Conversation size:** The conversation must still fit the model’s context window, so compact before you outgrow it.
* **System prompt and tools:** Match the rest of the conversation. On a model with [preserved thinking](https://platform.claude.com/docs/en/build-with-claude/preserved-thinking), a mismatch invalidates the thinking in any turns that you keep.
* **Tool calls:** If the last `assistant` turn ends in a tool call, send that turn’s tool results first. Otherwise, the API rejects the request.
* **Context management:** Leave out `context_management` (java, php: `contextManagement`; csharp, go: `ContextManagement`). You can’t combine it with on-demand compaction in the same request.
* **Output controls:** Leave out `stop_sequences` (java, php: `stopSequences`; csharp, go: `StopSequences`), `output_config.format` (ruby: `output_config.format_`; java, php: `outputConfig.format`; csharp, go: `OutputConfig.Format`), and a `tool_choice` (java, php: `toolChoice`; csharp, go: `ToolChoice`) of type `any` or `tool`. They would do nothing on a summarization call, and the API rejects them.
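The last three requirements depend only on the request body, so you can check them locally. This is a minimal sketch over a raw request dictionary. `compaction_problems` is a hypothetical helper, the tool call is a placeholder, and the sketch does not check model support, conversation size, or whether the system prompt and tools match.

```python
def blocks(message: dict) -> list:
    """Return a message's content blocks; string content has none."""
    content = message["content"]
    return content if isinstance(content, list) else []


def compaction_problems(request: dict) -> list:
    """Hypothetical helper: list what to fix before sending a compaction request."""
    problems = [
        f"remove {field}"
        for field in ("context_management", "stop_sequences")
        if field in request
    ]
    if "format" in request.get("output_config", {}):
        problems.append("remove output_config.format")
    if request.get("tool_choice", {}).get("type") in ("any", "tool"):
        problems.append("remove tool_choice")

    # Find tool calls in the last assistant turn that no later message answers.
    messages = request["messages"]
    assistant_turns = [i for i, m in enumerate(messages) if m["role"] == "assistant"]
    if assistant_turns:
        last = assistant_turns[-1]
        called = {b["id"] for b in blocks(messages[last]) if b["type"] == "tool_use"}
        answered = {
            b["tool_use_id"]
            for message in messages[last + 1 :]
            for b in blocks(message)
            if b["type"] == "tool_result"
        }
        problems += [f"send the result for {call}" for call in sorted(called - answered)]
    return problems


request = {
    "stop_sequences": ["END"],
    "messages": [
        {"role": "user", "content": "Look up the unit for flour."},
        # Placeholder tool call with no result yet.
        {
            "role": "assistant",
            "content": [{"type": "tool_use", "id": "call_1", "name": "lookup", "input": {}}],
        },
    ],
}

print(compaction_problems(request))  # ['remove stop_sequences', 'send the result for call_1']
```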

## Continue from the summary

In your history, replace the messages you sent with the returned assistant message. Keep the `compaction` block exactly as the API returned it, including its `signature`. Any turns taken after you sent the compaction request follow the block unchanged, which is what [Compaction in the background](https://platform.claude.com/docs/en/build-with-claude/compaction-background) builds on. Send the block first on every later request, with the beta header:

```json
{
  "model": "claude-opus-5-6",
  "max_tokens": 2048,
  "messages": [
    {
      "role": "assistant",
      "content": [
        {
          "type": "compaction",
          "content": "Summary of the conversation: the user is designing the data model for a recipe app. The entities agreed so far are Recipe, Ingredient, Step, and RecipeIngredient, which holds the quantity and unit. The user then asked for field names for Recipe.",
          "signature": "EuYBCkQY..."
        }
      ]
    },
    {
      "role": "assistant",
      "content": "For Recipe, use title, description, servings, prep_minutes, and cook_minutes. Add created_at and updated_at timestamps."
    },
    { "role": "user", "content": "Now do the same for Ingredient." }
  ]
}
```

This example continues the request sample, which ended on a `user` turn. The second `assistant` message is the reply to that last summarized `user` turn. It arrived while the API was writing the summary, so the summary doesn’t cover it. Two `assistant` messages in a row are fine here, because the block still comes first. The diagram shows the simpler case, where no turn happens while the API writes the summary.
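One way to keep such turns is to record how many messages you sent, then replace only that prefix. This is a minimal sketch that assumes your history only grows by appending. `apply_summary` is a hypothetical helper, and the text is shortened to placeholders.

```python
def apply_summary(history: list, sent_count: int, summary_content: list) -> list:
    """Hypothetical helper: replace the first sent_count messages with the summary."""
    # Assumption: history is append-only, so the summarized messages are its prefix.
    return [{"role": "assistant", "content": summary_content}] + history[sent_count:]


history = [
    {"role": "user", "content": "Name the main entities."},
    {"role": "assistant", "content": "Recipe, Ingredient, Step, RecipeIngredient."},
    {"role": "user", "content": "Suggest field names for Recipe."},
]
sent_count = len(history)  # record this when you send the compaction request

# These turns happen after the request was sent, so the summary doesn't cover them.
history.append({"role": "assistant", "content": "Use title, description, and servings."})
history.append({"role": "user", "content": "Now do the same for Ingredient."})

# Placeholder for the content of the returned assistant message.
summary_content = [{"type": "compaction", "content": "Placeholder.", "signature": "sig"}]

history = apply_summary(history, sent_count, summary_content)
print([message["role"] for message in history])  # ['assistant', 'assistant', 'user']
```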

The API puts the summary where the block stands and passes every later message to Claude unchanged. Follow these rules:

* Put the block first in `messages`, either as an `assistant` message of its own or as the first content block of the first message, whether that is a `user` or `assistant` message.
* Remove exactly the summarized messages. If any remain in front of the block, the request returns a 400 error (`compaction_block_misplaced`).
* Send exactly one `compaction` block on every later request.
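The two allowed placements can be sketched as follows, with a check that exactly one block sits at the very start. This is a minimal sketch: all three helpers are hypothetical, and the block is a placeholder.

```python
def as_own_message(block: dict, later: list) -> list:
    """Hypothetical helper: send the block as an assistant message of its own."""
    return [{"role": "assistant", "content": [block]}, *later]


def as_first_block(block: dict, later: list) -> list:
    """Hypothetical helper: prepend the block to the first remaining message."""
    first, *rest = later
    content = first["content"]
    if isinstance(content, str):
        content = [{"type": "text", "text": content}]  # convert to block form
    return [{"role": first["role"], "content": [block, *content]}, *rest]


def placed_correctly(messages: list) -> bool:
    """Hypothetical helper: True if the only block is block 0 of message 0."""
    positions = [
        (i, j)
        for i, message in enumerate(messages)
        if isinstance(message["content"], list)
        for j, item in enumerate(message["content"])
        if item["type"] == "compaction"
    ]
    return positions == [(0, 0)]


block = {"type": "compaction", "content": "Placeholder.", "signature": "sig"}
later = [{"role": "user", "content": "Now do the same for Ingredient."}]

print(placed_correctly(as_own_message(block, later)))  # True
print(placed_correctly(as_first_block(block, later)))  # True
print(placed_correctly(later + as_own_message(block, [])))  # False
```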

<Warning>
  Two mistakes in the swap can pass without an error:

  * **The block is left out of a later request:** Claude gets no summary.
  * **Summarized messages stay after the block:** The API sends them to Claude again.
</Warning>

On [models with preserved thinking](https://platform.claude.com/docs/en/build-with-claude/preserved-thinking/prefix-checks#outcomes), each of these mistakes also [invalidates thinking](https://platform.claude.com/docs/en/build-with-claude/preserved-thinking/prefix-checks#mismatch-behavior):

* **Block left out:** Invalidates the thinking produced since the swap. It also invalidates earlier thinking unless you resend the full history.
* **Summarized messages left in:** Invalidates the thinking already in those messages and in the messages after them.
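Because the API may not report either mistake, a local guard before each request can catch them. This is a minimal sketch: `swap_mistakes` is a hypothetical helper, and it assumes your application keeps the same message objects in memory rather than copying them.

```python
def swap_mistakes(messages: list, summarized: list) -> list:
    """Hypothetical helper: report the two swap mistakes that can pass silently."""
    mistakes = []
    first = messages[0]["content"] if messages else None
    if not (isinstance(first, list) and first and first[0]["type"] == "compaction"):
        mistakes.append("block left out")
    # Assumption: messages are not copied, so object identity finds leftovers.
    summarized_ids = {id(message) for message in summarized}
    if any(id(message) in summarized_ids for message in messages):
        mistakes.append("summarized messages left in")
    return mistakes


summarized = [{"role": "user", "content": "Name the main entities."}]
block_message = {
    "role": "assistant",
    "content": [{"type": "compaction", "content": "Placeholder.", "signature": "sig"}],
}
next_turn = {"role": "user", "content": "Now do the same for Ingredient."}

print(swap_mistakes([block_message, next_turn], summarized))  # []
print(swap_mistakes([next_turn], summarized))  # ['block left out']
```

Comparing by identity rather than by value avoids a false alarm when a user repeats an earlier message word for word.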

Threshold compaction works the other way around: its block follows the messages it summarizes, and the API drops them for you. See [Passing compaction blocks back](https://platform.claude.com/docs/en/build-with-claude/compaction-threshold#passing-compaction-blocks-back).

For kept turns, see [Conditions for kept thinking to stay valid](https://platform.claude.com/docs/en/build-with-claude/compaction-thinking-blocks#conditions-for-kept-thinking-to-stay-valid).

### Compact again

To compact a conversation that already starts with a block, send `compaction` again. The new block summarizes the old summary and everything after it. From then on, send only the newest block.
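A second compaction can be sketched as follows. To stay runnable without an API key, this minimal sketch replaces the API call with `fake_compact`, a hypothetical stub that returns a placeholder block.

```python
def fake_compact(messages: list) -> list:
    """Hypothetical stub for a compaction request; returns placeholder content."""
    text = f"Placeholder summary of {len(messages)} messages."
    return [{"type": "compaction", "content": text, "signature": "new"}]


old_block = {"type": "compaction", "content": "First summary.", "signature": "old"}
history = [
    {"role": "assistant", "content": [old_block]},
    {"role": "user", "content": "Which fields should Step have?"},
    {"role": "assistant", "content": "Use position and instruction."},
]

# The request includes the old block; the new history keeps only the newest one.
history = [{"role": "assistant", "content": fake_compact(history)}]
print(history[0]["content"][0]["content"])  # Placeholder summary of 3 messages.
```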

## Compact in a loop

After each turn, the loop adds the last response’s input and output tokens together, because the next request sends the reply too. When that total passes a limit and another turn is still to come, the loop sends a compaction request with the same model and system prompt. If the stop reason is `"compaction"`, the loop replaces its history with the returned message and prints the number of the next turn. The sample’s limit of 2,000 tokens is deliberately low, so that a short conversation compacts. Set yours near your real input budget.

<CodeGroup exclude="shell:cURL, shell:CLI">
  <CodeGroupItem language="cURL">
    This workflow needs more logic than a single shell command. Use the Anthropic SDK to run it.
  </CodeGroupItem>

  <CodeGroupItem language="CLI">
    This workflow needs more logic than a single shell command. Use the Anthropic SDK to run it.
  </CodeGroupItem>

  ```python Python
  import anthropic
  from anthropic.types.beta import BetaMessageParam

  client = anthropic.Anthropic()

  # Set this near your real input budget. It is low here so a short conversation compacts.
  COMPACT_AT_TOKENS = 2000
  SYSTEM = "You help design a recipe app's data model. Keep answers short."

  QUESTIONS = [
      "What are the main entities in the data model?",
      "Which fields should Recipe have?",
      "Which fields should Ingredient have?",
      "Which fields should RecipeIngredient have?",
      "Which fields should Step have?",
      "Which indexes should these tables have?",
      "Which fields should be required?",
      "Which fields should have default values?",
  ]

  history: list[BetaMessageParam] = []
  for turn, question in enumerate(QUESTIONS, start=1):
      history.append({"role": "user", "content": question})
      response = client.beta.messages.create(
          model="claude-opus-5-6",
          max_tokens=8192,
          system=SYSTEM,
          betas=["compact-2026-09-04"],
          messages=history,
      )
      history.append({"role": "assistant", "content": response.content})

      # The next request sends this reply too, so count it.
      conversation_tokens = response.usage.input_tokens + response.usage.output_tokens
      if conversation_tokens > COMPACT_AT_TOKENS and turn < len(QUESTIONS):
          summary = client.beta.messages.create(
              model="claude-opus-5-6",
              max_tokens=16000,
              system=SYSTEM,
              betas=["compact-2026-09-04"],
              messages=history,
              compaction={"type": "summarize"},
          )
          if summary.stop_reason == "compaction":
              # Use client.beta.messages. If you call client.messages and serialize blocks yourself,
              # use to_dict() or model_dump(exclude_none=True): a plain model_dump() adds
              # citations: null and text: null to the block, and the API rejects it.
              history = [{"role": "assistant", "content": summary.content}]
              print(f"Compacted before turn {turn + 1}")
  ```

  ```typescript TypeScript
  import Anthropic from "@anthropic-ai/sdk";

  const client = new Anthropic();

  // Set this near your real input budget. It is low here so a short conversation compacts.
  const compactAtTokens = 2000;
  const systemPrompt = "You help design a recipe app's data model. Keep answers short.";

  const questions = [
    "What are the main entities in the data model?",
    "Which fields should Recipe have?",
    "Which fields should Ingredient have?",
    "Which fields should RecipeIngredient have?",
    "Which fields should Step have?",
    "Which indexes should these tables have?",
    "Which fields should be required?",
    "Which fields should have default values?"
  ];

  let history: Anthropic.Beta.Messages.BetaMessageParam[] = [];
  for (const [index, question] of questions.entries()) {
    const turn = index + 1;
    history.push({ role: "user", content: question });
    const response = await client.beta.messages.create({
      model: "claude-opus-5-6",
      max_tokens: 8192,
      system: systemPrompt,
      betas: ["compact-2026-09-04"],
      messages: history
    });
    history.push({ role: "assistant", content: response.content });

    // The next request sends this reply too, so count it.
    const conversationTokens = response.usage.input_tokens + response.usage.output_tokens;
    if (conversationTokens > compactAtTokens && turn < questions.length) {
      const summary = await client.beta.messages.create({
        model: "claude-opus-5-6",
        max_tokens: 16000,
        system: systemPrompt,
        betas: ["compact-2026-09-04"],
        messages: history,
        compaction: { type: "summarize" }
      });
      if (summary.stop_reason === "compaction") {
        history = [{ role: "assistant", content: summary.content }];
        console.log(`Compacted before turn ${turn + 1}`);
      }
    }
  }
  ```

  ```csharp C#
  using Anthropic;
  using Anthropic.Models.Beta;
  using Anthropic.Models.Beta.Messages;
  using Model = Anthropic.Models.Messages.Model;

  AnthropicClient client = new();

  // Set this near your real input budget. It is low here so a short conversation compacts.
  const int CompactAtTokens = 2000;
  const string SystemPrompt = "You help design a recipe app's data model. Keep answers short.";

  string[] questions =
  [
      "What are the main entities in the data model?",
      "Which fields should Recipe have?",
      "Which fields should Ingredient have?",
      "Which fields should RecipeIngredient have?",
      "Which fields should Step have?",
      "Which indexes should these tables have?",
      "Which fields should be required?",
      "Which fields should have default values?",
  ];

  List<BetaMessageParam> history = [];
  foreach (var (index, question) in questions.Index())
  {
      var turn = index + 1;
      history.Add(new BetaUserMessageParam { Content = question });
      var response = await client.Beta.Messages.Create(new MessageCreateParams
      {
          Model = Model.ClaudeOpus5_6,
          MaxTokens = 8192,
          System = SystemPrompt,
          Betas = [AnthropicBeta.Compact2026_09_04],
          Messages = history,
      });
      history.Add(new BetaAssistantMessageParam
      {
          Content = response.Content.Select(block => new BetaContentBlockParam(block.Json)).ToList(),
      });

      // The next request sends this reply too, so count it.
      var conversationTokens = response.Usage.InputTokens + response.Usage.OutputTokens;
      if (conversationTokens > CompactAtTokens && turn < questions.Length)
      {
          var summary = await client.Beta.Messages.Create(new MessageCreateParams
          {
              Model = Model.ClaudeOpus5_6,
              MaxTokens = 16000,
              System = SystemPrompt,
              Betas = [AnthropicBeta.Compact2026_09_04],
              Messages = history,
              Compaction = new BetaCompactionConfig(), // type defaults to "summarize"
          });
          if (summary.StopReason == BetaStopReason.Compaction)
          {
              history =
              [
                  new BetaAssistantMessageParam
                  {
                      Content = summary.Content.Select(block => new BetaContentBlockParam(block.Json)).ToList(),
                  },
              ];
              Console.WriteLine($"Compacted before turn {turn + 1}");
          }
      }
  }
  ```

  ```go Go
  package main

  import (
  	"context"
  	"fmt"
  	"log"

  	"github.com/anthropics/anthropic-sdk-go/v2"
  )

  func main() {
  	ctx := context.Background()
  	client := anthropic.NewClient()

  	// Set this near your real input budget. It is low here so a short conversation compacts.
  	const compactAtTokens = 2000
  	system := []anthropic.BetaTextBlockParam{{Text: "You help design a recipe app's data model. Keep answers short."}}

  	questions := []string{
  		"What are the main entities in the data model?",
  		"Which fields should Recipe have?",
  		"Which fields should Ingredient have?",
  		"Which fields should RecipeIngredient have?",
  		"Which fields should Step have?",
  		"Which indexes should these tables have?",
  		"Which fields should be required?",
  		"Which fields should have default values?",
  	}

  	var history []anthropic.BetaMessageParam
  	for index, question := range questions {
  		turn := index + 1
  		history = append(history, anthropic.NewBetaUserMessage(anthropic.NewBetaTextBlock(question)))
  		response, err := client.Beta.Messages.New(ctx, anthropic.BetaMessageNewParams{
  			Model:     anthropic.ModelClaudeOpus5_6,
  			MaxTokens: 8192,
  			System:    system,
  			Betas:     []anthropic.AnthropicBeta{anthropic.AnthropicBetaCompact2026_09_04},
  			Messages:  history,
  		})
  		if err != nil {
  			log.Fatal(err)
  		}
  		history = append(history, response.ToParam())

  		// The next request sends this reply too, so count it.
  		conversationTokens := response.Usage.InputTokens + response.Usage.OutputTokens
  		if conversationTokens > compactAtTokens && turn < len(questions) {
  			summary, err := client.Beta.Messages.New(ctx, anthropic.BetaMessageNewParams{
  				Model:     anthropic.ModelClaudeOpus5_6,
  				MaxTokens: 16000,
  				System:    system,
  				Betas:     []anthropic.AnthropicBeta{anthropic.AnthropicBetaCompact2026_09_04},
  				Messages:  history,
  				Compaction: anthropic.BetaCompactionConfigUnionParam{
  					OfSummarize: &anthropic.BetaSummarizeCompactionParam{},
  				},
  			})
  			if err != nil {
  				log.Fatal(err)
  			}
  			if summary.StopReason == anthropic.BetaStopReasonCompaction {
  				history = []anthropic.BetaMessageParam{summary.ToParam()}
  				fmt.Printf("Compacted before turn %d\n", turn+1)
  			}
  		}
  	}
  }
  ```

  ```java Java
  import com.anthropic.client.okhttp.AnthropicOkHttpClient;
  import com.anthropic.models.beta.AnthropicBeta;
  import com.anthropic.models.beta.messages.BetaCompactionConfig;
  import com.anthropic.models.beta.messages.BetaMessageParam;
  import com.anthropic.models.beta.messages.BetaStopReason;
  import com.anthropic.models.beta.messages.MessageCreateParams;
  import com.anthropic.models.messages.Model;

  // Set this near your real input budget. It is low here so a short conversation compacts.
  static final long COMPACT_AT_TOKENS = 2000;
  static final String SYSTEM = "You help design a recipe app's data model. Keep answers short.";

  void main() {
      var client = AnthropicOkHttpClient.fromEnv();

      var questions = List.of(
          "What are the main entities in the data model?",
          "Which fields should Recipe have?",
          "Which fields should Ingredient have?",
          "Which fields should RecipeIngredient have?",
          "Which fields should Step have?",
          "Which indexes should these tables have?",
          "Which fields should be required?",
          "Which fields should have default values?"
      );

      var history = new ArrayList<BetaMessageParam>();
      for (int turn = 1; turn <= questions.size(); turn++) {
          history.add(BetaMessageParam.ofUser(questions.get(turn - 1)));
          var params = MessageCreateParams.builder()
              .model(Model.CLAUDE_OPUS_5_6)
              .maxTokens(8192)
              .system(SYSTEM)
              .addBeta(AnthropicBeta.COMPACT_2026_09_04)
              .messages(history)
              .build();
          var response = client.beta().messages().create(params);
          history.add(response.toParam());

          // The next request sends this reply too, so count it.
          long conversationTokens = response.usage().inputTokens() + response.usage().outputTokens();
          if (conversationTokens > COMPACT_AT_TOKENS && turn < questions.size()) {
              var summaryParams = MessageCreateParams.builder()
                  .model(Model.CLAUDE_OPUS_5_6)
                  .maxTokens(16000)
                  .system(SYSTEM)
                  .addBeta(AnthropicBeta.COMPACT_2026_09_04)
                  .messages(history)
                  .compaction(BetaCompactionConfig.builder().build()) // type defaults to "summarize"
                  .build();
              var summary = client.beta().messages().create(summaryParams);
              if (summary.stopReason().map(BetaStopReason.COMPACTION::equals).orElse(false)) {
                  history.clear();
                  history.add(summary.toParam());
                  IO.println("Compacted before turn " + (turn + 1));
              }
          }
      }
  }
  ```

  ```php PHP
  use Anthropic\Beta\AnthropicBeta;
  use Anthropic\Beta\Messages\BetaCompactionConfig;
  use Anthropic\Beta\Messages\BetaMessageParam;
  use Anthropic\Beta\Messages\BetaMessageParam\Role;
  use Anthropic\Beta\Messages\BetaStopReason;
  use Anthropic\Client;
  use Anthropic\Messages\Model;

  $client = new Client();

  // Set this near your real input budget. It is low here so a short conversation compacts.
  const COMPACT_AT_TOKENS = 2000;
  const SYSTEM = "You help design a recipe app's data model. Keep answers short.";

  $questions = [
      'What are the main entities in the data model?',
      'Which fields should Recipe have?',
      'Which fields should Ingredient have?',
      'Which fields should RecipeIngredient have?',
      'Which fields should Step have?',
      'Which indexes should these tables have?',
      'Which fields should be required?',
      'Which fields should have default values?',
  ];

  $history = [];
  foreach ($questions as $index => $question) {
      $turn = $index + 1;
      $history[] = BetaMessageParam::with(role: Role::USER, content: $question);
      $response = $client->beta->messages->create(
          model: Model::CLAUDE_OPUS_5_6,
          maxTokens: 8192,
          system: SYSTEM,
          betas: [AnthropicBeta::COMPACT_2026_09_04],
          messages: $history,
      );
      $history[] = BetaMessageParam::with(role: Role::ASSISTANT, content: $response->content);

      // The next request sends this reply too, so count it.
      $conversationTokens = $response->usage->inputTokens + $response->usage->outputTokens;
      if ($conversationTokens > COMPACT_AT_TOKENS && $turn < count($questions)) {
          $summary = $client->beta->messages->create(
              model: Model::CLAUDE_OPUS_5_6,
              maxTokens: 16000,
              system: SYSTEM,
              betas: [AnthropicBeta::COMPACT_2026_09_04],
              messages: $history,
              compaction: new BetaCompactionConfig(), // type defaults to 'summarize'
          );
          if ($summary->stopReason === BetaStopReason::COMPACTION->value) {
              $history = [BetaMessageParam::with(role: Role::ASSISTANT, content: $summary->content)];
              printf("Compacted before turn %d\n", $turn + 1);
          }
      }
  }
  ```

  ```ruby Ruby
  require "anthropic"

  client = Anthropic::Client.new

  # Set this near your real input budget. It is low here so a short conversation compacts.
  COMPACT_AT_TOKENS = 2000
  SYSTEM = "You help design a recipe app's data model. Keep answers short."

  questions = [
    "What are the main entities in the data model?",
    "Which fields should Recipe have?",
    "Which fields should Ingredient have?",
    "Which fields should RecipeIngredient have?",
    "Which fields should Step have?",
    "Which indexes should these tables have?",
    "Which fields should be required?",
    "Which fields should have default values?"
  ]

  history = []
  questions.each.with_index(1) do |question, turn|
    history << { role: "user", content: question }
    response = client.beta.messages.create(
      model: Anthropic::Model::CLAUDE_OPUS_5_6,
      max_tokens: 8192,
      system_: SYSTEM,
      betas: [Anthropic::AnthropicBeta::COMPACT_2026_09_04],
      messages: history
    )
    history << { role: "assistant", content: response.content }

    # The next request sends this reply too, so count it.
    conversation_tokens = response.usage.input_tokens + response.usage.output_tokens
    if conversation_tokens > COMPACT_AT_TOKENS && turn < questions.length
      summary = client.beta.messages.create(
        model: Anthropic::Model::CLAUDE_OPUS_5_6,
        max_tokens: 16000,
        system_: SYSTEM,
        betas: [Anthropic::AnthropicBeta::COMPACT_2026_09_04],
        messages: history,
        compaction: { type: "summarize" }
      )
      if summary.stop_reason == :compaction
        history = [{ role: "assistant", content: summary.content }]
        puts "Compacted before turn #{turn + 1}"
      end
    end
  end
  ```

  ```rust Rust
  use anthropic::types::{
      beta::{
          AnthropicBeta,
          messages::{
              BetaCompactionConfig, BetaMessageParam, BetaStopReason, MessageCreateParams,
          },
      },
      messages::Model,
  };

  let client = anthropic::Client::from_env()?;

  // Set this near your real input budget. It is low here so a short conversation compacts.
  const COMPACT_AT_TOKENS: i64 = 2000;
  const SYSTEM: &str = "You help design a recipe app's data model. Keep answers short.";

  let questions = [
      "What are the main entities in the data model?",
      "Which fields should Recipe have?",
      "Which fields should Ingredient have?",
      "Which fields should RecipeIngredient have?",
      "Which fields should Step have?",
      "Which indexes should these tables have?",
      "Which fields should be required?",
      "Which fields should have default values?",
  ];

  let mut params = MessageCreateParams::new(Model::ClaudeOpus5_6, [], 8192)
      .system(SYSTEM)
      .add_beta(AnthropicBeta::Compact2026_09_04);
  for (turn, question) in (1..).zip(questions) {
      params = params.add_message(BetaMessageParam::user(question));
      let response = client.beta().messages().create(&params).await?;
      // The next request sends this reply too, so count it.
      let conversation_tokens = response.usage.input_tokens + response.usage.output_tokens;
      params = params.add_message(response);

      if conversation_tokens > COMPACT_AT_TOKENS && turn < questions.len() {
          let summary_params = params
              .clone()
              .max_tokens(16_000)
              .compaction(BetaCompactionConfig::summarize());
          let summary = client.beta().messages().create(summary_params).await?;
          if summary.stop_reason == Some(BetaStopReason::Compaction) {
              params.messages = vec![summary.into()];
              println!("Compacted before turn {}", turn + 1);
          }
      }
  }
  ```
</CodeGroup>

The loop checks `stop_reason` before it uses the block; [Handle a missing summary or an error](https://platform.claude.com/docs/en/build-with-claude/compaction-on-demand#when-no-summary-comes-back) explains why. It replaces the history instead of appending to it: the returned message takes the place of every message the request carried, under the rules in [Continue from the summary](https://platform.claude.com/docs/en/build-with-claude/compaction-on-demand#continue-from-the-summary). When no summary comes back, the loop keeps its history and asks again after the next turn.
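
The following minimal sketch isolates that replace-or-keep step, assuming responses are plain JSON dictionaries. The `apply_summary` helper is hypothetical, and the summary text and signature are placeholders.

```python
def apply_summary(history: list[dict], summary: dict) -> list[dict]:
    """Return the history to send next. Hypothetical helper, not part of an SDK."""
    # Check stop_reason first: content is empty when no summary was produced.
    if summary["stop_reason"] != "compaction":
        return history
    # Replace the history, and pass the content through untouched so the signature stays valid.
    return [{"role": "assistant", "content": summary["content"]}]


history = [
    {"role": "user", "content": "Which fields should Recipe have?"},
    {"role": "assistant", "content": "id, title, servings."},
]
# Placeholder block: real values come from the API response.
block = {"type": "compaction", "content": "placeholder summary", "signature": "placeholder"}

kept = apply_summary(history, {"stop_reason": "max_tokens", "content": []})
replaced = apply_summary(history, {"stop_reason": "compaction", "content": [block]})
print(len(kept), len(replaced))  # 2 1
```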

### Compact with the tool runner

The SDK [tool runner](https://platform.claude.com/docs/en/agents-and-tools/tool-use/tool-runner) can send the compaction request for you. When you decide to compact, call `compact_before_next_turn()` (ruby: `compact_before_next_turn`; typescript, java, php: `compactBeforeNextTurn()`; csharp, go: `CompactBeforeNextTurn()`) on the runner. Once the current turn and its tool calls complete, the runner sends the compaction request and replaces its history with the returned message. Create the runner with the `compact-2026-09-04` beta, because the runner doesn’t add it.

The runner builds the compaction request from its own parameters:

* **Context management:** It leaves out `context_management` (java, php: `contextManagement`; csharp, go: `ContextManagement`). It can’t compact while that field has a compaction edit, so use one kind of compaction on a runner.
* **Output controls:** It leaves out the [output controls that the API rejects](https://platform.claude.com/docs/en/build-with-claude/compaction-on-demand#check-the-request-before-you-send-it), then sends them again on later requests. If one of them causes a 400 error on the compaction request, upgrade to the [latest version of your SDK](https://platform.claude.com/docs/en/cli-sdks-libraries/overview#latest-versions).
* **Task budget:** It sends a [task budget](https://platform.claude.com/docs/en/build-with-claude/task-budgets) unchanged. Leave `output_config.task_budget.remaining` (java, php: `outputConfig.taskBudget.remaining`; csharp, go: `OutputConfig.TaskBudget.Remaining`) unset, or the compaction request [returns a 400 error](https://platform.claude.com/docs/en/build-with-claude/compaction-on-demand#how-it-fits-with-the-rest-of-the-api).
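
Those three rules can be sketched as a transformation of the request parameters. This is an illustration, not the runner’s source. The function name is hypothetical.

```python
import copy


def build_compaction_params(params: dict) -> dict:
    """Derive a compaction request from regular parameters. Hypothetical helper."""
    edits = params.get("context_management", {}).get("edits", [])
    if any(edit["type"] == "compact_20260112" for edit in edits):
        raise ValueError("use one kind of compaction on a runner")

    # Work on a copy so later requests still send the fields dropped here.
    request = copy.deepcopy(params)
    request.pop("context_management", None)
    request.pop("stop_sequences", None)
    request.get("output_config", {}).pop("format", None)
    if request.get("tool_choice", {}).get("type") in ("any", "tool"):
        request.pop("tool_choice")
    # output_config.task_budget is not touched, so it is sent unchanged.
    request["compaction"] = {"type": "summarize"}
    return request


params = {
    "messages": [{"role": "user", "content": "Which fields should Step have?"}],
    "context_management": {"edits": []},
    "stop_sequences": ["END"],  # A rejected output control.
}
request = build_compaction_params(params)
print(sorted(request))  # ['compaction', 'messages']
```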

### When to compact

You can send a compaction request after any completed turn, so your code determines when to compact.

To estimate how large the next request will be, add `input_tokens` and `output_tokens` from the last response’s `usage`, as the loop does. With [prompt caching](https://platform.claude.com/docs/en/build-with-claude/prompt-caching#tracking-cache-performance), `input_tokens` counts only the tokens after the last cache breakpoint, so add `cache_read_input_tokens` and `cache_creation_input_tokens` as well. You can also send the same messages to the [token counting](https://platform.claude.com/docs/en/build-with-claude/token-counting) endpoint.

Compact when that number passes a limit you choose. Keep the limit below the model’s [context window](https://platform.claude.com/docs/en/build-with-claude/context-windows), so the summarization prompt still has room.
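
This minimal sketch shows why the cache fields matter for the estimate. It assumes `usage` is a plain dictionary; the helper name and the token counts are made up for illustration.

```python
COMPACT_AT_TOKENS = 2000
USAGE_FIELDS = (
    "input_tokens",
    "output_tokens",
    "cache_read_input_tokens",
    "cache_creation_input_tokens",
)


def estimate_next_input(usage: dict) -> int:
    """Estimate the tokens the next request resends. Hypothetical helper."""
    # Treat a missing or null field as zero.
    return sum(usage.get(field) or 0 for field in USAGE_FIELDS)


# Made-up counts for a conversation that is mostly cached.
usage = {
    "input_tokens": 300,
    "output_tokens": 450,
    "cache_read_input_tokens": 1400,
    "cache_creation_input_tokens": 100,
}
without_cache = usage["input_tokens"] + usage["output_tokens"]
estimate = estimate_next_input(usage)
print(without_cache, estimate, estimate > COMPACT_AT_TOKENS)  # 750 2250 True
```

With these numbers, ignoring the cache fields gives 750 tokens and the loop wouldn’t compact. The estimate doesn’t include the next `user` message, so leave some margin for it.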

## Write your own summarization prompt

Without `instructions`, the API uses its own summarization prompt. A non-blank `instructions` string (up to 16,384 characters) replaces that prompt entirely. For example:

```json
{
  "compaction": {
    "type": "summarize",
    "instructions": "Summarize this recipe app design conversation. Preserve every entity and field name agreed so far, and the user's latest open request. Do not call tools; respond with the summary text only."
  }
}
```

The summarizer reads the whole conversation, earlier thinking included, with or without `instructions`. In your `instructions`, say what the summary must retain and tell the model not to call tools. The summarization call runs under the same safeguards as any other request.

On Claude Opus 5.6 and Claude Sonnet 5.6, the default prompt tells Claude to leave out values that your system prompt or system messages say not to reveal, to keep the rule that protects each value, and that the summary can include what the user shared. Because your `instructions` replace that prompt, repeat these points in your own. A summary can still include confidential values, so don’t show it to end users.
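
One way to apply this guidance is to assemble `instructions` in code and check the length limit before you send. The helper below is hypothetical, and its wording is an example, not the text of the default prompt.

```python
MAX_INSTRUCTIONS_CHARS = 16_384


def compaction_config(keep: list[str]) -> dict:
    """Build the compaction parameter. Hypothetical helper with example wording."""
    if not keep:
        # Without instructions, the API uses its own summarization prompt.
        return {"type": "summarize"}
    instructions = " ".join([
        "Summarize this conversation.",
        "Preserve: " + "; ".join(keep) + ".",
        "Leave out values that the system prompt or system messages say not to reveal,",
        "but keep the rule that protects each value.",
        "You may include what the user shared.",
        "Do not call tools; respond with the summary text only.",
    ])
    if len(instructions) > MAX_INSTRUCTIONS_CHARS:
        raise ValueError(f"instructions exceed {MAX_INSTRUCTIONS_CHARS} characters")
    return {"type": "summarize", "instructions": instructions}


config = compaction_config(["every entity and field name", "the user's latest open request"])
print(config["instructions"])
```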

## Handle a missing summary or an error

A summary is produced only when the summarization call ends normally, with text and no tool call. Otherwise, the response is still a 200, but its `content` is empty, so check `stop_reason` before you look for the block. In that case `stop_reason` is the one the summarization call ended with. The call is still billed and reported in `usage.iterations`, with zero usage when no call could be made. In every case you can continue without a summary and compact later.

| `stop_reason` | Cause | What to do |
| ----- | ----- | ----- |
| `"max_tokens"` | The summary was cut off. | Resend with a larger `max_tokens`. |
| `"model_context_window_exceeded"` | There was no room for the summarization prompt. | Resend with shorter `instructions` or fewer messages. |
| `"tool_use"` | The model called a tool instead of writing the summary. | Resend with `instructions` that tell the model not to call tools. |
| `"refusal"` | The request was declined. | Continue without a summary. |
| `"end_turn"` | The call returned no text. | Continue without a summary. |

The summarization call can be refused because it is subject to the same safeguards as your other requests. After a `"refusal"`, [`stop_details`](https://platform.claude.com/docs/en/build-with-claude/handling-stop-reasons#refusal) identifies the policy category behind it.

### Errors

A compaction request, or a request that carries a block, can also fail outright. Most 400 errors have a message that says what to remove or resend. Some also carry an `error.details.error_code` that starts with `compaction_`. Parameter errors, such as a field that can’t be combined with `compaction`, carry the message only.

| Error | Cause | What to do |
| ----- | ----- | ----- |
| 529 `overloaded_error`, `error.details.error_code` `compaction_unavailable` | A transient server problem while producing a block, or while reading one you sent back. | Retry the request. |
| 400 `compaction_block_misplaced` | Summarized messages remain in front of the block. | Remove them, so the block comes first in `messages`. |
| 400 `compaction_signature_invalid` or `compaction_content_mismatch` | The block’s `signature` or `content` was changed after the API returned it. | Send the block exactly as returned, including its `signature`. |
| 400 | The request carries more than one `compaction` block. | Send exactly one, the newest. |
| 400 | The last `assistant` turn ends in a tool call with no result yet. | Send that turn’s tool results, then compact. |
| 400 `compaction_nothing_to_summarize` | `messages` has no `user` or `assistant` content, for example an empty list. | Send at least one `user` or `assistant` message. |
| 400 with a message that a thinking block is `bound to a different conversation` | On a [model with preserved thinking](https://platform.claude.com/docs/en/build-with-claude/preserved-thinking/prefix-checks#outcomes), a thinking block in the compaction request failed the [prefix check](https://platform.claude.com/docs/en/build-with-claude/preserved-thinking/prefix-checks#prefix-check). | [Handle the error in code](https://platform.claude.com/docs/en/build-with-claude/preserved-thinking/fix-bound-to-a-different-conversation#handle-the-error-in-code), then compact. |
| 400 on the compaction request, with a message that says the `compaction` parameter `requires anthropic-beta: compact-2026-09-04` | The compaction request left out the beta header. | Add the beta header; see [Request a summary](https://platform.claude.com/docs/en/build-with-claude/compaction-on-demand#request-a-summary). |
| 400 on a later request that carries the block: a validation error that says `compaction` is not one of the expected content block types. The message doesn’t mention the header. | That request left out the beta header. | Add the beta header to every request that carries the block; see [Request a summary](https://platform.claude.com/docs/en/build-with-claude/compaction-on-demand#request-a-summary). |
| 400 validation error, such as `messages.0.content.0.compaction.citations: Extra inputs are not permitted` | A block was sent back with fields the API didn’t return, such as `citations: null`. | Send the block exactly as returned; see [Continue from the summary](https://platform.claude.com/docs/en/build-with-claude/compaction-on-demand#continue-from-the-summary). |

## Count compaction usage

The summarization call is billed and rate-limited like any other request, and `usage.iterations` reports it as the `compaction` entry. The top-level `input_tokens` and `output_tokens` are zero because no reply was generated. To count what a conversation consumed, sum across `usage.iterations`, not the top-level fields. Sending a block back on later requests adds no compaction cost.
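
A minimal sketch of that sum, in which each `iterations` entry has its own `input_tokens` and `output_tokens`. The helper name and the counts are made up.

```python
def total_usage(usages: list[dict]) -> dict:
    """Sum token usage across responses. Hypothetical helper."""
    totals = {"input_tokens": 0, "output_tokens": 0}
    for usage in usages:
        for entry in usage["iterations"]:
            for field in totals:
                totals[field] += entry[field]
    return totals


# Made-up counts: one regular turn, then one compaction request.
usages = [
    {
        "input_tokens": 1200,
        "output_tokens": 400,
        "iterations": [{"type": "message", "input_tokens": 1200, "output_tokens": 400}],
    },
    {
        "input_tokens": 0,
        "output_tokens": 0,
        "iterations": [{"type": "compaction", "input_tokens": 2100, "output_tokens": 500}],
    },
]
print(total_usage(usages))  # {'input_tokens': 3300, 'output_tokens': 900}
```

Summing only the top-level fields here would report 1,200 input tokens and miss the summarization call.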

You now have a working loop that compacts a conversation and handles a missing summary. Two pages change how it runs, and you can combine them: [Compaction that keeps recent turns](https://platform.claude.com/docs/en/build-with-claude/compaction-keep-recent-turns) keeps the last turns word for word, and [Compaction in the background](https://platform.claude.com/docs/en/build-with-claude/compaction-background) lets the conversation continue while the summary is written. If you send thinking blocks back and use either approach, also read [Compaction and preserved thinking](https://platform.claude.com/docs/en/build-with-claude/compaction-thinking-blocks).

## Limits and interactions with other features

* **Threshold compaction and context editing.** You can’t send `compaction` and `context_management` on the same request. Threshold compaction (`compact_20260112`) can’t run on a request that carries a signed block.
* **Message threads.** Compaction on demand is not available with message threads (see [Features that threads don’t support](https://platform.claude.com/docs/en/build-with-claude/message-threads#unsupported)). On the Claude API, Claude Platform on AWS, and Claude in Microsoft Foundry, a thread accepts one form of threshold compaction (see [Message threads](https://platform.claude.com/docs/en/build-with-claude/compaction-threshold#message-threads) on Compaction at a token threshold).
* **Prompt caching.** `cache_control` on the block places a breakpoint after the summary.
* **Mid-conversation system messages and tool changes.** `role: "system"` messages inside the summarized range are summarized too, so their text instructions stop applying once the block replaces them. A [per-message effort](https://platform.claude.com/docs/en/build-with-claude/effort-per-message) level they set isn’t carried over either: until a later message sets a level, turns run at the request’s top-level `output_config.effort`, or the model’s default if you don’t set one. If an instruction or effort level still matters, state it again in a `role: "system"` message. Send that message right after your next new `user` turn, and leave it in your history from then on. For [tool changes](https://platform.claude.com/docs/en/build-with-claude/mid-conversation-system-messages#mid-conversation-tool-changes), and for where that message goes when you keep turns after the block, see [Change the system prompt or tools](https://platform.claude.com/docs/en/build-with-claude/compaction-thinking-blocks#change-the-system-prompt-or-tools).
* **Task budgets.** Don’t send the `remaining` value of a [task budget](https://platform.claude.com/docs/en/build-with-claude/task-budgets) (`output_config.task_budget.remaining`) with `compaction` or on requests that carry the block. Doing so returns a 400 error.
* **Token counting.** The [token counting](https://platform.claude.com/docs/en/build-with-claude/token-counting) endpoint ignores the `compaction` parameter.
* **Async tools.** With [async tools](https://platform.claude.com/docs/en/agents-and-tools/tool-use/async-tools), a `tool_result` block can have `status: "running"`. A request that sets `compaction` returns a 400 error if its `messages` contain such a block. The error continues for as long as that `tool_result` block stays in `messages`, even after the tool has finished. A token counting request that sets `compaction` gets the same error, though that endpoint otherwise ignores the parameter.
* **Content the summary can’t carry.** Images, documents, `container_upload` blocks, and fetched URLs inside the summarized messages are gone once the block replaces them. Restate or re-upload anything a later turn still needs.
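
Several of these limits can be checked locally before you send a request. The `preflight` function below is a hypothetical sketch that works on plain request dictionaries. It covers only four of the rules above, so it doesn’t replace the API’s own validation.

```python
def preflight(params: dict) -> list[str]:
    """List known conflicts in a request. Hypothetical helper, not exhaustive."""
    blocks = [
        block
        for message in params["messages"]
        if isinstance(message["content"], list)
        for block in message["content"]
    ]
    compacting = "compaction" in params
    carries_block = any(
        block.get("type") == "compaction" and block.get("signature") for block in blocks
    )
    edits = params.get("context_management", {}).get("edits", [])
    budget = params.get("output_config", {}).get("task_budget", {})

    problems = []
    if compacting and "context_management" in params:
        problems.append("compaction with context_management")
    if carries_block and any(edit["type"] == "compact_20260112" for edit in edits):
        problems.append("threshold compaction with a signed block")
    if (compacting or carries_block) and "remaining" in budget:
        problems.append("task_budget.remaining is set")
    if compacting and any(
        block.get("type") == "tool_result" and block.get("status") == "running"
        for block in blocks
    ):
        problems.append("running tool_result in messages")
    return problems


params = {
    "messages": [{"role": "user", "content": "Which fields should Step have?"}],
    "compaction": {"type": "summarize"},
    "output_config": {"task_budget": {"remaining": 5000}},  # Made-up value.
}
print(preflight(params))  # ['task_budget.remaining is set']
```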

## Availability

On-demand compaction is in beta. The supported models depend on the platform.

### API support

#### Claude API

| API | Status | Models |
| ----- | ----- | ----- |
| [Messages API](https://platform.claude.com/docs/en/build-with-claude/working-with-messages) | Beta | [Claude Fable 5.2](https://platform.claude.com/docs/en/models/fable-5-2/overview), [Claude Mythos 5.2](https://platform.claude.com/docs/en/models/mythos-5-2/overview), [Claude Fable 5.1](https://platform.claude.com/docs/en/models/fable-5-1/overview), [Claude Mythos 5.1](https://platform.claude.com/docs/en/models/mythos-5-1/overview), [Claude Fable 5](https://platform.claude.com/docs/en/models/fable-5/overview), [Claude Mythos 5](https://platform.claude.com/docs/en/models/mythos-5/overview), Claude Mythos Preview, [Claude Opus 5.6](https://platform.claude.com/docs/en/models/opus-5-6/overview), [Claude Opus 5.5](https://platform.claude.com/docs/en/models/opus-5-5/overview), [Claude Opus 5](https://platform.claude.com/docs/en/models/opus-5/overview), [Claude Opus 4.8](https://platform.claude.com/docs/en/models/opus-4-8/overview), [Claude Opus 4.7](https://platform.claude.com/docs/en/models/opus-4-7/overview), [Claude Opus 4.6](https://platform.claude.com/docs/en/models/opus-4-6/overview), [Claude Sonnet 5.6](https://platform.claude.com/docs/en/models/sonnet-5-6/overview), [Claude Sonnet 5.5](https://platform.claude.com/docs/en/models/sonnet-5-5/overview), [Claude Sonnet 5](https://platform.claude.com/docs/en/models/sonnet-5/overview), [Claude Sonnet 4.6](https://platform.claude.com/docs/en/models/sonnet-4-6/overview), [Claude Haiku 5.5](https://platform.claude.com/docs/en/models/haiku-5-5/overview) |

#### [Amazon Bedrock](https://platform.claude.com/docs/en/build-with-claude/claude-in-amazon-bedrock)

| API | Status | Models |
| ----- | ----- | ----- |
| [Messages API](https://platform.claude.com/docs/en/build-with-claude/working-with-messages) | Beta | Claude Fable 5.1, Claude Mythos 5.1, Claude Fable 5, Claude Mythos 5, Claude Opus 5.5, Claude Opus 5, Claude Opus 4.8, Claude Opus 4.7, Claude Sonnet 5.5, Claude Sonnet 5, Claude Haiku 5.5 |

#### [Amazon Bedrock (bedrock-runtime)](https://platform.claude.com/docs/en/build-with-claude/claude-on-amazon-bedrock-legacy)

| API | Status | Models |
| ----- | ----- | ----- |
| [Messages API](https://platform.claude.com/docs/en/build-with-claude/working-with-messages) | Beta<sup>1</sup> | Claude Fable 5.2, Claude Mythos 5.2, Claude Fable 5.1, Claude Mythos 5.1, Claude Fable 5, Claude Opus 5.6, Claude Opus 5.5, Claude Opus 5, Claude Opus 4.8, Claude Opus 4.7, Claude Opus 4.6, Claude Sonnet 5.6, Claude Sonnet 5.5, Claude Sonnet 5, Claude Sonnet 4.6, Claude Haiku 5.5 |

1. Available through the InvokeModel API. Send the beta in the request body, as the `bedrock-runtime` page’s [Send a beta through InvokeModel](https://platform.claude.com/docs/en/build-with-claude/claude-on-amazon-bedrock-legacy#send-a-beta-through-invoke-model) section shows.

#### [Claude Platform on AWS](https://platform.claude.com/docs/en/build-with-claude/claude-platform-on-aws)

| API | Status | Models |
| ----- | ----- | ----- |
| [Messages API](https://platform.claude.com/docs/en/build-with-claude/working-with-messages) | Beta | Claude Fable 5.2, Claude Fable 5.1, Claude Fable 5, Claude Opus 5.6, Claude Opus 5.5, Claude Opus 5, Claude Opus 4.8, Claude Opus 4.7, Claude Opus 4.6, Claude Sonnet 5.6, Claude Sonnet 5.5, Claude Sonnet 5, Claude Sonnet 4.6, Claude Haiku 5.5 |

#### [Claude Models on Google Cloud (Anthropic managed)](https://platform.claude.com/docs/en/build-with-claude/claude-models-on-google-cloud/anthropic-managed), [Claude Models on Google Cloud (Google managed)](https://platform.claude.com/docs/en/build-with-claude/claude-models-on-google-cloud/google-managed), [Microsoft Foundry (hosted on Anthropic)](https://platform.claude.com/docs/en/build-with-claude/claude-in-microsoft-foundry)

| API | Status | Models |
| ----- | ----- | ----- |
| [Messages API](https://platform.claude.com/docs/en/build-with-claude/working-with-messages) | Beta | Claude Fable 5.2, Claude Mythos 5.2, Claude Fable 5.1, Claude Mythos 5.1, Claude Fable 5, Claude Mythos 5, Claude Opus 5.6, Claude Opus 5.5, Claude Opus 5, Claude Opus 4.8, Claude Opus 4.7, Claude Opus 4.6, Claude Sonnet 5.6, Claude Sonnet 5.5, Claude Sonnet 5, Claude Sonnet 4.6, Claude Haiku 5.5 |

#### [Microsoft Foundry (hosted on Azure)](https://platform.claude.com/docs/en/build-with-claude/claude-in-microsoft-foundry)

| API | Status | Models |
| ----- | ----- | ----- |
| [Messages API](https://platform.claude.com/docs/en/build-with-claude/working-with-messages) | Beta | Claude Opus 5.5, Claude Opus 5, Claude Opus 4.8, Claude Sonnet 5.6, Claude Sonnet 5.5, Claude Sonnet 5, Claude Haiku 5.5 |

### Required beta headers

[Beta headers overview](https://platform.claude.com/docs/en/api/beta-headers)

Beta headers let you use experimental features and new model capabilities before they become part of the standard API. Send this one on the compaction request and on every later request that carries the block:

* `compact-2026-09-04`
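
If you call the Claude API without an SDK, the value goes in the `anthropic-beta` header. This minimal sketch builds such a request with the standard library and doesn’t send it. The helper name is hypothetical, and it assumes your key is in the `ANTHROPIC_API_KEY` environment variable.

```python
import json
import os
import urllib.request


def build_request(body: dict) -> urllib.request.Request:
    """Build a Messages API request with the beta header. Hypothetical helper."""
    return urllib.request.Request(
        "https://api.anthropic.com/v1/messages",
        data=json.dumps(body).encode("utf-8"),
        headers={
            "content-type": "application/json",
            # Assumption: the key is stored in this environment variable.
            "x-api-key": os.environ.get("ANTHROPIC_API_KEY", ""),
            "anthropic-version": "2026-10-21",
            "anthropic-beta": "compact-2026-09-04",
        },
        method="POST",
    )


request = build_request({
    "model": "claude-opus-5-6",
    "max_tokens": 16000,
    "messages": [{"role": "user", "content": "Which fields should Recipe have?"}],
    "compaction": {"type": "summarize"},
})
# urllib stores header names capitalized. To send: urllib.request.urlopen(request)
print(request.get_header("Anthropic-beta"))  # compact-2026-09-04
```

Building all of your requests through one function like this keeps the header from being dropped on a later turn.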