---
title: Compaction overview
url: https://platform.claude.com/docs/en/build-with-claude/compaction
description: Learn what compaction does, how compaction on demand and compaction at a token threshold differ, and which page covers your task.
---

Compaction replaces the older turns of a conversation with a summary that Claude writes on the server, so you need no summarization code of your own. It keeps a long conversation or agent task inside the context window. It also keeps the active context small, which matters because response quality degrades as a conversation grows.
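
The following minimal sketch shows the effect on a conversation history. It makes no API call. The names `word_count` and `replace_older_turns` are hypothetical, plain strings stand in for messages, word count stands in for tokens, and the summary is hard-coded where Claude would write it on the server.

```python
def word_count(messages: list[str]) -> int:
    """Hypothetical helper. Assumption: words approximate tokens."""
    return sum(len(message.split()) for message in messages)


def replace_older_turns(messages: list[str], summary: str, older: int) -> list[str]:
    """Hypothetical helper: put the summary in place of the first `older` messages."""
    return [summary, *messages[older:]]


# Assumption: plain strings stand in for real message objects.
history = [
    "user: Rename the config file to settings.toml",
    "assistant: Done. I renamed it and updated both imports.",
    "user: Now run the tests",
]

# Assumption: a hard-coded stand-in for the summary Claude writes on the server.
summary = "summary: config renamed to settings.toml"

compacted = replace_older_turns(history, summary, older=2)
print(word_count(history), word_count(compacted))  # 21 10
```

The later turn still has the fact it depends on (the new file name), but the context is smaller.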

To skip this overview and add compaction to your application, start with [Compaction on demand](https://platform.claude.com/docs/en/build-with-claude/compaction-on-demand). Both it and [Compaction at a token threshold](https://platform.claude.com/docs/en/build-with-claude/compaction-threshold) are in beta, and compaction on demand covers more of the common use cases. To clear old tool results or old thinking blocks by rule instead of summarizing them, see [Context editing](https://platform.claude.com/docs/en/build-with-claude/context-editing).

## Choose how to compact

Use on-demand compaction wherever it is available.

| Aspect | [Compaction on demand](https://platform.claude.com/docs/en/build-with-claude/compaction-on-demand) | [Compaction at a token threshold](https://platform.claude.com/docs/en/build-with-claude/compaction-threshold) | [Your own summarizer](https://platform.claude.com/docs/en/build-with-claude/compaction-thinking-blocks#own-summary) |
| ----- | ----- | ----- | ----- |
| **Who decides when** | You, by sending a request | The API, when input tokens reach the trigger you set | You |
| **Code you write** | A [compaction loop](https://platform.claude.com/docs/en/build-with-claude/compaction-on-demand#compact-in-a-loop) that requests the summary and swaps it in | One parameter on your ordinary requests | The summarization call, its prompt, and the history rewrite |
| **What you send back afterward** | The returned block first in `messages`, in place of the messages it summarizes | The response, appended as usual. The API drops what came before the block | Your summary, as a message of your own |
| **Recent turns stay word for word** | Yes: [Compaction that keeps recent turns](https://platform.claude.com/docs/en/build-with-claude/compaction-keep-recent-turns) | Yes, by [pausing after compaction](https://platform.claude.com/docs/en/build-with-claude/compaction-threshold#pausing-after-compaction) and reinserting them | Yes |
| **Runs in the background** | Yes: [Compaction in the background](https://platform.claude.com/docs/en/build-with-claude/compaction-background) | No: it runs inside the request that reaches the threshold | Yes, in your own code |
| **Kept turns keep their thinking**, on models with [preserved thinking](https://platform.claude.com/docs/en/build-with-claude/preserved-thinking) | Yes, under the conditions in [Compaction and preserved thinking](https://platform.claude.com/docs/en/build-with-claude/compaction-thinking-blocks) | No: strip the thinking from the turns you reinsert, or let the API drop it with `prefix_mismatch_behavior: "drop_block"` (see the [threshold compaction examples](https://platform.claude.com/docs/en/build-with-claude/compaction-threshold#examples)) | No: that thinking [fails the prefix check](https://platform.claude.com/docs/en/build-with-claude/compaction-thinking-blocks#own-summary) |
| **Beta header, parameter, and platforms** | `compact-2026-09-04` and the top-level `compaction` parameter. Platforms: see the [on-demand API support section](https://platform.claude.com/docs/en/build-with-claude/compaction-on-demand#availability-feature-support) | See the [threshold API support section](https://platform.claude.com/docs/en/build-with-claude/compaction-threshold#availability-feature-support) and [Basic usage](https://platform.claude.com/docs/en/build-with-claude/compaction-threshold#basic-usage) | None. It runs in your code |
| **Choose it when** | Your application needs to control when compaction occurs, can’t pause while a summary is written, or must keep recent turns and their thinking | You want the API to manage context inside ordinary requests | You already run your own summarizer and it replaces the whole history with the summary |
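
One way to read the table is as a decision rule. This sketch encodes the **Choose it when** row and the advice to prefer on-demand compaction. The `Needs` class, its fields, and `choose` are hypothetical, and the order of the checks is an assumption for cases where more than one column applies.

```python
from dataclasses import dataclass


@dataclass(frozen=True)
class Needs:
    """Hypothetical description of what your application requires."""

    on_demand_available: bool = True
    control_timing: bool = False
    cannot_pause: bool = False
    keep_recent_thinking: bool = False
    api_manages_context: bool = False
    has_full_history_summarizer: bool = False


def choose(needs: Needs) -> str:
    """Hypothetical helper. Assumption: the checks apply in this order."""
    needs_control = needs.control_timing or needs.cannot_pause

    # On-demand compaction meets the timing, background, and thinking needs.
    if needs.on_demand_available and (needs_control or needs.keep_recent_thinking):
        return "on demand"

    # needs_control reaches this check only when on-demand is unavailable, and
    # threshold compaction neither lets you pick the moment nor runs in the background.
    if needs.has_full_history_summarizer or needs_control:
        return "own summarizer"

    if needs.api_manages_context or not needs.on_demand_available:
        return "threshold"

    # Default: prefer on-demand compaction wherever it is available.
    return "on demand"


print(choose(Needs(cannot_pause=True)))  # on demand
print(choose(Needs(api_manages_context=True)))  # threshold
```

If on-demand compaction is unavailable, neither of the other options keeps the thinking in kept turns, so `keep_recent_thinking` doesn’t change the result in that case.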

## On-demand compaction options

[Compaction on demand](https://platform.claude.com/docs/en/build-with-claude/compaction-on-demand) shows a loop that summarizes the whole conversation while your application waits. The first two pages in the following list change how that loop runs, and you can combine them. The third applies if you send thinking blocks back and use either of those options. The last two items are sections of Compaction on demand.

* [Compaction that keeps recent turns](https://platform.claude.com/docs/en/build-with-claude/compaction-keep-recent-turns): when the last few turns must reach Claude word for word. The summary covers only the older turns.
* [Compaction in the background](https://platform.claude.com/docs/en/build-with-claude/compaction-background): when the conversation can’t pause for the summary. The request runs while work continues, and you swap the block in when it arrives.
* [Compaction and preserved thinking](https://platform.claude.com/docs/en/build-with-claude/compaction-thinking-blocks): when you send thinking blocks back on a model with preserved thinking and you keep recent turns or compact in the background. Otherwise, skip it.
* [Write your own summarization prompt](https://platform.claude.com/docs/en/build-with-claude/compaction-on-demand#write-your-own-summarization-prompt): when the default summary drops something a later turn needs. Your prompt replaces the default one.
* [Compact again](https://platform.claude.com/docs/en/build-with-claude/compaction-on-demand#compact-again): when a conversation that already starts with a compaction block grows long again.
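
The following sketch shows how keeping recent turns, compacting in the background, and compacting again might fit together on the client. It covers only the history bookkeeping. `request_summary`, `start_compaction`, and `keep_recent` are hypothetical, strings stand in for messages and for the returned block, and it assumes that the history only grows at the end while the request runs and that a second compaction covers the earlier block.

```python
import asyncio


async def request_summary(older: list[str]) -> str:
    """Hypothetical stand-in for the on-demand compaction request."""
    await asyncio.sleep(0.01)  # Simulates waiting for the summary.
    return f"block({', '.join(older)})"


def start_compaction(
    messages: list[str], keep_recent: int
) -> tuple[int, "asyncio.Task[str]"]:
    """Hypothetical helper: summarize all but the last `keep_recent` messages."""
    cut = len(messages) - keep_recent
    if cut <= 0:
        raise ValueError("nothing old enough to summarize")
    # The slice is a copy, so later appends don't change what gets summarized.
    return cut, asyncio.create_task(request_summary(messages[:cut]))


async def main() -> tuple[list[str], list[str]]:
    messages = ["t1", "t2", "t3", "t4", "t5"]

    cut, task = start_compaction(messages, keep_recent=2)
    messages.append("t6")  # Work continues while the request runs.
    block = await task
    # Assumption: the history only grew at the end, so `cut` is still valid.
    messages[:cut] = [block]  # The block goes first, in place of what it summarizes.
    first = list(messages)

    # Compact again. Assumption: the earlier block is part of the older span.
    messages.append("t7")
    cut, task = start_compaction(messages, keep_recent=2)
    block = await task
    messages[:cut] = [block]
    return first, messages


first, second = asyncio.run(main())
print(first)  # ['block(t1, t2, t3)', 't4', 't5', 't6']
print(second)  # ['block(block(t1, t2, t3), t4, t5)', 't6', 't7']
```

Recording `cut` when the request starts is what lets turns that arrive in the meantime survive the swap. The sketch leaves out thinking blocks and the case where no summary comes back.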

Find these topics on other pages:

* Requesting a summary: see [Request a summary](https://platform.claude.com/docs/en/build-with-claude/compaction-on-demand#request-a-summary) on Compaction on demand.
* Continuing from the summary: see [Continue from the summary](https://platform.claude.com/docs/en/build-with-claude/compaction-on-demand#continue-from-the-summary) on Compaction on demand. The conditions that keep thinking valid in the turns you keep are on [Compaction and preserved thinking](https://platform.claude.com/docs/en/build-with-claude/compaction-thinking-blocks).
* When no summary comes back: see [Handle a missing summary or an error](https://platform.claude.com/docs/en/build-with-claude/compaction-on-demand#when-no-summary-comes-back) on Compaction on demand.
* How it fits with the rest of the API: see [Limits and interactions with other features](https://platform.claude.com/docs/en/build-with-claude/compaction-on-demand#how-it-fits-with-the-rest-of-the-api) on Compaction on demand.
* Understanding usage: see [Count compaction usage](https://platform.claude.com/docs/en/build-with-claude/compaction-on-demand#understanding-usage) for on-demand compaction, or [Understanding usage](https://platform.claude.com/docs/en/build-with-claude/compaction-threshold#understanding-usage) for threshold compaction.
* Message threads: see [Message threads](https://platform.claude.com/docs/en/build-with-claude/compaction-threshold#message-threads) on Compaction at a token threshold. Compaction on demand is not available with threads.
* Compatibility: see [API support for on-demand compaction](https://platform.claude.com/docs/en/build-with-claude/compaction-on-demand#availability-feature-support) or [API support for threshold compaction](https://platform.claude.com/docs/en/build-with-claude/compaction-threshold#availability-feature-support). Each kind of compaction has its own beta header, so each page has its own section.

Threshold compaction has its own page: [Compaction at a token threshold](https://platform.claude.com/docs/en/build-with-claude/compaction-threshold).
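
As a rough model of how threshold compaction differs, this sketch simulates both sides: the client appends each response as usual, and the server drops what came before the block. It makes no API call. `simulated_api`, `effective_context`, and the `block(...)` marker are hypothetical, strings stand in for messages, and word count stands in for input tokens.

```python
def effective_context(history: list[str]) -> list[str]:
    """Hypothetical model of the server dropping what came before the latest block."""
    for index in range(len(history) - 1, -1, -1):
        if history[index].startswith("block("):  # Assumption: a made-up block marker.
            return history[index:]
    return list(history)


def simulated_api(history: list[str], trigger: int) -> list[str]:
    """Hypothetical server: compacts inside the request that reaches the trigger."""
    context = effective_context(history)
    # Assumption: words approximate input tokens.
    size = sum(len(message.split()) for message in context)
    if size >= trigger:
        return [f"block({len(context)} messages)", "reply"]
    return ["reply"]


history: list[str] = []
for user_turn in ["fix the bug", "add a test"]:
    history.append(user_turn)
    # The client never rewrites its history. It appends the response as usual.
    history.extend(simulated_api(history, trigger=6))

print(len(history))  # 5
print(effective_context(history))  # ['block(3 messages)', 'reply']
```

The client’s history keeps growing, while the context that the simulated server uses starts at the latest block.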