---
title: Compaction that keeps recent turns
url: https://platform.claude.com/docs/en/build-with-claude/compaction-keep-recent-turns
description: Summarize the older turns of a conversation with on-demand compaction and send the most recent turns after the summary, word for word.
featureMetadata:
  status: beta
  betaHeader: compact-2026-09-04
  supportedModels:
    - claude-fable-5-2
    - claude-mythos-5-2
    - claude-fable-5-1
    - claude-mythos-5-1
    - claude-fable-5
    - claude-mythos-5
    - claude-mythos-preview
    - claude-opus-5-6
    - claude-opus-5-5
    - claude-opus-5
    - claude-sonnet-5-6
    - claude-sonnet-5-5
    - claude-sonnet-5
    - claude-haiku-5-5
    - claude-opus-4-8
    - claude-opus-4-7
    - claude-opus-4-6
    - claude-sonnet-4-6
  supportedPlatforms:
    Claude API: beta
    Amazon Bedrock: beta
    Amazon Bedrock (bedrock-runtime):
      availability: beta
      note: Available through the InvokeModel API. Send the beta in the request body, as the `bedrock-runtime` page's [Send a beta through InvokeModel](https://platform.claude.com/docs/en/build-with-claude/claude-on-amazon-bedrock-legacy#send-a-beta-through-invoke-model) section shows.
    Claude Platform on AWS: beta
    Claude Models on Google Cloud (Google managed): beta
    Microsoft Foundry: beta
---

Keep-tail compaction keeps the last few turns of a conversation word for word and sends them after the summary. It changes two things in the [compaction loop](https://platform.claude.com/docs/en/build-with-claude/compaction-on-demand#compact-in-a-loop): which messages go into the compaction request, and what you send after the block that the request returns. Everything in [Continue from the summary](https://platform.claude.com/docs/en/build-with-claude/compaction-on-demand#continue-from-the-summary) applies unchanged.

## Choose which turns to keep

No parameter sets which turns are kept. You pick a cut point in your history: the messages before the cut go into the compaction request, and the messages from the cut onward are kept.

Kept turns go back to Claude at full length, so the more you keep, the less room the compaction frees.
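One way to manage that trade-off is to cap the kept turns by size instead of by count. The following is a minimal sketch, assuming you track a token count for each turn. The `turns_to_keep` helper, the `tail_budget` parameter, and the token counts are hypothetical and are not part of the API.

```python
def turns_to_keep(turn_tokens: list[int], tail_budget: int) -> int:
    """Hypothetical helper: count the recent turns that fit in tail_budget."""
    kept = 0
    used = 0
    # Walk from newest to oldest. Skip the first turn so something is left to compact.
    for tokens in reversed(turn_tokens[1:]):
        if used + tokens > tail_budget:
            break
        used += tokens
        kept += 1
    return kept


# Illustrative token counts, oldest turn first.
turn_tokens = [900, 1200, 400, 700, 300]
keep = turns_to_keep(turn_tokens, tail_budget=1500)
summarized = sum(turn_tokens[: len(turn_tokens) - keep])
print(keep, summarized)  # 3 2100
```

With these numbers, three turns (1,400 tokens) stay word for word and 2,100 tokens go into the compaction request. A larger budget keeps more detail and frees less room.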

Put the cut where no tool call is left open, so that each tool call and its result fall on the same side. If the messages you send end in an `assistant` turn whose tool call has no result yet, the API rejects the compaction request.

## Compact the older turns and send the rest after the block

To keep recent turns word for word, leave them out of the compaction request. The API summarizes every message it receives, so send only the older turns. Then put the returned block in front of the turns you kept.

Send the kept turns exactly as they are in your history, thinking blocks included. The compaction request and the request that follows it both carry the beta header, as in [Request a summary](https://platform.claude.com/docs/en/build-with-claude/compaction-on-demand#request-a-summary).

In the following example, the history holds two turns, and the cut keeps the second. The compaction request carries the first turn:

```json
{
  "model": "claude-opus-5-6",
  "max_tokens": 16000,
  "messages": [
    {
      "role": "user",
      "content": "I am building a recipe app. Help me name the main entities in the data model."
    },
    {
      "role": "assistant",
      "content": "Start with Recipe, Ingredient, and Step. Add a RecipeIngredient entry that holds the quantity and unit for each ingredient in a recipe."
    }
  ],
  "compaction": { "type": "summarize" }
}
```

The next request sends the returned block first, then the kept turn exactly as it was, then the new `user` message. [Continue from the summary](https://platform.claude.com/docs/en/build-with-claude/compaction-on-demand#continue-from-the-summary) shows a request that starts with a block.
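That ordering can be sketched as follows. The `build_next_messages` helper and the text of the kept turn are hypothetical, and `summary_content` is a stand-in for the `content` of the compaction response, not the real shape of the block.

```python
def build_next_messages(
    summary_content: list, kept: list[dict], question: str
) -> list[dict]:
    """Hypothetical helper: block first, then the kept turns, then the new message."""
    return [
        {"role": "assistant", "content": summary_content},
        *kept,  # Passed through unchanged.
        {"role": "user", "content": question},
    ]


# Stand-in only: in real code, use the compaction response's content as returned.
summary_content = ["<block returned by the compaction request>"]

# Illustrative text for the second turn, which the cut kept.
kept = [
    {"role": "user", "content": "Which fields should Recipe have?"},
    {"role": "assistant", "content": "Start with id, title, and servings."},
]

messages = build_next_messages(
    summary_content, kept, "Which fields should Ingredient have?"
)
print([message["role"] for message in messages])
# ['assistant', 'user', 'assistant', 'user']
```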

The following program is the loop from [Compact in a loop](https://platform.claude.com/docs/en/build-with-claude/compaction-on-demand#compact-in-a-loop), changed to keep the last two turns. The list after the program describes where it differs from the loop.

<CodeGroup exclude="shell:cURL, shell:CLI">
  <CodeGroupItem language="cURL">
    This workflow needs more logic than a single shell command. Use the Anthropic SDK to run it.
  </CodeGroupItem>

  <CodeGroupItem language="CLI">
    This workflow needs more logic than a single shell command. Use the Anthropic SDK to run it.
  </CodeGroupItem>

  ```python Python
  import anthropic
  from anthropic.types.beta import BetaMessageParam

  client = anthropic.Anthropic()

  # Set this near your real input budget. It is low here so a short conversation compacts.
  COMPACT_AT_TOKENS = 2000
  SYSTEM = "You help design a recipe app's data model. Keep answers short."
  KEEP_TURNS = 2

  QUESTIONS = [
      "What are the main entities in the data model?",
      "Which fields should Recipe have?",
      "Which fields should Ingredient have?",
      "Which fields should RecipeIngredient have?",
      "Which fields should Step have?",
      "Which indexes should these tables have?",
      "Which fields should be required?",
      "Which fields should have default values?",
  ]

  history: list[BetaMessageParam] = []
  for turn, question in enumerate(QUESTIONS, start=1):
      history.append({"role": "user", "content": question})
      response = client.beta.messages.create(
          model="claude-opus-5-6",
          max_tokens=8192,
          system=SYSTEM,
          betas=["compact-2026-09-04"],
          messages=history,
      )
      history.append({"role": "assistant", "content": response.content})

      # The next request sends this reply too, so count it.
      conversation_tokens = response.usage.input_tokens + response.usage.output_tokens
      if conversation_tokens > COMPACT_AT_TOKENS and KEEP_TURNS < turn < len(QUESTIONS):
          # A turn is one user message and one assistant reply,
          # so the kept turns start with a user message.
          split = -2 * KEEP_TURNS
          older, recent = history[:split], history[split:]
          summary = client.beta.messages.create(
              model="claude-opus-5-6",
              max_tokens=16000,
              system=SYSTEM,
              betas=["compact-2026-09-04"],
              messages=older,
              compaction={"type": "summarize"},
          )
          if summary.stop_reason == "compaction":
              history = [{"role": "assistant", "content": summary.content}, *recent]
              print(f"Kept {len(recent) // 2} turns after the block")
  ```

  ```typescript TypeScript
  import Anthropic from "@anthropic-ai/sdk";

  const client = new Anthropic();

  // Set this near your real input budget. It is low here so a short conversation compacts.
  const compactAtTokens = 2000;
  const systemPrompt = "You help design a recipe app's data model. Keep answers short.";
  const keepTurns = 2;

  const questions = [
    "What are the main entities in the data model?",
    "Which fields should Recipe have?",
    "Which fields should Ingredient have?",
    "Which fields should RecipeIngredient have?",
    "Which fields should Step have?",
    "Which indexes should these tables have?",
    "Which fields should be required?",
    "Which fields should have default values?"
  ];

  let history: Anthropic.Beta.Messages.BetaMessageParam[] = [];
  for (const [index, question] of questions.entries()) {
    const turn = index + 1;
    history.push({ role: "user", content: question });
    const response = await client.beta.messages.create({
      model: "claude-opus-5-6",
      max_tokens: 8192,
      system: systemPrompt,
      betas: ["compact-2026-09-04"],
      messages: history
    });
    history.push({ role: "assistant", content: response.content });

    // The next request sends this reply too, so count it.
    const conversationTokens = response.usage.input_tokens + response.usage.output_tokens;
    if (conversationTokens > compactAtTokens && turn > keepTurns && turn < questions.length) {
      // A turn is one user message and one assistant reply, so the kept turns start with a user message.
      const older = history.slice(0, -2 * keepTurns);
      const recent = history.slice(-2 * keepTurns);
      const summary = await client.beta.messages.create({
        model: "claude-opus-5-6",
        max_tokens: 16000,
        system: systemPrompt,
        betas: ["compact-2026-09-04"],
        messages: older,
        compaction: { type: "summarize" }
      });
      if (summary.stop_reason === "compaction") {
        history = [{ role: "assistant", content: summary.content }, ...recent];
        console.log(`Kept ${recent.length / 2} turns after the block`);
      }
    }
  }
  ```

  ```csharp C#
  using Anthropic;
  using Anthropic.Models.Beta;
  using Anthropic.Models.Beta.Messages;
  using Model = Anthropic.Models.Messages.Model;

  AnthropicClient client = new();

  // Set this near your real input budget. It is low here so a short conversation compacts.
  const int CompactAtTokens = 2000;
  const string SystemPrompt = "You help design a recipe app's data model. Keep answers short.";
  const int KeepTurns = 2;

  string[] questions =
  [
      "What are the main entities in the data model?",
      "Which fields should Recipe have?",
      "Which fields should Ingredient have?",
      "Which fields should RecipeIngredient have?",
      "Which fields should Step have?",
      "Which indexes should these tables have?",
      "Which fields should be required?",
      "Which fields should have default values?",
  ];

  List<BetaMessageParam> history = [];
  foreach (var (index, question) in questions.Index())
  {
      var turn = index + 1;
      history.Add(new BetaUserMessageParam { Content = question });
      var response = await client.Beta.Messages.Create(new MessageCreateParams
      {
          Model = Model.ClaudeOpus5_6,
          MaxTokens = 8192,
          System = SystemPrompt,
          Betas = [AnthropicBeta.Compact2026_09_04],
          Messages = history,
      });
      history.Add(new BetaAssistantMessageParam
      {
          Content = response.Content.Select(block => new BetaContentBlockParam(block.Json)).ToList(),
      });

      // The next request sends this reply too, so count it.
      var conversationTokens = response.Usage.InputTokens + response.Usage.OutputTokens;
      if (conversationTokens > CompactAtTokens && turn > KeepTurns && turn < questions.Length)
      {
          // A turn is one user message and one assistant reply, so the kept turns start with a user message.
          var older = history[..^(2 * KeepTurns)];
          var recent = history[^(2 * KeepTurns)..];
          var summary = await client.Beta.Messages.Create(new MessageCreateParams
          {
              Model = Model.ClaudeOpus5_6,
              MaxTokens = 16000,
              System = SystemPrompt,
              Betas = [AnthropicBeta.Compact2026_09_04],
              Messages = older,
              Compaction = new BetaCompactionConfig(), // type defaults to "summarize"
          });
          if (summary.StopReason == BetaStopReason.Compaction)
          {
              history =
              [
                  new BetaAssistantMessageParam
                  {
                      Content = summary.Content.Select(block => new BetaContentBlockParam(block.Json)).ToList(),
                  },
                  .. recent,
              ];
              Console.WriteLine($"Kept {recent.Count / 2} turns after the block");
          }
      }
  }
  ```

  ```go Go
  package main

  import (
  	"context"
  	"fmt"
  	"log"
  	"slices"

  	"github.com/anthropics/anthropic-sdk-go/v2"
  )

  func main() {
  	ctx := context.Background()
  	client := anthropic.NewClient()

  	// Set this near your real input budget. It is low here so a short conversation compacts.
  	const compactAtTokens = 2000
  	system := []anthropic.BetaTextBlockParam{{Text: "You help design a recipe app's data model. Keep answers short."}}
  	const keepTurns = 2

  	questions := []string{
  		"What are the main entities in the data model?",
  		"Which fields should Recipe have?",
  		"Which fields should Ingredient have?",
  		"Which fields should RecipeIngredient have?",
  		"Which fields should Step have?",
  		"Which indexes should these tables have?",
  		"Which fields should be required?",
  		"Which fields should have default values?",
  	}

  	var history []anthropic.BetaMessageParam
  	for i, question := range questions {
  		turn := i + 1
  		history = append(history, anthropic.NewBetaUserMessage(anthropic.NewBetaTextBlock(question)))
  		response, err := client.Beta.Messages.New(ctx, anthropic.BetaMessageNewParams{
  			Model:     anthropic.ModelClaudeOpus5_6,
  			MaxTokens: 8192,
  			System:    system,
  			Betas:     []anthropic.AnthropicBeta{anthropic.AnthropicBetaCompact2026_09_04},
  			Messages:  history,
  		})
  		if err != nil {
  			log.Fatal(err)
  		}
  		history = append(history, response.ToParam())

  		// The next request sends this reply too, so count it.
  		conversationTokens := response.Usage.InputTokens + response.Usage.OutputTokens
  		if conversationTokens > compactAtTokens && turn > keepTurns && turn < len(questions) {
  			// A turn is one user message and one assistant reply, so the kept turns start with a user message.
  			split := len(history) - 2*keepTurns
  			older, recent := history[:split], history[split:]
  			summary, err := client.Beta.Messages.New(ctx, anthropic.BetaMessageNewParams{
  				Model:     anthropic.ModelClaudeOpus5_6,
  				MaxTokens: 16000,
  				System:    system,
  				Betas:     []anthropic.AnthropicBeta{anthropic.AnthropicBetaCompact2026_09_04},
  				Messages:  older,
  				Compaction: anthropic.BetaCompactionConfigUnionParam{
  					OfSummarize: &anthropic.BetaSummarizeCompactionParam{},
  				},
  			})
  			if err != nil {
  				log.Fatal(err)
  			}
  			if summary.StopReason == anthropic.BetaStopReasonCompaction {
  				history = slices.Replace(history, 0, split, summary.ToParam())
  				fmt.Printf("Kept %d turns after the block\n", len(recent)/2)
  			}
  		}
  	}
  }
  ```

  ```java Java
  import com.anthropic.client.okhttp.AnthropicOkHttpClient;
  import com.anthropic.models.beta.AnthropicBeta;
  import com.anthropic.models.beta.messages.BetaCompactionConfig;
  import com.anthropic.models.beta.messages.BetaMessageParam;
  import com.anthropic.models.beta.messages.BetaStopReason;
  import com.anthropic.models.beta.messages.MessageCreateParams;
  import com.anthropic.models.messages.Model;

  // Set this near your real input budget. It is low here so a short conversation compacts.
  static final long COMPACT_AT_TOKENS = 2000;
  static final String SYSTEM = "You help design a recipe app's data model. Keep answers short.";
  static final int KEEP_TURNS = 2;

  void main() {
      var client = AnthropicOkHttpClient.fromEnv();

      var questions = List.of(
          "What are the main entities in the data model?",
          "Which fields should Recipe have?",
          "Which fields should Ingredient have?",
          "Which fields should RecipeIngredient have?",
          "Which fields should Step have?",
          "Which indexes should these tables have?",
          "Which fields should be required?",
          "Which fields should have default values?"
      );

      var history = new ArrayList<BetaMessageParam>();
      for (int turn = 1; turn <= questions.size(); turn++) {
          history.add(BetaMessageParam.ofUser(questions.get(turn - 1)));
          var params = MessageCreateParams.builder()
              .model(Model.CLAUDE_OPUS_5_6)
              .maxTokens(8192)
              .system(SYSTEM)
              .addBeta(AnthropicBeta.COMPACT_2026_09_04)
              .messages(history)
              .build();
          var response = client.beta().messages().create(params);
          history.add(response.toParam());

          // The next request sends this reply too, so count it.
          long conversationTokens = response.usage().inputTokens() + response.usage().outputTokens();
          if (conversationTokens > COMPACT_AT_TOKENS && turn > KEEP_TURNS && turn < questions.size()) {
              // A turn is one user message and one assistant reply, so the kept turns start with a user message.
              var older = history.subList(0, history.size() - 2 * KEEP_TURNS);
              var summaryParams = MessageCreateParams.builder()
                  .model(Model.CLAUDE_OPUS_5_6)
                  .maxTokens(16000)
                  .system(SYSTEM)
                  .addBeta(AnthropicBeta.COMPACT_2026_09_04)
                  .messages(older)
                  .compaction(BetaCompactionConfig.builder().build()) // type defaults to "summarize"
                  .build();
              var summary = client.beta().messages().create(summaryParams);
              if (summary.stopReason().map(BetaStopReason.COMPACTION::equals).orElse(false)) {
                  older.clear();
                  history.addFirst(summary.toParam());
                  IO.println("Kept " + (history.size() - 1) / 2 + " turns after the block");
              }
          }
      }
  }
  ```

  ```php PHP
  <?php

  require 'vendor/autoload.php';

  use Anthropic\Beta\AnthropicBeta;
  use Anthropic\Beta\Messages\BetaCompactionConfig;
  use Anthropic\Beta\Messages\BetaMessageParam;
  use Anthropic\Beta\Messages\BetaMessageParam\Role;
  use Anthropic\Beta\Messages\BetaStopReason;
  use Anthropic\Client;
  use Anthropic\Messages\Model;

  $client = new Client();

  // Set this near your real input budget. It is low here so a short conversation compacts.
  const COMPACT_AT_TOKENS = 2000;
  const SYSTEM = "You help design a recipe app's data model. Keep answers short.";
  const KEEP_TURNS = 2;

  $questions = [
      'What are the main entities in the data model?',
      'Which fields should Recipe have?',
      'Which fields should Ingredient have?',
      'Which fields should RecipeIngredient have?',
      'Which fields should Step have?',
      'Which indexes should these tables have?',
      'Which fields should be required?',
      'Which fields should have default values?',
  ];

  $history = [];
  foreach ($questions as $index => $question) {
      $turn = $index + 1;
      $history[] = BetaMessageParam::with(role: Role::USER, content: $question);
      $response = $client->beta->messages->create(
          model: Model::CLAUDE_OPUS_5_6,
          maxTokens: 8192,
          system: SYSTEM,
          betas: [AnthropicBeta::COMPACT_2026_09_04],
          messages: $history,
      );
      $history[] = BetaMessageParam::with(role: Role::ASSISTANT, content: $response->content);

      // The next request sends this reply too, so count it.
      $conversationTokens = $response->usage->inputTokens + $response->usage->outputTokens;
      if ($conversationTokens > COMPACT_AT_TOKENS && $turn > KEEP_TURNS && $turn < count($questions)) {
          // A turn is one user message and one assistant reply, so the kept turns start with a user message.
          $older = array_slice($history, 0, -2 * KEEP_TURNS);
          $recent = array_slice($history, -2 * KEEP_TURNS);
          $summary = $client->beta->messages->create(
              model: Model::CLAUDE_OPUS_5_6,
              maxTokens: 16000,
              system: SYSTEM,
              betas: [AnthropicBeta::COMPACT_2026_09_04],
              messages: $older,
              compaction: new BetaCompactionConfig(), // type defaults to 'summarize'
          );
          if ($summary->stopReason === BetaStopReason::COMPACTION->value) {
              $history = [BetaMessageParam::with(role: Role::ASSISTANT, content: $summary->content), ...$recent];
              printf("Kept %d turns after the block\n", intdiv(count($recent), 2));
          }
      }
  }
  ```

  ```ruby Ruby
  require "anthropic"

  client = Anthropic::Client.new

  # Set this near your real input budget. It is low here so a short conversation compacts.
  COMPACT_AT_TOKENS = 2000
  SYSTEM = "You help design a recipe app's data model. Keep answers short."
  KEEP_TURNS = 2

  questions = [
    "What are the main entities in the data model?",
    "Which fields should Recipe have?",
    "Which fields should Ingredient have?",
    "Which fields should RecipeIngredient have?",
    "Which fields should Step have?",
    "Which indexes should these tables have?",
    "Which fields should be required?",
    "Which fields should have default values?"
  ]

  history = []
  questions.each.with_index(1) do |question, turn|
    history << { role: "user", content: question }
    response = client.beta.messages.create(
      model: Anthropic::Model::CLAUDE_OPUS_5_6,
      max_tokens: 8192,
      system_: SYSTEM,
      betas: [Anthropic::AnthropicBeta::COMPACT_2026_09_04],
      messages: history
    )
    history << { role: "assistant", content: response.content }

    # The next request sends this reply too, so count it.
    conversation_tokens = response.usage.input_tokens + response.usage.output_tokens
    if conversation_tokens > COMPACT_AT_TOKENS && turn > KEEP_TURNS && turn < questions.length
      # A turn is one user message and one assistant reply, so the kept turns start with a user message.
      older, recent = history[...-2 * KEEP_TURNS], history.last(2 * KEEP_TURNS)
      summary = client.beta.messages.create(
        model: Anthropic::Model::CLAUDE_OPUS_5_6,
        max_tokens: 16000,
        system_: SYSTEM,
        betas: [Anthropic::AnthropicBeta::COMPACT_2026_09_04],
        messages: older,
        compaction: { type: "summarize" }
      )
      if summary.stop_reason == :compaction
        history = [{ role: "assistant", content: summary.content }, *recent]
        puts "Kept #{recent.length / 2} turns after the block"
      end
    end
  end
  ```

  ```rust Rust
  use anthropic::{
      Client,
      types::{
          beta::{
              AnthropicBeta,
              messages::{
                  BetaCompactionConfig, BetaMessageParam, BetaStopReason, MessageCreateParams,
              },
          },
          messages::Model,
      },
  };

  #[tokio::main]
  async fn main() -> anthropic::Result<()> {
      let client = Client::from_env()?;

      // Set this near your real input budget. It is low here so a short conversation compacts.
      const COMPACT_AT_TOKENS: i64 = 2000;
      const SYSTEM: &str = "You help design a recipe app's data model. Keep answers short.";
      const KEEP_TURNS: usize = 2;

      let questions = [
          "What are the main entities in the data model?",
          "Which fields should Recipe have?",
          "Which fields should Ingredient have?",
          "Which fields should RecipeIngredient have?",
          "Which fields should Step have?",
          "Which indexes should these tables have?",
          "Which fields should be required?",
          "Which fields should have default values?",
      ];

      let mut params = MessageCreateParams::builder()
          .model(Model::ClaudeOpus5_6)
          .max_tokens(8192)
          .messages([])
          .system(SYSTEM)
          .add_beta(AnthropicBeta::Compact2026_09_04)
          .build();
      for (turn, question) in (1..).zip(questions) {
          params = params.add_message(BetaMessageParam::user(question));
          let response = client.beta().messages().create(&params).await?;
          // The next request sends this reply too, so count it.
          let conversation_tokens = response.usage.input_tokens + response.usage.output_tokens;
          params = params.add_message(response);

          if conversation_tokens > COMPACT_AT_TOKENS && KEEP_TURNS < turn && turn < questions.len() {
              // A turn is one user message and one assistant reply,
              // so the kept turns start with a user message.
              let split = params.messages.len() - 2 * KEEP_TURNS;
              let older = params.messages[..split].to_vec();
              let summary_params = params
                  .clone()
                  .max_tokens(16_000)
                  .messages(older)
                  .compaction(BetaCompactionConfig::summarize());
              let summary = client.beta().messages().create(summary_params).await?;
              if summary.stop_reason == Some(BetaStopReason::Compaction) {
                  params.messages.splice(..split, [summary.into()]);
                  println!("Kept {KEEP_TURNS} turns after the block");
              }
          }
      }
      Ok(())
  }
  ```
</CodeGroup>

The program differs from the loop in four places:

* **Picking the cut:** The program keeps the last two turns, where a turn is one `user` message and the reply to it. It splits the history four messages from the end, so the kept turns start with a `user` message.
* **Deciding when to compact:** The size check also requires that the conversation has more turns than the program keeps, so the older part is never empty.
* **The compaction request:** The loop sends the whole history. This version sends only the older messages.
* **The swap:** The loop replaces the whole history with the returned message. This version replaces only the older messages, so the new history is the returned message followed by the kept turns.

The `stop_reason` check and every request after the swap are unchanged from the loop.
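To see how the split and the swap behave when compaction happens more than once, the following sketch runs the same slicing offline. It assumes the size check passes on every turn after the second, and it uses placeholder strings in place of real messages and blocks.

```python
KEEP_TURNS = 2

history: list[str] = []
compaction_inputs: list[list[str]] = []

for turn in range(1, 5):
    # Placeholder strings stand in for one user message and one reply.
    history += [f"user {turn}", f"reply {turn}"]
    # Assumption: the token threshold is always exceeded, so only the turn count matters.
    if turn > KEEP_TURNS:
        split = len(history) - 2 * KEEP_TURNS
        older, recent = history[:split], history[split:]
        compaction_inputs.append(older)
        # The placeholder block replaces only the older messages.
        history = [f"block {turn}", *recent]

print(compaction_inputs[0])  # ['user 1', 'reply 1']
print(compaction_inputs[1])  # ['block 3', 'user 2', 'reply 2']
print(history)  # ['block 4', 'user 3', 'reply 3', 'user 4', 'reply 4']
```

With this slicing, the second compaction request carries the earlier block along with the turn that has aged out of the tail.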

## Keep thinking valid in the kept turns

This section applies if you send thinking blocks back to a model with [preserved thinking](https://platform.claude.com/docs/en/build-with-claude/preserved-thinking). The thinking in the kept turns stays valid only while the [conditions for kept thinking](https://platform.claude.com/docs/en/build-with-claude/compaction-thinking-blocks#conditions-for-kept-thinking-to-stay-valid) hold. One of those conditions limits where the cut can fall.

The program’s cut, between a reply and the next `user` message, meets that condition. So does a cut at the end of a request you already made: compact exactly that request’s `messages`, and keep everything your history has gained since.
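The second kind of cut can be sketched by saving a copy of a request's `messages` and splitting the history at that length later. The `cut_at_request` helper and the message text are hypothetical, and the sketch assumes the history only grows by appending.

```python
import copy


def cut_at_request(history: list[dict], sent: list[dict]) -> tuple[list[dict], list[dict]]:
    """Hypothetical helper: split history where an earlier request ended."""
    # Assumption: history is append-only, so the sent messages must still be its prefix.
    if history[: len(sent)] != sent:
        raise ValueError("history no longer starts with the messages that were sent")
    return history[: len(sent)], history[len(sent) :]


history = [{"role": "user", "content": "What are the main entities?"}]
sent = copy.deepcopy(history)  # Snapshot taken when the request was made.

# Everything the history gained after that request.
history += [
    {"role": "assistant", "content": "Recipe, Ingredient, and Step."},
    {"role": "user", "content": "Which fields should Recipe have?"},
    {"role": "assistant", "content": "Start with id, title, and servings."},
]

older, recent = cut_at_request(history, sent)
print(len(older), len(recent))  # 1 3
```

With this cut, the kept part starts with the reply to the saved request rather than with a `user` message.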

## Availability

Keep-tail compaction is in beta on the models listed in the following tables.

### API support

#### Claude API

| API | Status | Models |
| ----- | ----- | ----- |
| [Messages API](https://platform.claude.com/docs/en/build-with-claude/working-with-messages) | Beta | [Claude Fable 5.2](https://platform.claude.com/docs/en/models/fable-5-2/overview), [Claude Mythos 5.2](https://platform.claude.com/docs/en/models/mythos-5-2/overview), [Claude Fable 5.1](https://platform.claude.com/docs/en/models/fable-5-1/overview), [Claude Mythos 5.1](https://platform.claude.com/docs/en/models/mythos-5-1/overview), [Claude Fable 5](https://platform.claude.com/docs/en/models/fable-5/overview), [Claude Mythos 5](https://platform.claude.com/docs/en/models/mythos-5/overview), Claude Mythos Preview, [Claude Opus 5.6](https://platform.claude.com/docs/en/models/opus-5-6/overview), [Claude Opus 5.5](https://platform.claude.com/docs/en/models/opus-5-5/overview), [Claude Opus 5](https://platform.claude.com/docs/en/models/opus-5/overview), [Claude Opus 4.8](https://platform.claude.com/docs/en/models/opus-4-8/overview), [Claude Opus 4.7](https://platform.claude.com/docs/en/models/opus-4-7/overview), [Claude Opus 4.6](https://platform.claude.com/docs/en/models/opus-4-6/overview), [Claude Sonnet 5.6](https://platform.claude.com/docs/en/models/sonnet-5-6/overview), [Claude Sonnet 5.5](https://platform.claude.com/docs/en/models/sonnet-5-5/overview), [Claude Sonnet 5](https://platform.claude.com/docs/en/models/sonnet-5/overview), [Claude Sonnet 4.6](https://platform.claude.com/docs/en/models/sonnet-4-6/overview), [Claude Haiku 5.5](https://platform.claude.com/docs/en/models/haiku-5-5/overview) |

#### [Amazon Bedrock](https://platform.claude.com/docs/en/build-with-claude/claude-in-amazon-bedrock)

| API | Status | Models |
| ----- | ----- | ----- |
| [Messages API](https://platform.claude.com/docs/en/build-with-claude/working-with-messages) | Beta | Claude Fable 5.1, Claude Mythos 5.1, Claude Fable 5, Claude Mythos 5, Claude Opus 5.5, Claude Opus 5, Claude Opus 4.8, Claude Opus 4.7, Claude Sonnet 5.5, Claude Sonnet 5, Claude Haiku 5.5 |

#### [Amazon Bedrock (bedrock-runtime)](https://platform.claude.com/docs/en/build-with-claude/claude-on-amazon-bedrock-legacy)

| API | Status | Models |
| ----- | ----- | ----- |
| [Messages API](https://platform.claude.com/docs/en/build-with-claude/working-with-messages) | Beta<sup>1</sup> | Claude Fable 5.2, Claude Mythos 5.2, Claude Fable 5.1, Claude Mythos 5.1, Claude Fable 5, Claude Opus 5.6, Claude Opus 5.5, Claude Opus 5, Claude Opus 4.8, Claude Opus 4.7, Claude Opus 4.6, Claude Sonnet 5.6, Claude Sonnet 5.5, Claude Sonnet 5, Claude Sonnet 4.6, Claude Haiku 5.5 |

1. Available through the InvokeModel API. Send the beta in the request body, as the `bedrock-runtime` page’s [Send a beta through InvokeModel](https://platform.claude.com/docs/en/build-with-claude/claude-on-amazon-bedrock-legacy#send-a-beta-through-invoke-model) section shows.

#### [Claude Platform on AWS](https://platform.claude.com/docs/en/build-with-claude/claude-platform-on-aws)

| API | Status | Models |
| ----- | ----- | ----- |
| [Messages API](https://platform.claude.com/docs/en/build-with-claude/working-with-messages) | Beta | Claude Fable 5.2, Claude Fable 5.1, Claude Fable 5, Claude Opus 5.6, Claude Opus 5.5, Claude Opus 5, Claude Opus 4.8, Claude Opus 4.7, Claude Opus 4.6, Claude Sonnet 5.6, Claude Sonnet 5.5, Claude Sonnet 5, Claude Sonnet 4.6, Claude Haiku 5.5 |

#### [Claude Models on Google Cloud (Google managed)](https://platform.claude.com/docs/en/build-with-claude/claude-models-on-google-cloud/google-managed), [Microsoft Foundry (hosted on Anthropic)](https://platform.claude.com/docs/en/build-with-claude/claude-in-microsoft-foundry)

| API | Status | Models |
| ----- | ----- | ----- |
| [Messages API](https://platform.claude.com/docs/en/build-with-claude/working-with-messages) | Beta | Claude Fable 5.2, Claude Mythos 5.2, Claude Fable 5.1, Claude Mythos 5.1, Claude Fable 5, Claude Mythos 5, Claude Opus 5.6, Claude Opus 5.5, Claude Opus 5, Claude Opus 4.8, Claude Opus 4.7, Claude Opus 4.6, Claude Sonnet 5.6, Claude Sonnet 5.5, Claude Sonnet 5, Claude Sonnet 4.6, Claude Haiku 5.5 |

#### [Microsoft Foundry (hosted on Azure)](https://platform.claude.com/docs/en/build-with-claude/claude-in-microsoft-foundry)

| API | Status | Models |
| ----- | ----- | ----- |
| [Messages API](https://platform.claude.com/docs/en/build-with-claude/working-with-messages) | Beta | Claude Opus 5.5, Claude Opus 5, Claude Opus 4.8, Claude Sonnet 5.6, Claude Sonnet 5.5, Claude Sonnet 5, Claude Haiku 5.5 |

### Required beta headers

Beta headers give you access to experimental features and new model capabilities before they become part of the standard API. See the [Beta headers overview](https://platform.claude.com/docs/en/api/beta-headers). This feature requires the following header:

* `compact-2026-09-04`
