---
title: Files API
url: https://platform.claude.com/docs/en/build-with-claude/files
description: Upload files once, reference them by file_id in Messages requests, and download outputs created by skills or the code execution tool.
featureMetadata:
  status: stable
  zdr:
    eligibility: not-eligible
    note: Files retained until explicitly deleted or they reach their configured expiration.
  supportedModels:
    - claude-fable-5-2
    - claude-mythos-5-2
    - claude-fable-5-1
    - claude-mythos-5-1
    - claude-fable-5
    - claude-mythos-5
    - claude-mythos-preview
    - claude-opus-5-6
    - claude-opus-5-5
    - claude-opus-5
    - claude-sonnet-5-6
    - claude-sonnet-5-5
    - claude-sonnet-5
    - claude-haiku-5-5
    - claude-haiku-4-5-20251001
    - claude-opus-4-8
    - claude-opus-4-7
    - claude-opus-4-6
    - claude-sonnet-4-6
    - claude-opus-4-5-20251101
  supportedPlatforms:
    Claude API: stable
    Claude Platform on AWS: stable
    Claude Models on Google Cloud (Anthropic managed): stable
    Microsoft Foundry (hosted on Anthropic): stable
---

**API support**: Usage differs by product.

* **Messages API**: Refer to an uploaded file by its `file_id` in a `document`, `image`, or `container_upload` block.
* **Managed Agents**: Mount files in the session’s sandbox, or refer to a `file_id` in a `user.message` event.

The Files API lets you upload a file once and use it in many Claude API requests without re-sending its content. It is particularly useful with the [code execution tool](https://platform.claude.com/docs/en/agents-and-tools/tool-use/code-execution-tool), where you provide inputs (for example, datasets and documents) and then download outputs (for example, charts). For endpoint-level detail beyond this guide, see the [API reference](https://platform.claude.com/docs/en/api/files/upload).

## File type support

Referencing a `file_id` in a Messages request is supported on all models that support the given file type. [Images](https://platform.claude.com/docs/en/build-with-claude/vision) are supported on all current Claude models. For [PDFs](https://platform.claude.com/docs/en/build-with-claude/pdf-support) and [other file types with the code execution tool](https://platform.claude.com/docs/en/agents-and-tools/tool-use/code-execution-tool#availability-feature-support), see the linked pages for model support.

## How the Files API works

The Files API provides a create-once, use-many-times approach for working with files:

* **Upload files** to Anthropic’s secure storage and receive a unique `file_id`
* **Download files** that are created by skills or the code execution tool
* **Reference files** in [Messages](https://platform.claude.com/docs/en/api/messages/create) requests using the `file_id` instead of re-uploading content
* **Manage your files** with list, retrieve, and delete operations

<Warning id="workspace-scoped-access" title="Uploaded files are accessible to your entire workspace">
  Files are not scoped to an end user, conversation, or session. Any API key with access to a workspace can access every file uploaded to that workspace. Every service account, and every user whose organization role allows API access, can use the Default Workspace in addition to any workspace you add them to. Keep files that must stay separate in their own workspace, and access them only with [keys scoped to that workspace](https://platform.claude.com/docs/en/manage-claude/workspaces#api-keys-and-resource-scoping).

  Never accept `file_id` values from end users or other untrusted sources: a user-supplied file ID would let one user of your application read content that another user uploaded. Treat file IDs as server-side references, and keep the mapping between your users and their files in your application.
</Warning>
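
One way to keep that mapping on your server is to give clients an opaque handle and resolve it to a `file_id` only for the user who owns it. The following is a minimal sketch: `FileRegistry`, its methods, and the in-memory dictionary are hypothetical application code, not part of the API, and a real application would likely use a database.

```python
import secrets


class FileRegistry:
    """Hypothetical server-side map from (user, handle) to a Files API ID."""

    def __init__(self) -> None:
        # Assumption: in-memory storage stands in for your database.
        self._file_ids: dict[tuple[str, str], str] = {}

    def register(self, user_id: str, file_id: str) -> str:
        """Record ownership and return a random handle to give to the client."""
        handle = secrets.token_urlsafe(16)
        self._file_ids[(user_id, handle)] = file_id
        return handle

    def resolve(self, user_id: str, handle: str) -> str:
        """Return the file ID only if this user registered the handle."""
        try:
            return self._file_ids[(user_id, handle)]
        except KeyError:
            raise PermissionError("unknown file handle for this user") from None
```

Take `user_id` from your authenticated session, not from the request body. Because the lookup key includes the user, a handle that leaks to another user does not resolve.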

If you are building a multitenant application on the Files API, create a separate [workspace](https://platform.claude.com/docs/en/manage-claude/workspaces) for each tenant. The workspace is the isolation boundary for files, so one workspace per tenant keeps each tenant’s files isolated from every other tenant. Each organization can have up to 1,000 workspaces by default. Contact your account team if you need more.
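
With one workspace per tenant, each request has to use the key scoped to that tenant’s workspace. This sketch assumes you call the Claude API directly and keep a tenant-to-key mapping, for example loaded from a secrets manager. `headers_for_tenant` and `tenant_keys` are hypothetical names; the header names and version match the cURL examples on this page.

```python
from collections.abc import Mapping


def headers_for_tenant(tenant_id: str, tenant_keys: Mapping[str, str]) -> dict[str, str]:
    """Hypothetical helper: build request headers with the tenant's own key."""
    # Assumption: tenant_keys maps each tenant to a workspace-scoped API key.
    api_key = tenant_keys.get(tenant_id)
    if not api_key:
        # Fail closed instead of falling back to a shared key.
        raise LookupError(f"no workspace-scoped key for tenant {tenant_id!r}")
    return {"x-api-key": api_key, "anthropic-version": "2026-10-21"}
```

Raising on an unknown tenant is deliberate: a fallback to a shared key would put that tenant’s files in a workspace that other tenants’ requests can reach.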

On the following platforms, your cloud provider’s IAM controls access to workspaces:

* **Claude Platform on AWS:** An IAM policy can name a workspace to grant or deny access to it.
* **Claude Models on Google Cloud (Anthropic managed):** An IAM role applies to every workspace in the Google Cloud project. Workspaces in one project don’t limit who can read, use, or manage their resources.

Before you rely on workspaces to separate tenants on these platforms, read [Access on cloud platforms](https://platform.claude.com/docs/en/manage-claude/workspaces#access-on-cloud-platforms).

## How to use the Files API

### Uploading a file

Upload a file to reference in future API calls:

<CodeGroup>
  ```bash cURL
  curl -X POST https://api.anthropic.com/v1/files \
    -H "x-api-key: $ANTHROPIC_API_KEY" \
    -H "anthropic-version: 2026-10-21" \
    -F "file=@/path/to/document.pdf"
  ```

  ```bash CLI
  ant files upload --file /path/to/document.pdf
  ```

  ```python Python
  uploaded = client.files.upload(
      file=("document.pdf", open("/path/to/document.pdf", "rb"), "application/pdf"),
  )
  file_id = uploaded.id
  print(file_id)
  ```

  ```typescript TypeScript
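  import Anthropic, { toFile } from "@anthropic-ai/sdk";
  import { createReadStream } from "node:fs";

  const client = new Anthropic();

  const uploaded = await client.files.upload({
    file: await toFile(createReadStream("/path/to/document.pdf"), undefined, {
      type: "application/pdf"
    })
  });
  console.log(uploaded.id);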
  ```

  ```csharp C#
  var uploaded = await client.Files.Upload(
      new FileUploadParams
      {
          File = new BinaryContent
          {
              Stream = File.OpenRead("/path/to/document.pdf"),
              FileName = "document.pdf",
              ContentType = new("application/pdf")
          }
      });

  var fileId = uploaded.ID;
  Console.WriteLine(fileId);
  ```

  ```go Go
  f, err := os.Open("/path/to/document.pdf")
  if err != nil {
  	log.Fatal(err)
  }
  defer f.Close()

  response, err := client.Files.Upload(context.Background(),
  	anthropic.FileUploadParams{
  		File: anthropic.File(f, "document.pdf", "application/pdf"),
  	})
  if err != nil {
  	log.Fatal(err)
  }

  fileID := response.ID
  fmt.Println(fileID)
  ```

  ```java Java
  FileMetadata file = client.files().upload(
      FileUploadParams.builder()
          .file(MultipartField.<InputStream>builder()
              .value(Files.newInputStream(Path.of("/path/to/document.pdf")))
              .filename("document.pdf")
              .contentType("application/pdf")
              .build())
          .build()
  );

  String fileId = file.id();
  IO.println(fileId);
  ```

  ```php PHP
  $document = fopen('/path/to/document.pdf', 'rb')
      ?: throw new \RuntimeException('Could not open /path/to/document.pdf.');

  $file = $client->files->upload(
      file: FileParam::fromResource($document, contentType: 'application/pdf'),
  );

  $fileId = $file->id;
  echo $fileId;
  ```

  ```ruby Ruby
  file = client.files.upload(
    file: Anthropic::FilePart.new(
      Pathname("/path/to/document.pdf"),
      content_type: "application/pdf"
    )
  )

  file_id = file.id
  puts file_id
  ```

  ```rust Rust
  let upload = Upload::from_path("/path/to/document.pdf")
      .await?
      .content_type("application/pdf");
  let uploaded = client.files().upload(upload).await?;
  let file_id = uploaded.id;
  println!("{file_id}");
  ```
</CodeGroup>

The upload response contains the file’s metadata:

```json Response
{
  "id": "file_011CNha8iCJcU1wXNR6q4V8w",
  "type": "file",
  "filename": "document.pdf",
  "mime_type": "application/pdf",
  "size_bytes": 1024000,
  "created_at": "2025-01-01T00:00:00Z",
  "downloadable": false,
  "expires_at": null
}
```

[`downloadable`](https://platform.claude.com/docs/en/api/files#file_metadata.downloadable) is `false` for files you upload. Only files created by [skills](https://platform.claude.com/docs/en/build-with-claude/skills-guide) or the [code execution tool](https://platform.claude.com/docs/en/agents-and-tools/tool-use/code-execution-tool) can be downloaded. See [Downloading a file](https://platform.claude.com/docs/en/build-with-claude/files#downloading-a-file).

For a description of every field of the file object, see `file_metadata` in [the API reference](https://platform.claude.com/docs/en/api/files#file_metadata).

### Using a file in messages

After you upload a file, reference it by passing the `id` from the upload response as `file_id`. The cURL and CLI examples read that ID from a `FILE_ID` shell variable:

<CodeGroup>
  ```bash cURL
  curl -X POST https://api.anthropic.com/v1/messages \
    -H "x-api-key: $ANTHROPIC_API_KEY" \
    -H "anthropic-version: 2026-10-21" \
    -H "content-type: application/json" \
    -d '{
      "model": "claude-opus-5-6",
      "max_tokens": 1024,
      "messages": [
        {
          "role": "user",
          "content": [
            {
              "type": "text",
              "text": "Please summarize this document for me."
            },
            {
              "type": "document",
              "source": {
                "type": "file",
                "file_id": "'"$FILE_ID"'"
              }
            }
          ]
        }
      ]
    }'
  ```

  ```bash CLI
  ant messages create <<YAML
  model: claude-opus-5-6
  max_tokens: 1024
  messages:
    - role: user
      content:
        - type: text
          text: Please summarize this document for me.
        - type: document
          source:
            type: file
            file_id: $FILE_ID
  YAML
  ```

  ```python Python
  response = client.messages.create(
      model="claude-opus-5-6",
      max_tokens=1024,
      messages=[
          {
              "role": "user",
              "content": [
                  {"type": "text", "text": "Please summarize this document for me."},
                  {
                      "type": "document",
                      "source": {
                          "type": "file",
                          "file_id": file_id,
                      },
                  },
              ],
          }
      ],
  )
  print(response)
  ```

  ```typescript TypeScript
  const response = await client.messages.create({
    model: "claude-opus-5-6",
    max_tokens: 1024,
    messages: [
      {
        role: "user",
        content: [
          {
            type: "text",
            text: "Please summarize this document for me."
          },
          {
            type: "document",
            source: {
              type: "file",
              file_id: uploaded.id
            }
          }
        ]
      }
    ]
  });

  console.log(response);
  ```

  ```csharp C#
  var response = await client.Messages.Create(
      new MessageCreateParams
      {
          Model = Model.ClaudeOpus5_6,
          MaxTokens = 1024,
          Messages =
          [
              new UserMessageParam
              {
                  Content = new List<ContentBlockParam>
                  {
                      new TextBlockParam { Text = "Please summarize this document for me." },
                      new DocumentBlockParam
                      {
                          Source = new FileDocumentSource { FileID = fileId }
                      }
                  }
              }
          ]
      });

  Console.WriteLine(response);
  ```

  ```go Go
  msg, err := client.Messages.New(context.Background(),
  	anthropic.MessageNewParams{
  		Model:     anthropic.ModelClaudeOpus5_6,
  		MaxTokens: 1024,
  		Messages: []anthropic.MessageParam{
  			anthropic.NewUserMessage(
  				anthropic.NewTextBlock("Please summarize this document for me."),
  				anthropic.NewDocumentBlock(anthropic.FileDocumentSourceParam{
  					FileID: fileID,
  				}),
  			),
  		},
  	})
  if err != nil {
  	log.Fatal(err)
  }

  fmt.Println(msg)
  ```

  ```java Java
  MessageCreateParams params = MessageCreateParams.builder()
      .model(Model.CLAUDE_OPUS_5_6)
      .maxTokens(1024)
      .addUserMessageOfContentBlockParams(List.of(
          ContentBlockParam.ofText(TextBlockParam.builder()
              .text("Please summarize this document for me.")
              .build()),
          ContentBlockParam.ofDocument(DocumentBlockParam.builder()
              .fileSource(fileId)
              .build())
      ))
      .build();

  Message message = client.messages().create(params);
  IO.println(message);
  ```

  ```php PHP
  $response = $client->messages->create(
      maxTokens: 1024,
      messages: [
          [
              'role' => 'user',
              'content' => [
                  ['type' => 'text', 'text' => 'Please summarize this document for me.'],
                  [
                      'type' => 'document',
                      'source' => [
                          'type' => 'file',
                          'fileID' => $fileId,
                      ],
                  ],
              ],
          ],
      ],
      model: Model::CLAUDE_OPUS_5_6,
  );

  echo $response;
  ```

  ```ruby Ruby
  response = client.messages.create(
    model: Anthropic::Model::CLAUDE_OPUS_5_6,
    max_tokens: 1024,
    messages: [
      {
        role: "user",
        content: [
          { type: "text", text: "Please summarize this document for me." },
          {
            type: "document",
            source: {
              type: "file",
              file_id: file_id
            }
          }
        ]
      }
    ]
  )

  puts response
  ```

  ```rust Rust
  let question = MessageParam::user([
      ContentBlockParam::text("Please summarize this document for me."),
      DocumentBlockParam::from_file_id(&file_id).into(),
  ]);
  let params = MessageCreateParams::builder()
      .model(Model::ClaudeOpus5_6)
      .max_tokens(1024)
      .messages([question])
      .build();
  let response = client.messages().create(params).await?;
  println!("{response:#?}");
  ```
</CodeGroup>

### File types and content blocks

The file type determines which content block you use to reference the file:

| File type | MIME type | Content block type | Use case |
| ----- | ----- | ----- | ----- |
| PDF | `application/pdf` | `document` | Text analysis, document processing |
| Plain text | `text/plain` | `document` | Text analysis, processing |
| Images | `image/jpeg`, `image/png`, `image/gif`, `image/webp` | `image` | Image analysis, visual tasks |
| Datasets, others (see [Upload and analyze your own files](https://platform.claude.com/docs/en/agents-and-tools/tool-use/code-execution-tool#upload-and-analyze-your-own-files)) | Varies | `container_upload` | Data analysis, visualization |

#### Document blocks

For PDFs and text files, use the `document` content block. The `title`, `context`, and `citations` fields are optional; set `citations` to `{ "enabled": true }` to enable citations:

```json
{
  "type": "document",
  "source": {
    "type": "file",
    "file_id": "file_011CNha8iCJcU1wXNR6q4V8w"
  },
  "title": "Document Title",
  "context": "Context about the document",
  "citations": { "enabled": true }
}
```

#### Image blocks

For images, use the `image` content block:

```json
{
  "type": "image",
  "source": {
    "type": "file",
    "file_id": "file_011CPMxVD3fHLUhvTqtsQA5w"
  }
}
```

#### Container upload blocks

To [send a file to the code execution tool](https://platform.claude.com/docs/en/agents-and-tools/tool-use/code-execution-tool#upload-and-analyze-your-own-files), use the `container_upload` content block:

```json
{
  "type": "container_upload",
  "file_id": "file_011CNha8iCJcU1wXNR6q4V8w"
}
```
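
If your application handles mixed uploads, you can pick the block type from the `mime_type` in the file’s metadata. This sketch encodes the file type table and the three block shapes above. `content_block_for` is a hypothetical helper, and sending every other type to `container_upload` assumes that the request enables the code execution tool.

```python
DOCUMENT_TYPES = {"application/pdf", "text/plain"}
IMAGE_TYPES = {"image/jpeg", "image/png", "image/gif", "image/webp"}


def content_block_for(metadata: dict) -> dict:
    """Hypothetical helper: build the content block for an uploaded file."""
    file_id = metadata["id"]
    mime_type = metadata["mime_type"]
    source = {"type": "file", "file_id": file_id}

    if mime_type in DOCUMENT_TYPES:
        return {"type": "document", "source": source}
    if mime_type in IMAGE_TYPES:
        return {"type": "image", "source": source}
    # Assumption: the request enables the code execution tool.
    # This block takes file_id at the top level, with no source object.
    return {"type": "container_upload", "file_id": file_id}
```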

### Working with other file formats

For file types that the `document` block doesn’t support (for example, .docx and .xlsx), convert the files to plain text and include the content directly in your message. Files that are already plain text, such as .csv and .md files, can be included directly in the same way or uploaded through the Files API with an explicit `text/plain` content type. To analyze datasets instead of reading them as text, upload them for the code execution tool using a `container_upload` block (see [Upload and analyze your own files](https://platform.claude.com/docs/en/agents-and-tools/tool-use/code-execution-tool#upload-and-analyze-your-own-files)).
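
For the upload route, the content type is the third element of the `file` tuple used in the Python upload example. A minimal sketch, assuming `client` is an `anthropic.Anthropic()` instance; `upload_as_text` is a hypothetical helper name.

```python
from pathlib import Path


def upload_as_text(client, path: str) -> dict:
    """Hypothetical helper: upload a .csv or .md file as text/plain."""
    file_path = Path(path)
    with file_path.open("rb") as f:
        # Set text/plain explicitly so a document block can reference the file.
        uploaded = client.files.upload(file=(file_path.name, f, "text/plain"))
    return {"type": "document", "source": {"type": "file", "file_id": uploaded.id}}
```

The returned dictionary can go in a message’s `content` list, next to a `text` block that holds your question.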

The following examples read a text file and send its contents as plain text:

<CodeGroup>
  ```bash cURL
  # Encode the text of the file as a JSON string so that quotes and line breaks are safe
  TEXT_JSON=$(jq -Rs . document.txt)

  curl https://api.anthropic.com/v1/messages \
    -H "content-type: application/json" \
    -H "x-api-key: $ANTHROPIC_API_KEY" \
    -H "anthropic-version: 2026-10-21" \
    -d @- <<EOF
  {
    "model": "claude-opus-5-6",
    "max_tokens": 1024,
    "messages": [
      {
        "role": "user",
        "content": [
          {"type": "text", "text": "Here's the document content:"},
          {"type": "text", "text": ${TEXT_JSON}},
          {"type": "text", "text": "Please summarize this document."}
        ]
      }
    ]
  }
  EOF
  ```

  ```bash CLI
  # The "@./path" reference inlines the file contents directly into the field.
  ant messages create --model claude-opus-5-6 --max-tokens 1024 <<'YAML'
  messages:
    - role: user
      content:
        - type: text
          text: "Here's the document content:"
        - type: text
          text: "@./document.txt"
        - type: text
          text: "Please summarize this document."
  YAML
  ```

  ```python Python
  client = anthropic.Anthropic()

  # Read the text file
  with open("document.txt") as f:
      text_content = f.read()

  response = client.messages.create(
      model="claude-opus-5-6",
      max_tokens=1024,
      messages=[
          {
              "role": "user",
              "content": [
                  {
                      "type": "text",
                      "text": f"""Here's the document content:

  {text_content}

  Please summarize this document.""",
                  }
              ],
          }
      ],
  )

  for block in response.content:
      if block.type == "text":
          print(block.text)
  ```

  ```typescript TypeScript
  import fs from "node:fs/promises";
  // ...
  const client = new Anthropic();

  // Read the text file
  const textContent = await fs.readFile("document.txt", "utf-8");

  const response = await client.messages.create({
    model: "claude-opus-5-6",
    max_tokens: 1024,
    messages: [
      {
        role: "user",
        content: [
          {
            type: "text",
            text: `Here's the document content:

  ${textContent}

  Please summarize this document.`
          }
        ]
      }
    ]
  });

  const textBlock = response.content.find((block) => block.type === "text");
  console.log(textBlock?.text);
  ```

  ```csharp C#
  AnthropicClient client = new();

  // Read the text file
  string textContent = await File.ReadAllTextAsync("document.txt");

  var parameters = new MessageCreateParams
  {
      Model = Model.ClaudeOpus5_6,
      MaxTokens = 1024,
      Messages = [new UserMessageParam
      {
          Content = $"""
              Here's the document content:

              {textContent}

              Please summarize this document.
              """
      }]
  };

  var message = await client.Messages.Create(parameters);
  foreach (var block in message.Content)
  {
      if (block.TryPickText(out var textBlock))
      {
          Console.WriteLine(textBlock.Text);
      }
  }
  ```

  ```go Go
  client := anthropic.NewClient()

  // Read the text file
  textContent, err := os.ReadFile("document.txt")
  if err != nil {
  	log.Fatal(err)
  }

  response, err := client.Messages.New(context.TODO(), anthropic.MessageNewParams{
  	Model:     anthropic.ModelClaudeOpus5_6,
  	MaxTokens: 1024,
  	Messages: []anthropic.MessageParam{
  		anthropic.NewUserMessage(anthropic.NewTextBlock(
  			fmt.Sprintf("Here's the document content:\n\n%s\n\nPlease summarize this document.", string(textContent)),
  		)),
  	},
  })
  if err != nil {
  	log.Fatal(err)
  }

  for _, block := range response.Content {
  	if textBlock, ok := block.AsAny().(anthropic.TextBlock); ok {
  		fmt.Println(textBlock.Text)
  	}
  }
  ```

  ```java Java
  AnthropicClient client = AnthropicOkHttpClient.fromEnv();

  // Read the text file
  String textContent = Files.readString(Path.of("document.txt"));

  MessageCreateParams params = MessageCreateParams.builder()
      .model(Model.CLAUDE_OPUS_5_6)
      .maxTokens(1024L)
      .addUserMessage(
          """
          Here's the document content:

          %s

          Please summarize this document.""".formatted(textContent)
      )
      .build();

  Message response = client.messages().create(params);
  response.content().stream()
      .flatMap(block -> block.text().stream())
      .forEach(textBlock -> IO.println(textBlock.text()));
  ```

  ```php PHP
  $client = new Client();

  // Read the text file
  $textContent = file_get_contents('document.txt')
      ?: throw new \RuntimeException('Could not read document.txt.');

  $message = $client->messages->create(
      maxTokens: 1024,
      messages: [
          [
              'role' => 'user',
              'content' => [
                  [
                      'type' => 'text',
                      'text' => <<<TEXT
                          Here's the document content:

                          {$textContent}

                          Please summarize this document.
                          TEXT
                  ]
              ]
          ]
      ],
      model: Model::CLAUDE_OPUS_5_6,
  );

  foreach ($message->content as $block) {
      if ($block instanceof \Anthropic\Messages\TextBlock) {
          echo $block->text, PHP_EOL;
      }
  }
  ```

  ```ruby Ruby
  client = Anthropic::Client.new

  # Read the text file
  text_content = File.read("document.txt")

  message = client.messages.create(
    model: Anthropic::Model::CLAUDE_OPUS_5_6,
    max_tokens: 1024,
    messages: [
      {
        role: "user",
        content: [
          {
            type: "text",
            text: <<~TEXT.chomp
              Here's the document content:

              #{text_content}

              Please summarize this document.
            TEXT
          }
        ]
      }
    ]
  )

  message.content.each do |block|
    puts block.text if block.is_a?(Anthropic::Models::TextBlock)
  end
  ```

  ```rust Rust
  #[tokio::main]
  async fn main() -> anthropic::Result<()> {
      // ...
      let client = Client::from_env()?;

      // Read the text file
      let text_content = tokio::fs::read_to_string("document.txt").await?;

      let question = MessageParam::user(format!(
          "\
  Here's the document content:

  {text_content}

  Please summarize this document."
      ));
      let params = MessageCreateParams::builder()
          .model(Model::ClaudeOpus5_6)
          .max_tokens(1024)
          .messages([question])
          .build();
      let response = client.messages().create(params).await?;
      println!("{}", response.text());
      Ok(())
  }
  ```
</CodeGroup>
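
The examples above start from a file that is already text. A .docx file needs a conversion step first. As a rough sketch using only the standard library, the hypothetical `docx_to_text` helper below reads the paragraphs from `word/document.xml` inside the .docx archive. It assumes a simple, trusted document and ignores images, headers, footers, tabs, and table layout, so a dedicated converter may suit production use better.

```python
import zipfile
from xml.etree import ElementTree

# WordprocessingML namespace used by .docx body elements
W = "{http://schemas.openxmlformats.org/wordprocessingml/2006/main}"


def docx_to_text(docx_file) -> str:
    """Hypothetical helper: return body text, one paragraph per line."""
    # A .docx file is a ZIP archive; assume the body is word/document.xml.
    with zipfile.ZipFile(docx_file) as archive:
        root = ElementTree.fromstring(archive.read("word/document.xml"))

    # Each <w:p> is a paragraph, and its <w:t> descendants hold the text.
    paragraphs = [
        "".join(node.text or "" for node in paragraph.iter(f"{W}t"))
        for paragraph in root.iter(f"{W}p")
    ]
    return "\n".join(paragraphs)
```

The result can replace `text_content` in the Python example.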

<Note>
  For .docx files that contain images, convert them to PDF first, then use [PDF support](https://platform.claude.com/docs/en/build-with-claude/pdf-support) for its built-in image parsing. Converting to PDF also lets you use citations from the document.
</Note>

### Managing files

#### List files

Retrieve a list of your uploaded files, ordered newest first. The endpoint is paginated: each request returns up to [`limit`](https://platform.claude.com/docs/en/api/files/list#list.limit) files (20 by default, and at most 1,000). To fetch the next page, pass the response’s [`next_page`](https://platform.claude.com/docs/en/api/files/list#list.response.next_page) cursor back as the [`page`](https://platform.claude.com/docs/en/api/files/list#list.page) parameter. The SDKs return the first page and provide [auto-pagination](https://platform.claude.com/docs/en/api/overview#pagination) helpers. See the [List Files API reference](https://platform.claude.com/docs/en/api/files/list).

<CodeGroup>
  ```bash cURL
  curl https://api.anthropic.com/v1/files \
    -H "x-api-key: $ANTHROPIC_API_KEY" \
    -H "anthropic-version: 2026-10-21"
  ```

  ```bash CLI
  # List commands auto-paginate, so --max-items limits the total
  ant files list --max-items 10
  ```

  ```python Python
  import anthropic

  client = anthropic.Anthropic()
  files = client.files.list()
  print(files)
  ```

  ```typescript TypeScript
  const client = new Anthropic();
  const files = await client.files.list();
  console.log(files);
  ```

  ```csharp C#
  AnthropicClient client = new();

  var files = await client.Files.List();
  Console.WriteLine(files);
  ```

  ```go Go
  client := anthropic.NewClient()

  files, err := client.Files.List(context.TODO(), anthropic.FileListParams{})
  if err != nil {
  	log.Fatal(err)
  }
  fmt.Println(files)
  ```

  ```java Java
  import com.anthropic.models.files.FileListPage;

  void main() {
      AnthropicClient client = AnthropicOkHttpClient.fromEnv();

      FileListPage files = client.files().list();
      IO.println(files);
  }
  ```

  ```php PHP
  $client = new Client();

  $files = $client->files->list();
  echo $files;
  ```

  ```ruby Ruby
  client = Anthropic::Client.new

  files = client.files.list
  puts files
  ```

  ```rust Rust
  let client = Client::from_env()?;

  let files = client.files().list(FileListParams::new()).await?;
  println!("{files:#?}");
  ```
</CodeGroup>
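
If you call the endpoint without an SDK, you follow the cursor yourself. The following sketch assumes that each response has a `data` array, that `next_page` is `null` on the last page, and that `limit` can be sent along with `page`. `get_json` and `iter_files` are hypothetical helper names.

```python
import json
import os
import urllib.request
from collections.abc import Callable, Iterator
from urllib.parse import urlencode

FILES_URL = "https://api.anthropic.com/v1/files"


def get_json(url: str) -> dict:
    """Hypothetical helper: send an authenticated GET and decode the JSON body."""
    headers = {
        "x-api-key": os.environ["ANTHROPIC_API_KEY"],
        "anthropic-version": "2026-10-21",
    }
    request = urllib.request.Request(url, headers=headers)
    with urllib.request.urlopen(request) as response:
        return json.load(response)


def iter_files(fetch: Callable[[str], dict] = get_json, limit: int = 1000) -> Iterator[dict]:
    """Hypothetical helper: yield every file by following next_page."""
    params: dict[str, object] = {"limit": limit}
    while True:
        body = fetch(f"{FILES_URL}?{urlencode(params)}")
        yield from body["data"]
        cursor = body.get("next_page")
        if cursor is None:  # Assumption: a null cursor marks the last page
            return
        params["page"] = cursor
```

Because `iter_files` is a generator, it requests a page only when your loop reaches it, so breaking out early avoids the remaining requests.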

To check a known set of files in one request instead of paging, pass up to 100 file IDs as `ids[]` query parameters. An `ids[]` request differs from a paged list in three ways:

* You can’t combine `ids[]` with `page` or `limit`.
* The response is always a single page (`next_page` is `null`).
* If an ID doesn’t resolve to a file in your workspace, the API leaves that ID out of `data` without returning an error. To find the IDs that the API left out, compare the returned IDs against the requested IDs.
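
That comparison can be sketched as follows, with longer lists split into batches of 100. `find_missing_ids` is a hypothetical helper, and `fetch` is assumed to be any function that sends an authenticated GET request to a URL and returns the decoded JSON. The sketch also assumes that the API accepts the percent-encoded parameter name (`ids%5B%5D`) that `urlencode` produces.

```python
from collections.abc import Callable
from urllib.parse import urlencode

FILES_URL = "https://api.anthropic.com/v1/files"
MAX_IDS_PER_REQUEST = 100


def find_missing_ids(file_ids: list[str], fetch: Callable[[str], dict]) -> list[str]:
    """Hypothetical helper: return the requested IDs that the API left out."""
    found: set[str] = set()
    for start in range(0, len(file_ids), MAX_IDS_PER_REQUEST):
        batch = file_ids[start : start + MAX_IDS_PER_REQUEST]
        # Repeat ids[] once per ID, and send neither page nor limit.
        query = urlencode([("ids[]", file_id) for file_id in batch])
        body = fetch(f"{FILES_URL}?{query}")
        found.update(item["id"] for item in body["data"])
    # Preserve the caller's order in the result.
    return [file_id for file_id in file_ids if file_id not in found]
```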

#### Get file metadata

Retrieve information about a specific file:

<CodeGroup>
  ```bash cURL
  curl "https://api.anthropic.com/v1/files/$FILE_ID" \
    -H "x-api-key: $ANTHROPIC_API_KEY" \
    -H "anthropic-version: 2026-10-21"
  ```

  ```bash CLI
  ant files retrieve-metadata --file-id "$FILE_ID"
  ```

  ```python Python
  file = client.files.retrieve_metadata(file_id)
  print(file)
  ```

  ```typescript TypeScript
  const file = await client.files.retrieveMetadata(uploaded.id);
  console.log(file);
  ```

  ```csharp C#
  var file = await client.Files.RetrieveMetadata(fileId);
  Console.WriteLine(file);
  ```

  ```go Go
  metadata, err := client.Files.GetMetadata(context.TODO(), fileID, anthropic.FileGetMetadataParams{})
  if err != nil {
  	log.Fatal(err)
  }

  fmt.Println(metadata)
  ```

  ```java Java
  FileMetadata metadata = client.files().retrieveMetadata(fileId);

  IO.println(metadata);
  ```

  ```php PHP
  $file = $client->files->retrieveMetadata($fileId);
  echo $file;
  ```

  ```ruby Ruby
  file = client.files.retrieve_metadata(file_id)
  puts file
  ```

  ```rust Rust
  let file = client.files().retrieve_metadata(&file_id).await?;
  println!("{file:#?}");
  ```
</CodeGroup>

#### Delete a file

Delete a file from your workspace:

<CodeGroup>
  ```bash cURL
  curl -X DELETE "https://api.anthropic.com/v1/files/$FILE_ID" \
    -H "x-api-key: $ANTHROPIC_API_KEY" \
    -H "anthropic-version: 2026-10-21"
  ```

  ```bash CLI
  ant files delete --file-id "$FILE_ID"
  ```

  ```python Python
  client.files.delete(file_id)
  ```

  ```typescript TypeScript
  await client.files.delete(uploaded.id);
  ```

  ```csharp C#
  await client.Files.Delete(fileId);
  ```

  ```go Go
  _, err = client.Files.Delete(context.TODO(), fileID, anthropic.FileDeleteParams{})
  if err != nil {
  	log.Fatal(err)
  }
  ```

  ```java Java
  client.files().delete(fileId);
  ```

  ```php PHP
  $client->files->delete($fileId);
  ```

  ```ruby Ruby
  client.files.delete(file_id)
  ```

  ```rust Rust
  client.files().delete(&file_id).await?;
  ```
</CodeGroup>

### Downloading a file

Download files that [skills](https://platform.claude.com/docs/en/build-with-claude/skills-guide) or the [code execution tool](https://platform.claude.com/docs/en/agents-and-tools/tool-use/code-execution-tool) created. Files you upload cannot be downloaded. The `file_id` of a generated file appears in the [`bash_code_execution_tool_result` content block](https://platform.claude.com/docs/en/agents-and-tools/tool-use/code-execution-tool#retrieve-generated-files) of the Messages response that created the file. Use that `file_id` in the download request:

<CodeGroup>
  ```bash cURL
  curl -X GET "https://api.anthropic.com/v1/files/$FILE_ID/content" \
    -H "x-api-key: $ANTHROPIC_API_KEY" \
    -H "anthropic-version: 2026-10-21" \
    -o downloaded_file.txt
  ```

  ```bash CLI
  ant files download --file-id "$FILE_ID" --output downloaded_file.txt
  ```

  ```python Python
  file_content = client.files.download(file_id)

  file_content.write_to_file("downloaded_file.txt")
  ```

  ```typescript TypeScript
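  import { writeFile } from "node:fs/promises";

  // fileId is the ID of a generated file, not of a file you uploaded
  const content = await client.files.download(fileId);

  await writeFile("downloaded_file.txt", content.body!);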
  ```

  ```csharp C#
  using var fileContent = await client.Files.Download(fileId);
  await using var source = await fileContent.ReadAsStream();
  await using var destination = File.Create("downloaded_file.txt");
  await source.CopyToAsync(destination);
  ```

  ```go Go
  func downloadFile(client anthropic.Client, fileID string) error {
  	resp, err := client.Files.Download(context.TODO(), fileID, anthropic.FileDownloadParams{})
  	if err != nil {
  		return err
  	}
  	defer resp.Body.Close()

  	out, err := os.Create("downloaded_file.txt")
  	if err != nil {
  		return err
  	}
  	defer out.Close()

  	_, err = io.Copy(out, resp.Body)
  	return err
  }
  ```

  ```java Java
  try (HttpResponse response = client.files().download(fileId)) {
      try (InputStream body = response.body()) {
          Files.copy(body, Path.of("downloaded_file.txt"),
              StandardCopyOption.REPLACE_EXISTING);
      }
  }
  ```

  ```php PHP
  $fileContent = $client->files->download($fileId);

  file_put_contents('downloaded_file.txt', $fileContent);
  ```

  ```ruby Ruby
  file_content = client.files.download(file_id)

  IO.copy_stream(file_content, "downloaded_file.txt")
  ```

  ```rust Rust
  let file_content = client.files().download(&file_id).await?;

  file_content.save_to("downloaded_file.txt").await?;
  ```
</CodeGroup>
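
The examples above assume that you already have the generated file’s ID. This sketch collects those IDs from a Messages response that has been decoded into a dictionary. `generated_file_ids` is a hypothetical helper, and the nesting it walks (the block’s `content` object holding a `content` list of outputs with a `file_id`) is an assumption to check against the code execution tool documentation.

```python
def generated_file_ids(message: dict) -> list[str]:
    """Hypothetical helper: collect IDs of files that code execution created."""
    file_ids = []
    for block in message["content"]:
        if block.get("type") != "bash_code_execution_tool_result":
            continue
        # Assumption: outputs are nested at block["content"]["content"].
        # A result without that list (such as an error) contributes nothing.
        result = block.get("content") or {}
        for output in result.get("content", []):
            if "file_id" in output:
                file_ids.append(output["file_id"])
    return file_ids
```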

<Note>
  A file is downloadable only when its metadata shows `"downloadable": true`, which is the case for files created by skills or the code execution tool. Downloading a file you uploaded returns a 400 error.
</Note>
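
To avoid that error, you can check the metadata before you download. A minimal sketch that combines the Python metadata and download calls shown on this page, assuming `client` is an `anthropic.Anthropic()` instance and that the metadata object exposes `downloadable` and `filename` as attributes. `download_if_allowed` is a hypothetical helper name.

```python
from pathlib import Path


def download_if_allowed(client, file_id: str, directory: str) -> Path:
    """Hypothetical helper: download a generated file under its own name."""
    metadata = client.files.retrieve_metadata(file_id)
    # Assumption: SDK attributes mirror the JSON field names.
    if not metadata.downloadable:
        raise ValueError(f"{file_id} is not downloadable")

    # Keep only the final path component of the reported filename.
    destination = Path(directory) / Path(metadata.filename).name
    client.files.download(file_id).write_to_file(destination)
    return destination
```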

On the Claude API, supported image, video, and audio files that Claude produces with the code execution tool, including files created by skills, carry signed C2PA Content Credentials when you download them. See [Content Credentials on generated files](https://platform.claude.com/docs/en/agents-and-tools/tool-use/code-execution-tool#content-credentials-on-generated-files) for what the credential contains and how to verify it.

## File storage and limits

### Storage limits

* **Maximum file size:** 500 MB for each file
* **Total storage:** 1 TB for each organization
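
A local size check can reject an oversized file before you spend time uploading it. This sketch assumes that 500 MB means 500,000,000 bytes, the smaller of the decimal and binary readings. `check_upload_size` is a hypothetical helper, and it does not check the organization-wide storage limit.

```python
import os

# Assumption: decimal megabytes, the more conservative reading of 500 MB
MAX_FILE_BYTES = 500 * 1000 * 1000


def check_upload_size(path: str, max_bytes: int = MAX_FILE_BYTES) -> int:
    """Hypothetical helper: return the file size, or raise if it is too large."""
    size = os.path.getsize(path)
    if size > max_bytes:
        raise ValueError(f"{path} is {size} bytes; the limit is {max_bytes}")
    return size
```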

### File lifecycle

* Files are scoped to the workspace they were uploaded in. Any request in the same workspace can reference them; never accept file IDs from untrusted sources (see the [workspace access warning](https://platform.claude.com/docs/en/build-with-claude/files#workspace-scoped-access)).
* Files cannot be modified or renamed after upload. To change a file’s content, upload a new file and delete the old one.
* Files persist until you delete them with the `DELETE /v1/files/{file_id}` endpoint or they reach their `expires_at`.
* Deleted files cannot be recovered.
* Deleted files become inaccessible through the API shortly after deletion, but they may persist in active Messages API calls and associated tool uses.
* Files you delete are removed in accordance with Anthropic’s [data retention policy](https://privacy.claude.com/en/articles/7996866-how-long-do-you-store-my-organization-s-data).
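
Because files are immutable and deletion is permanent, the order of steps matters when you change a file’s content. One possible ordering is sketched here. The function and all three callables are hypothetical placeholders for your own upload call, your application’s record update, and your delete call.

```python
from typing import Callable


def replace_file(
    old_file_id: str,
    upload: Callable[[], str],
    update_references: Callable[[str, str], None],
    delete: Callable[[str], None],
) -> str:
    """Hypothetical helper: swap in new content and return the new file ID."""
    # Upload first. If this raises, the old file is still intact.
    new_file_id = upload()
    # Point your own stored records at the new ID before removing the old file.
    update_references(old_file_id, new_file_id)
    # Delete last, because deleted files cannot be recovered.
    delete(old_file_id)
    return new_file_id
```

With this ordering, a failure partway through leaves an extra file to clean up rather than a reference to a file that no longer exists.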

### File expiration

To have a file expire automatically, include an [`expires_in_seconds`](https://platform.claude.com/docs/en/api/files/upload#upload.expires_in_seconds) form field when you upload it. The value is an integer number of seconds between 3,600 (1 hour) and 7,776,000 (90 days). The resulting [`expires_at`](https://platform.claude.com/docs/en/api/files#file_metadata.expires_at) timestamp (RFC 3339) appears on every file response and is `null` for files uploaded without an expiration. Expiration is set once at upload and cannot be changed.
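
Because you can’t change the value later, it can help to validate it before uploading. This sketch converts a duration into the form field. The helper name is hypothetical, and it assumes both bounds are inclusive.

```python
from datetime import timedelta

MIN_EXPIRES_IN_SECONDS = 3_600  # 1 hour
MAX_EXPIRES_IN_SECONDS = 7_776_000  # 90 days


def expiration_form_field(lifetime: timedelta) -> dict:
    """Hypothetical helper: build the expires_in_seconds form field."""
    # The API takes whole seconds, so drop any fractional part.
    seconds = int(lifetime.total_seconds())
    # Assumption: both bounds are inclusive.
    if not MIN_EXPIRES_IN_SECONDS <= seconds <= MAX_EXPIRES_IN_SECONDS:
        raise ValueError(f"expires_in_seconds out of range: {seconds}")
    # Form field values are sent as text.
    return {"expires_in_seconds": str(seconds)}


print(expiration_form_field(timedelta(days=7)))  # {'expires_in_seconds': '604800'}
```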

When a file reaches its `expires_at`:

* Downloading its content (`GET /v1/files/{file_id}/content`) returns a 404 error.
* A Messages request that references the file fails before inference.
* Its metadata (`GET /v1/files/{file_id}`) remains readable for up to 30 days, with `expires_at` in the past.
* It continues to appear in list responses during that window; compare `expires_at` to the current time to filter expired files.

Deleting an expired file with `DELETE /v1/files/{file_id}` removes its metadata immediately instead of waiting for the 30-day window to elapse.
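
Because expired files stay in list responses during that window, you may want to filter them on the client. A minimal sketch, assuming each file is a parsed JSON object (the helper names are hypothetical):

```python
from datetime import datetime, timezone
from typing import Optional


def is_expired(file: dict, now: Optional[datetime] = None) -> bool:
    """Hypothetical helper: True if the file's expires_at has passed."""
    expires_at = file.get("expires_at")
    if expires_at is None:
        return False  # null means the file has no expiration
    # Before Python 3.11, fromisoformat doesn't accept a trailing "Z".
    deadline = datetime.fromisoformat(expires_at.replace("Z", "+00:00"))
    # Compare timezone-aware values; default to the current UTC time.
    return deadline <= (now or datetime.now(timezone.utc))


def active_files(files: list, now: Optional[datetime] = None) -> list:
    """Hypothetical helper: keep only files that have not expired."""
    return [file for file in files if not is_expired(file, now)]
```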

<Note>
  Expiration is a lifecycle feature, not a guaranteed-deletion control. After `expires_at`, file content is no longer retrievable through the API and no longer counts toward your storage quota. The underlying content may be retained for a limited period for safety review before permanent deletion, and file metadata remains visible for up to 30 days after expiration. To delete a file before its scheduled expiration, use `DELETE /v1/files/{file_id}`.
</Note>

### Audit logging

Where you audit Files API requests depends on how you make them.

When your organization’s [Compliance API](https://platform.claude.com/docs/en/manage-claude/compliance-api) is on, its [Activity Feed](https://platform.claude.com/docs/en/manage-claude/compliance-activity-feed) records these operations from the Claude Console, a [CLI sign-in](https://platform.claude.com/docs/en/manage-claude/authentication#sign-in-with-the-cli), or a [Developer API key](https://platform.claude.com/docs/en/manage-claude/api-keys):

| Operation | Request | Activity type |
| ----- | ----- | ----- |
| Upload | `POST /v1/files` | `platform_file_uploaded` |
| Content download | `GET /v1/files/{file_id}/content` | `platform_file_content_downloaded` |
| Deletion | `DELETE /v1/files/{file_id}` | `platform_file_deleted` |

The Activity Feed doesn’t record file listing or metadata retrieval. It also doesn’t record operations that occur while the Compliance API is off, and you can’t recover those records later. Turn the Compliance API on before you rely on this audit trail. [Set up the Compliance API](https://platform.claude.com/docs/en/manage-claude/compliance-api-access) explains who can turn it on.
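
If you reconcile your own request logs against the Activity Feed, you need to know which requests should have a matching record. This sketch encodes the table above as a lookup. The function name is hypothetical, and it assumes the path has no query string.

```python
import re
from typing import Optional

# (HTTP method, path pattern, activity type) for each recorded operation.
RECORDED_OPERATIONS = [
    ("POST", re.compile(r"/v1/files"), "platform_file_uploaded"),
    ("GET", re.compile(r"/v1/files/[^/]+/content"), "platform_file_content_downloaded"),
    ("DELETE", re.compile(r"/v1/files/[^/]+"), "platform_file_deleted"),
]


def expected_activity_type(method: str, path: str) -> Optional[str]:
    """Hypothetical helper: the activity type a request maps to, if any."""
    # Assumption: path has already had its query string removed.
    for recorded_method, pattern, activity_type in RECORDED_OPERATIONS:
        if method == recorded_method and pattern.fullmatch(path):
            return activity_type
    return None  # listing and metadata retrieval are not recorded
```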

On the following platforms, turn on the cloud provider’s logs to audit Files API requests:

* **[Claude Platform on AWS](https://platform.claude.com/docs/en/build-with-claude/claude-platform-on-aws#monitoring-and-logging):** AWS CloudTrail data events.
* **[Claude Models on Google Cloud (Anthropic managed)](https://platform.claude.com/docs/en/build-with-claude/claude-models-on-google-cloud/anthropic-managed#monitoring-and-logging):** Data Access logs in Cloud Audit Logs. These logs can miss actions in the Claude Console. For those, turn on the Compliance API and use its Activity Feed.

## Migrate from `files-api-2025-04-14`

The Files API is out of beta and needs no beta header. Migrating off `files-api-2025-04-14` is optional: requests that send it still succeed and still return the beta response shapes, so an existing integration keeps working until you change it. Removing the header switches those requests to the shapes documented on this page:

| Behavior | With `files-api-2025-04-14` | Without the header |
| ----- | ----- | ----- |
| List response | `{ data, has_more, first_id, last_id }` | `{ data, next_page }`; pass `next_page` back as the `page` query parameter |
| List cursors | `before_id`, `after_id` | `page`, or up to 100 `ids[]` (`before_id` and `after_id` return a 400 error) |
| `expires_at` on file objects | Not returned | Always present; `null` when the file has no expiration |
| `Content-Type` on the uploaded file part | Required | Optional; the type is detected when omitted |
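
The `ids[]` parameter accepts at most 100 values, so a longer list needs several requests. The following sketch splits a list of IDs into query strings for `GET /v1/files`. The helper name is hypothetical, and it assumes `ids[]` is sent as a repeated query parameter.

```python
from urllib.parse import urlencode

MAX_IDS_PER_REQUEST = 100


def ids_query_strings(file_ids: list) -> list:
    """Hypothetical helper: one query string for each batch of up to 100 IDs."""
    queries = []
    for start in range(0, len(file_ids), MAX_IDS_PER_REQUEST):
        batch = file_ids[start : start + MAX_IDS_PER_REQUEST]
        # Assumption: ids[] is repeated once for each ID.
        # urlencode percent-encodes the brackets.
        queries.append(urlencode([("ids[]", file_id) for file_id in batch]))
    return queries
```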

To migrate:

1. **Remove the beta header.** Drop `anthropic-beta: files-api-2025-04-14` from your requests. With the SDK, call `client.files` (C#, Go: `client.Files`; Java, Rust: `client.files()`; PHP: `$client->files`) instead of `client.beta.files` (C#, Go: `client.Beta.Files`; Java, Rust: `client.beta().files()`; PHP: `$client->beta->files`). Staying on the beta namespace removes the header only on the [SDK releases that no longer send it](https://platform.claude.com/docs/en/build-with-claude/files#sdk-beta-namespace). Earlier releases send it from the beta namespace even when you pass no beta names.
2. **Update pagination.** Replace `after_id`/`before_id` loops with the `page`/`next_page` cursor, or use the SDK auto-pagination helpers shown in [Managing files](https://platform.claude.com/docs/en/build-with-claude/files#managing-files).
3. **Read `expires_at`.** The field appears only without the header; `null` means the file has no expiration (see [File expiration](https://platform.claude.com/docs/en/build-with-claude/files#file-expiration)).
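
If you paginate by hand, the updated loop from step 2 can be sketched as follows. The `list_page` callable is a hypothetical stand-in for your `GET /v1/files` call, and `next_page` is `null` on the last page.

```python
from typing import Callable, Iterator


def iter_files(list_page: Callable[[dict], dict]) -> Iterator[dict]:
    """Hypothetical helper: yield every file across all list pages."""
    params = {}  # the first request sends no cursor
    while True:
        # list_page takes query parameters and returns the parsed response.
        response = list_page(params)
        yield from response["data"]
        next_page = response.get("next_page")
        # A null next_page marks the last page.
        if not next_page:
            return
        # Pass the cursor back unchanged as the page query parameter.
        params = {"page": next_page}
```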

### SDK beta namespace

The SDK offers the Files API in two namespaces. This page uses the stable namespace, and Files features that are in beta use the beta namespace.

Starting with the release listed for your SDK in the following table, the beta namespace differs from earlier releases in two ways:

* It no longer sends `files-api-2025-04-14`.
* It returns the same shapes as the stable namespace but under `Beta`-prefixed type names.

The table also gives each SDK’s namespace names and where you pass beta names in the beta namespace:

| SDK | Stable namespace | Beta namespace | Beta namespace changed in | Betas go in |
| ----- | ----- | ----- | ----- | ----- |
| Python | `client.files` | `client.beta.files` | 1.2.0 | `betas` |
| TypeScript | `client.files` | `client.beta.files` | 0.122.0 | `betas` |
| C# | `client.Files` | `client.Beta.Files` | 12.44.0 | `Betas` |
| Go | `client.Files` | `client.Beta.Files` | 1.68.0 | `Betas` |
| Java | `client.files()` | `client.beta().files()` | 2.59.0 | `.addBeta()` |
| PHP | `$client->files` | `$client->beta->files` (classes in `Anthropic\Beta`) | 0.45.0 | `betas` |
| Ruby | `client.files` | `client.beta.files` | 1.67.0 | `betas` |
| Rust | `client.files()` | `client.beta().files()` | 0.1.0, the first release | `.add_beta()` |

For a Files feature that’s in beta, use the beta namespace and pass the feature’s beta as the table shows. For example, under a Managed Agents beta header, `scope_id` limits a file list to the files of one session. To use `scope_id`, see [Listing and downloading session files](https://platform.claude.com/docs/en/managed-agents/files#listing-and-downloading-session-files).

In releases earlier than the one listed for your SDK, the beta namespace’s types match the shapes that `files-api-2025-04-14` returns. If you depend on those types, stay on an earlier release until you migrate off them.
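
To find out which side of the change a pinned SDK version is on, compare the version numerically against the table. A minimal sketch, assuming plain `major.minor.patch` versions with no pre-release suffix (the function name and dictionary keys are hypothetical):

```python
# First release of each SDK whose beta namespace stops sending the header.
BETA_NAMESPACE_CHANGED_IN = {
    "python": (1, 2, 0),
    "typescript": (0, 122, 0),
    "csharp": (12, 44, 0),
    "go": (1, 68, 0),
    "java": (2, 59, 0),
    "php": (0, 45, 0),
    "ruby": (1, 67, 0),
    "rust": (0, 1, 0),
}


def beta_namespace_sends_files_header(sdk: str, version: str) -> bool:
    """Hypothetical helper: True if the release still sends files-api-2025-04-14."""
    # Assumption: version looks like "1.2.0", with no pre-release suffix.
    parsed = tuple(int(part) for part in version.split("."))
    return parsed < BETA_NAMESPACE_CHANGED_IN[sdk]
```

Comparing integer tuples avoids a common mistake: as strings, `"1.10.0"` sorts before `"1.2.0"`, even though it is the later release.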

Requests that carry `anthropic-beta: managed-agents-2026-04-01` without `files-api-2025-04-14` receive the shapes on this page, with one compatibility exception on `GET /v1/files`: `before_id` and `after_id` are still accepted (but can’t be combined with `page` or `ids[]`), and the list response includes `has_more`, `first_id`, and `last_id` alongside `next_page`. Later Managed Agents beta versions receive the shapes on this page without this exception.
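
Taken together, these rules give three possible list response shapes. The following sketch summarizes them as a function of the beta names a request sends. The function name is hypothetical, and it assumes no other beta changes the list shape.

```python
def list_response_fields(betas: set) -> set:
    """Hypothetical helper: top-level fields expected from GET /v1/files."""
    legacy_cursor_fields = {"has_more", "first_id", "last_id"}
    # The Files beta header keeps the beta shape, which has no next_page.
    if "files-api-2025-04-14" in betas:
        return {"data"} | legacy_cursor_fields
    # This Managed Agents version returns both sets of cursor fields.
    if "managed-agents-2026-04-01" in betas:
        return {"data", "next_page"} | legacy_cursor_fields
    # Assumption: any other combination returns the stable shape.
    return {"data", "next_page"}
```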

## Error handling

Common errors when using the Files API include:

* **File not found (404):** The specified `file_id` doesn’t exist or you don’t have access to it.
* **Invalid file type (400):** The file type doesn’t match the content block type (for example, using an image file in a document block).
* **Not downloadable (400):** Files you upload have `"downloadable": false` and cannot be downloaded. Only files created by skills or the code execution tool can be downloaded.
* **Exceeds context window size (400):** The file is larger than the context window size (for example, using a 500 MB plain text file in a `/v1/messages` request).
* **Invalid file name (400):** The file name doesn’t meet the length requirements (1–255 characters) or contains forbidden characters (`<`, `>`, `:`, `"`, `|`, `?`, `*`, `\`, `/`, or the control characters at Unicode code points 0–31).
* **File too large (413):** The file exceeds the 500 MB limit.
* **Storage limit exceeded (400):** Your organization has reached the 1 TB storage limit.

For example, a file-not-found error returns a response body like this one:

```json Output
{
  "type": "error",
  "error": {
    "type": "not_found_error",
    "message": "File `file_011CNha8iCJcU1wXNR6q4V8w` not found."
  },
  "request_id": "req_011CQFYcrRp7mCHLDsAYT8Qt"
}
```
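
You can catch the file name and file size errors before uploading. This sketch checks the rules listed above on the client. The helper name is hypothetical; it reads 500 MB as 500,000,000 bytes, the stricter interpretation.

```python
FORBIDDEN_CHARACTERS = set('<>:"|?*\\/')
MAX_FILE_BYTES = 500 * 1000 * 1000


def upload_problems(file_name: str, size_bytes: int) -> list:
    """Hypothetical helper: list the reasons an upload would likely be rejected."""
    problems = []
    if not 1 <= len(file_name) <= 255:
        problems.append("file name must be 1 to 255 characters")
    # ord(ch) < 32 covers the control characters at code points 0 to 31.
    if any(ch in FORBIDDEN_CHARACTERS or ord(ch) < 32 for ch in file_name):
        problems.append("file name contains a forbidden character")
    if size_bytes > MAX_FILE_BYTES:
        problems.append("file exceeds the 500 MB limit")
    return problems
```

An empty list doesn’t guarantee success, so still handle error responses such as the storage limit error.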

## Usage and billing

The following Files API operations are free:

* Uploading files
* Downloading files
* Listing files
* Getting file metadata
* Deleting files

File content used in Messages requests is priced as input tokens.

### Rate limits

File-related API calls are limited to approximately 500 requests per minute. To request a higher limit, [contact sales](mailto:sales@anthropic.com).
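
At 500 requests per minute, calls average one every 0.12 seconds (60 / 500). For bulk jobs, one option is to space requests evenly on the client. The `Pacer` class here is a hypothetical single-threaded sketch, and its default of 450 requests per minute is an assumed safety margin, not a documented value.

```python
import time


class Pacer:
    """Hypothetical helper: space calls evenly to stay under a per-minute rate."""

    def __init__(self, per_minute=450, clock=time.monotonic, sleep=time.sleep):
        # Assumption: 450 leaves headroom below the approximate limit of 500.
        self._interval = 60.0 / per_minute
        self._clock = clock
        self._sleep = sleep
        self._next_slot = clock()  # the first call may proceed immediately

    def wait(self) -> None:
        """Block until the next request slot, then reserve the one after it."""
        now = self._clock()
        if now < self._next_slot:
            self._sleep(self._next_slot - now)
            now = self._next_slot
        self._next_slot = now + self._interval
```

Call `wait()` before each file request. The pacer only sees calls from its own process, so lower `per_minute` if several workers send file requests at the same time.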

## Next steps

<CardGroup cols={3}>
  <Card title="PDF support" icon="file" href="https://platform.claude.com/docs/en/build-with-claude/pdf-support">
    Process PDFs with Claude. Extract text, analyze charts, and understand visual content from your documents.
  </Card>

  <Card title="Code execution tool" icon="terminal" href="https://platform.claude.com/docs/en/agents-and-tools/tool-use/code-execution-tool">
    Run Python and Bash code in a sandboxed container to analyze data, generate files, and iterate on solutions.
  </Card>

  <Card title="Vision" icon="image" href="https://platform.claude.com/docs/en/build-with-claude/vision">
    Process and analyze visual input and generate text and code from images.
  </Card>
</CardGroup>

## Availability

The Files API is available on every model.

### API support

* **[Messages API](https://platform.claude.com/docs/en/build-with-claude/working-with-messages)**: Refer to an uploaded file by its `file_id` in a `document`, `image`, or `container_upload` block.
* **[Managed Agents](https://platform.claude.com/docs/en/managed-agents/overview)**: Mount uploaded files in the session’s sandbox as session resources (read-only, under `/mnt/session/uploads`), or refer to a `file_id` in an `image` or `document` block of a `user.message` event. Files the agent writes to `/mnt/session/outputs/` can be downloaded with the Files API.

#### Claude API, [Claude Platform on AWS](https://platform.claude.com/docs/en/build-with-claude/claude-platform-on-aws), [Claude Models on Google Cloud (Anthropic managed)](https://platform.claude.com/docs/en/build-with-claude/claude-models-on-google-cloud/anthropic-managed)

| API | Status | Models |
| ----- | ----- | ----- |
| [Messages API](https://platform.claude.com/docs/en/build-with-claude/working-with-messages) | Available | [All models](https://platform.claude.com/docs/en/models/overview) |
| [Managed Agents](https://platform.claude.com/docs/en/managed-agents/overview) | Available | All models |

#### [Microsoft Foundry (hosted on Anthropic)](https://platform.claude.com/docs/en/build-with-claude/claude-in-microsoft-foundry)

| API | Status | Models |
| ----- | ----- | ----- |
| [Messages API](https://platform.claude.com/docs/en/build-with-claude/working-with-messages) | Available | All models |

### Data handling

[Data handling overview](https://platform.claude.com/docs/en/manage-claude/api-and-data-retention#feature-eligibility)

| Item | Zero data retention | HIPAA |
| ----- | ----- | ----- |
| Status | Not eligible | Not eligible |
| Details | Files are retained until you explicitly delete them or they reach their configured expiration. [Learn more](https://platform.claude.com/docs/en/build-with-claude/files#data-retention) | None |

Applicable endpoints:

* `/v1/files`