---
title: PDF support
url: https://platform.claude.com/docs/en/build-with-claude/pdf-support
description: "Process PDFs with Claude: extract text, analyze charts, and understand visual content from your documents."
featureMetadata:
  status: stable
  zdr:
    eligibility: eligible
    note: Restrictions apply to [Covered Models](https://platform.claude.com/docs/en/manage-claude/api-and-data-retention#model-specific-data-retention-requirements).
  supportedModels:
    - claude-fable-5-2
    - claude-mythos-5-2
    - claude-fable-5-1
    - claude-mythos-5-1
    - claude-fable-5
    - claude-mythos-5
    - claude-mythos-preview
    - claude-opus-5-6
    - claude-opus-5-5
    - claude-opus-5
    - claude-sonnet-5-6
    - claude-sonnet-5-5
    - claude-sonnet-5
    - claude-haiku-5-5
    - claude-haiku-4-5-20251001
    - claude-opus-4-8
    - claude-opus-4-7
    - claude-opus-4-6
    - claude-sonnet-4-6
    - claude-opus-4-5-20251101
  supportedPlatforms:
    Claude API: stable
    Amazon Bedrock:
      availability: stable
      note: Base64 sources only.
    Amazon Bedrock (bedrock-runtime):
      availability: stable
      note: Base64 sources only.
    Claude Platform on AWS: stable
    Claude Models on Google Cloud (Anthropic managed): stable
    Claude Models on Google Cloud (Google managed):
      availability: stable
      note: Base64 sources only.
    Microsoft Foundry:
      availability: stable
      note: "`file_id` sources need a Hosted on Anthropic deployment."
---

You can ask Claude about any text, pictures, charts, and tables in PDFs you provide. Example use cases include:

* Analyzing financial reports and interpreting their charts and tables
* Extracting key information from legal documents
* Helping with document translation
* Converting document information into structured formats

## Before you start

### Check PDF requirements

Claude works with any standard PDF. Make sure your request meets these size, page, and format requirements:

| Requirement | Limit |
| ----- | ----- |
| Maximum request size | 128 MB on the first-party Claude API (varies by platform; see [request size limits](https://platform.claude.com/docs/en/api/overview#request-size-limits)) |
| Maximum pages per request | 600 (100 when the request’s context window is under 1M tokens) |
| Format | Standard PDF (no password protection or encryption) |

The size and page limits apply to the entire request payload, including any other content sent alongside the PDFs. For large PDFs, consider uploading them with the [Files API](https://platform.claude.com/docs/en/build-with-claude/files) and referencing them by `file_id` to keep request payloads small.
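
Because the limits cover the whole request, it can help to check the totals before sending. The following minimal sketch assumes the first-party Claude API, PDFs sent as base64 data (which encodes every 3 bytes as 4 characters), and a decimal reading of 128 MB. The helper names are hypothetical, and you supply the page counts yourself.

```python
# Assumption: 128 MB is read as decimal megabytes, the more conservative reading.
MAX_REQUEST_BYTES = 128_000_000


def base64_size(raw_bytes: int) -> int:
    """Return the length of the padded base64 encoding of raw_bytes bytes."""
    return 4 * ((raw_bytes + 2) // 3)


def check_pdf_request(
    pdfs: list[tuple[int, int]], context_window: int, other_bytes: int = 0
) -> list[str]:
    """Hypothetical pre-flight check. Each PDF is a (size_in_bytes, page_count) pair."""
    max_pages = 600 if context_window >= 1_000_000 else 100
    total_pages = sum(pages for _, pages in pdfs)
    # other_bytes approximates the prompt text, other blocks, and JSON overhead.
    total_bytes = other_bytes + sum(base64_size(size) for size, _ in pdfs)

    problems = []
    if total_bytes > MAX_REQUEST_BYTES:
        problems.append(f"about {total_bytes} bytes; limit is {MAX_REQUEST_BYTES}")
    if total_pages > max_pages:
        problems.append(f"{total_pages} pages; limit is {max_pages}")
    return problems


# Two 50 MB, 60-page PDFs in one request with a 200K-token context window
problems = check_pdf_request([(50_000_000, 60), (50_000_000, 60)], 200_000)
for problem in problems:
    print(problem)
# about 133333336 bytes; limit is 128000000
# 120 pages; limit is 100
```

Each file in this example fits on its own, but the combined request exceeds both limits.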

<Tip>
  Dense PDFs (many small-font pages, complex tables, or heavy graphics) can fill the context window before they reach the page limit. Requests with large PDFs can also fail below the page limit, even when you use the Files API. In either case, try splitting the document into sections. Because each page is processed as an image, downsampling embedded images can also help with large files.
</Tip>
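
One way to split a dense document is to cap each section by both the page limit and a token budget. This sketch only plans the page ranges; extracting those pages needs a PDF library of your choice. The function name, the token budget, and the tokens-per-page figure are illustrative assumptions, so measure the real cost of your pages from the `usage` field of a test request.

```python
def plan_sections(
    total_pages: int, page_limit: int, token_budget: int, tokens_per_page: int
) -> list[tuple[int, int]]:
    """Hypothetical planner that returns inclusive, 1-indexed (first, last) page ranges."""
    # Use whichever constraint allows fewer pages per request.
    pages_per_section = min(page_limit, token_budget // tokens_per_page)
    if pages_per_section < 1:
        raise ValueError("A single page exceeds the token budget.")
    return [
        (first, min(first + pages_per_section - 1, total_pages))
        for first in range(1, total_pages + 1, pages_per_section)
    ]


# Assumed figures: a 150,000-token budget and 3,000 tokens per page
sections = plan_sections(250, 100, 150_000, 3_000)
print(sections)
# [(1, 50), (51, 100), (101, 150), (151, 200), (201, 250)]
```

With these assumed figures, the token budget (50 pages) is tighter than the page limit (100 pages), so it sets the section size.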

Because PDF support relies on Claude’s vision capabilities, it is subject to the same [limitations and considerations](https://platform.claude.com/docs/en/build-with-claude/vision#limitations) as other vision tasks.

### Supported platforms and models

All [active models](https://platform.claude.com/docs/en/models/overview) support PDF processing.

<Note>
  Plain text files such as .txt, .csv, or .md can be used directly in document blocks: upload them to the Files API with MIME type `text/plain` and reference them by `file_id`. Binary formats such as .xlsx or .docx are not supported in document blocks, so convert them to text or PDF first. See [Working with other file formats](https://platform.claude.com/docs/en/build-with-claude/files#working-with-other-file-formats).
</Note>
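
These file-format rules can be sketched as a small lookup that picks the upload MIME type. The helper name is hypothetical, and it assumes the file extension reflects the real content and covers only the extensions named in the note.

```python
from pathlib import Path

# Assumption: only the plain text extensions named in the note are listed here.
PLAIN_TEXT_SUFFIXES = {".txt", ".csv", ".md"}


def upload_mime_type(filename: str) -> str:
    """Hypothetical helper that returns the MIME type to upload a document with."""
    suffix = Path(filename).suffix.lower()
    if suffix == ".pdf":
        return "application/pdf"
    if suffix in PLAIN_TEXT_SUFFIXES:
        return "text/plain"
    # Formats such as .xlsx and .docx end up here.
    raise ValueError(f"Convert {filename} to text or PDF first.")


print(upload_mime_type("report.PDF"))  # application/pdf
print(upload_mime_type("sales.csv"))  # text/plain
```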

## Process PDFs with Claude

### Send your first PDF request

To give Claude a PDF through the Messages API, send it in a [`document` content block](https://platform.claude.com/docs/en/api/messages#document_block_param) with one of three source types. Your platform determines which types you can use (see [Availability](https://platform.claude.com/docs/en/build-with-claude/pdf-support#feature-availability)). Among the available types, choose based on where the PDF is, how large it is, and how often you use it:

1. **A PDF hosted online:** Reference it by its URL ([Option 1: URL-based PDF document](https://platform.claude.com/docs/en/build-with-claude/pdf-support#option-1-url-based-pdf-document)).
2. **A PDF on your local system or without a URL:** Send it as base64-encoded data ([Option 2: Base64-encoded PDF document](https://platform.claude.com/docs/en/build-with-claude/pdf-support#option-2-base64-encoded-pdf-document)).
3. **A large PDF or one that you’ll use repeatedly:** Upload it with the [Files API](https://platform.claude.com/docs/en/build-with-claude/files) and reference it by its `file_id` ([Option 3: Files API](https://platform.claude.com/docs/en/build-with-claude/pdf-support#option-3-files-api)).
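
The choice above can be sketched as a preference order filtered by what your platform supports. The function name, the 10 MB threshold for a "large" PDF, and the fallback order are assumptions for illustration; the returned strings match the `source.type` values used on this page.

```python
LARGE_PDF_BYTES = 10_000_000  # Assumption: tune this threshold for your workload.


def choose_source(
    has_url: bool, size_bytes: int, reused: bool, supported: set[str]
) -> str:
    """Hypothetical helper that returns "url", "base64", or "file"."""
    if reused or size_bytes > LARGE_PDF_BYTES:
        preferences = ["file", "url", "base64"]
    else:
        preferences = ["url", "base64", "file"]

    for kind in preferences:
        # A URL source only works when the PDF is hosted online.
        if kind == "url" and not has_url:
            continue
        if kind in supported:
            return kind
    raise ValueError("No supported source type for this PDF.")


all_sources = {"url", "base64", "file"}
print(choose_source(True, 2_000_000, False, all_sources))  # url
print(choose_source(False, 2_000_000, False, all_sources))  # base64
print(choose_source(False, 2_000_000, True, all_sources))  # file
print(choose_source(True, 2_000_000, True, {"base64"}))  # base64
```

The last call models a platform that accepts base64 sources only.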

#### Option 1: URL-based PDF document

Reference the PDF by its URL:

<CodeGroup>
  ```bash cURL
  curl https://api.anthropic.com/v1/messages \
    -H "content-type: application/json" \
    -H "x-api-key: $ANTHROPIC_API_KEY" \
    -H "anthropic-version: 2026-10-21" \
    -d '{
      "model": "claude-opus-5-6",
      "max_tokens": 1024,
      "messages": [{
        "role": "user",
        "content": [{
          "type": "document",
          "source": {
            "type": "url",
            "url": "https://assets.anthropic.com/m/1cd9d098ac3e6467/original/Claude-3-Model-Card-October-Addendum.pdf"
          }
        },
        {
          "type": "text",
          "text": "What are the key findings in this document?"
        }]
      }]
    }'
  ```

  ```bash CLI
  ant messages create <<'YAML'
  model: claude-opus-5-6
  max_tokens: 1024
  messages:
    - role: user
      content:
        - type: document
          source:
            type: url
            url: https://assets.anthropic.com/m/1cd9d098ac3e6467/original/Claude-3-Model-Card-October-Addendum.pdf
        - type: text
          text: What are the key findings in this document?
  YAML
  ```

  ```python Python
  import anthropic

  client = anthropic.Anthropic()
  message = client.messages.create(
      model="claude-opus-5-6",
      max_tokens=1024,
      messages=[
          {
              "role": "user",
              "content": [
                  {
                      "type": "document",
                      "source": {
                          "type": "url",
                          "url": "https://assets.anthropic.com/m/1cd9d098ac3e6467/original/Claude-3-Model-Card-October-Addendum.pdf",
                      },
                  },
                  {"type": "text", "text": "What are the key findings in this document?"},
              ],
          }
      ],
  )

  print(message.content)
  ```

  ```typescript TypeScript
  import Anthropic from "@anthropic-ai/sdk";

  const anthropic = new Anthropic();

  const response = await anthropic.messages.create({
    model: "claude-opus-5-6",
    max_tokens: 1024,
    messages: [
      {
        role: "user",
        content: [
          {
            type: "document",
            source: {
              type: "url",
              url: "https://assets.anthropic.com/m/1cd9d098ac3e6467/original/Claude-3-Model-Card-October-Addendum.pdf"
            }
          },
          {
            type: "text",
            text: "What are the key findings in this document?"
          }
        ]
      }
    ]
  });

  console.log(response);
  ```

  ```csharp C#
  using Anthropic;
  using Anthropic.Models.Messages;

  var client = new AnthropicClient();

  // Create a document block with a URL
  var documentParam = new DocumentBlockParam
  {
      Source = new UrlPdfSource
      {
          Url = "https://assets.anthropic.com/m/1cd9d098ac3e6467/original/Claude-3-Model-Card-October-Addendum.pdf",
      },
  };

  // Create a message with document and text content blocks
  var message = await client.Messages.Create(new MessageCreateParams
  {
      Model = Model.ClaudeOpus5_6,
      MaxTokens = 1024,
      Messages =
      [
          new UserMessageParam
          {
              Content = new List<ContentBlockParam>
              {
                  documentParam,
                  new TextBlockParam("What are the key findings in this document?"),
              },
          },
      ],
  });

  Console.WriteLine(string.Join("\n", message.Content));
  ```

  ```go Go
  package main

  import (
  	"context"
  	"fmt"

  	"github.com/anthropics/anthropic-sdk-go/v2"
  )

  func main() {
  	client := anthropic.NewClient()

  	message, err := client.Messages.New(context.TODO(), anthropic.MessageNewParams{
  		Model:     anthropic.ModelClaudeOpus5_6,
  		MaxTokens: 1024,
  		Messages: []anthropic.MessageParam{
  			anthropic.NewUserMessage(
  				anthropic.NewDocumentBlock(anthropic.URLPDFSourceParam{
  					URL: "https://assets.anthropic.com/m/1cd9d098ac3e6467/original/Claude-3-Model-Card-October-Addendum.pdf",
  				}),
  				anthropic.NewTextBlock("What are the key findings in this document?"),
  			),
  		},
  	})
  	if err != nil {
  		panic(err)
  	}

  	fmt.Printf("%+v\n", message.Content)
  }
  ```

  ```java Java
  AnthropicClient client = AnthropicOkHttpClient.fromEnv();

  // Create a document block with a URL
  DocumentBlockParam documentParam = DocumentBlockParam.builder()
      .source(
          UrlPdfSource.builder()
              .url(
                  "https://assets.anthropic.com/m/1cd9d098ac3e6467/original/Claude-3-Model-Card-October-Addendum.pdf"
              )
              .build()
      )
      .build();

  // Create a message with document and text content blocks
  MessageCreateParams params = MessageCreateParams.builder()
      .model(Model.CLAUDE_OPUS_5_6)
      .maxTokens(1024)
      .addUserMessageOfContentBlockParams(
          List.of(
              ContentBlockParam.ofDocument(documentParam),
              ContentBlockParam.ofText(
                  TextBlockParam.builder()
                      .text("What are the key findings in this document?")
                      .build()
              )
          )
      )
      .build();

  Message message = client.messages().create(params);
  IO.println(message.content());
  ```

  ```php PHP
  use Anthropic\Client;
  use Anthropic\Messages\Model;

  $client = new Client();

  $message = $client->messages->create(
      maxTokens: 1024,
      messages: [
          [
              'role' => 'user',
              'content' => [
                  [
                      'type' => 'document',
                      'source' => [
                          'type' => 'url',
                          'url' => 'https://assets.anthropic.com/m/1cd9d098ac3e6467/original/Claude-3-Model-Card-October-Addendum.pdf',
                      ],
                  ],
                  [
                      'type' => 'text',
                      'text' => 'What are the key findings in this document?',
                  ],
              ],
          ],
      ],
      model: Model::CLAUDE_OPUS_5_6,
  );

  echo $message;
  ```

  ```ruby Ruby
  require "anthropic"

  anthropic = Anthropic::Client.new

  message = anthropic.messages.create(
    model: Anthropic::Model::CLAUDE_OPUS_5_6,
    max_tokens: 1024,
    messages: [
      {
        role: "user",
        content: [
          {
            type: "document",
            source: {
              type: "url",
              url: "https://assets.anthropic.com/m/1cd9d098ac3e6467/original/Claude-3-Model-Card-October-Addendum.pdf"
            }
          },
          {type: "text", text: "What are the key findings in this document?"}
        ]
      }
    ]
  )

  puts(message.content)
  ```

  ```rust Rust
  let client = Client::from_env()?;

  let pdf_url = "https://assets.anthropic.com/m/1cd9d098ac3e6467/original/Claude-3-Model-Card-October-Addendum.pdf";
  let question = MessageParam::user([
      DocumentBlockParam::from_pdf_url(pdf_url).into(),
      ContentBlockParam::text("What are the key findings in this document?"),
  ]);
  let params = MessageCreateParams::builder()
      .model(Model::ClaudeOpus5_6)
      .max_tokens(1024)
      .messages([question])
      .build();
  let message = client.messages().create(params).await?;
  println!("{:#?}", message.content);
  ```
</CodeGroup>

The response returns Claude’s analysis as text blocks in `content`, with token consumption in `usage`:

```json Output
{
  "id": "msg_01Hfp8YuFjQ55VgWbpdHDehB",
  "type": "message",
  "role": "assistant",
  "model": "claude-opus-5-6",
  "content": [
    {
      "type": "text",
      "text": "This document is an addendum to the Claude 3 model card, reporting updated evaluation results. The key findings include..."
    }
  ],
  "stop_reason": "end_turn",
  "usage": {
    "input_tokens": 45000,
    "output_tokens": 300
  }
}
```
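
If you work with the raw JSON response, you can join the text blocks and total the token counts. This minimal sketch uses a trimmed copy of the sample output with shortened text; the `summarize` helper is hypothetical and reads only the fields shown above.

```python
import json

# Trimmed copy of the sample response
raw_response = """{
  "content": [{"type": "text", "text": "This document is an addendum."}],
  "stop_reason": "end_turn",
  "usage": {"input_tokens": 45000, "output_tokens": 300}
}"""


def summarize(response: dict) -> tuple[str, int, bool]:
    """Hypothetical helper that returns (text, total_tokens, truncated)."""
    # Skip any content blocks that are not text.
    text = "".join(
        block["text"] for block in response["content"] if block["type"] == "text"
    )
    usage = response["usage"]
    total_tokens = usage["input_tokens"] + usage["output_tokens"]
    # A "max_tokens" stop reason means the answer hit the output limit.
    truncated = response["stop_reason"] == "max_tokens"
    return text, total_tokens, truncated


text, total_tokens, truncated = summarize(json.loads(raw_response))
print(text)  # This document is an addendum.
print(total_tokens, truncated)  # 45300 False
```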

An organization admin can [turn off PDFs by URL](https://platform.claude.com/docs/en/build-with-claude/vision#turn-off-images-and-pdfs-by-url) in the Claude Console. A request that references a PDF by URL then fails with the error code `organization_media_urls_disabled`. Send the PDF [as base64 data](https://platform.claude.com/docs/en/build-with-claude/pdf-support#option-2-base64-encoded-pdf-document) or [by `file_id`](https://platform.claude.com/docs/en/build-with-claude/pdf-support#option-3-files-api) instead.
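
A client can handle this case by retrying with base64 data. In this sketch, `ApiError`, `send`, and `download` are hypothetical stand-ins for your SDK's error type, your request call, and your HTTP client; check where your SDK exposes the error code before adapting it.

```python
import base64
from typing import Callable


class ApiError(Exception):
    """Hypothetical error type that carries the API error code."""

    def __init__(self, code: str):
        super().__init__(code)
        self.code = code


def send_pdf(
    url: str, send: Callable[[dict], str], download: Callable[[str], bytes]
) -> str:
    """Try a URL source first, then fall back to base64 if URLs are turned off."""
    try:
        return send({"type": "document", "source": {"type": "url", "url": url}})
    except ApiError as error:
        if error.code != "organization_media_urls_disabled":
            raise  # Unrelated errors should not trigger the fallback.

    data = base64.standard_b64encode(download(url)).decode("utf-8")
    source = {"type": "base64", "media_type": "application/pdf", "data": data}
    return send({"type": "document", "source": source})


def fake_send(block: dict) -> str:
    """Simulate an organization that has turned off PDFs by URL."""
    if block["source"]["type"] == "url":
        raise ApiError("organization_media_urls_disabled")
    return "sent as " + block["source"]["type"]


result = send_pdf("https://example.com/a.pdf", fake_send, lambda url: b"%PDF-1.7")
print(result)  # sent as base64
```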

#### Option 2: Base64-encoded PDF document

Send the PDF as base64-encoded data in the request itself. Most of the following examples download and encode a sample PDF, so you don’t need a local file. To send a local file instead, replace the download-and-encode lines with the commented-out alternative. The CLI example reads `document.pdf` from the current directory:

<CodeGroup>
  ```bash cURL
  # Method 1: Fetch and encode a remote PDF
  curl -sL "https://assets.anthropic.com/m/1cd9d098ac3e6467/original/Claude-3-Model-Card-October-Addendum.pdf" | base64 | tr -d '\n' > pdf_base64.txt

  # Method 2: Encode a local PDF file
  # base64 < document.pdf | tr -d '\n' > pdf_base64.txt

  # Create a JSON request file using the pdf_base64.txt content
  jq -n --rawfile PDF_BASE64 pdf_base64.txt '{
    "model": "claude-opus-5-6",
    "max_tokens": 1024,
    "messages": [{
      "role": "user",
      "content": [{
        "type": "document",
        "source": {
          "type": "base64",
          "media_type": "application/pdf",
          "data": $PDF_BASE64
        }
      },
      {
        "type": "text",
        "text": "What are the key findings in this document?"
      }]
    }]
  }' > request.json

  # Send the API request using the JSON file
  curl https://api.anthropic.com/v1/messages \
    -H "content-type: application/json" \
    -H "x-api-key: $ANTHROPIC_API_KEY" \
    -H "anthropic-version: 2026-10-21" \
    -d @request.json
  ```

  ```bash CLI
  ant messages create --model claude-opus-5-6 --max-tokens 1024 <<'YAML'
  messages:
    - role: user
      content:
        - type: document
          source:
            type: base64
            media_type: application/pdf
            data: "@./document.pdf"
        - type: text
          text: What are the key findings in this document?
  YAML
  ```

  ```python Python
  import base64

  import anthropic
  import httpx2

  # First, load and encode the PDF
  pdf_url = "https://assets.anthropic.com/m/1cd9d098ac3e6467/original/Claude-3-Model-Card-October-Addendum.pdf"
  pdf_data = base64.standard_b64encode(
      httpx2.get(pdf_url, follow_redirects=True).content
  ).decode("utf-8")

  # Alternative: Load from a local file
  # with open("document.pdf", "rb") as f:
  #     pdf_data = base64.standard_b64encode(f.read()).decode("utf-8")

  # Send to Claude using base64 encoding
  client = anthropic.Anthropic()
  message = client.messages.create(
      model="claude-opus-5-6",
      max_tokens=1024,
      messages=[
          {
              "role": "user",
              "content": [
                  {
                      "type": "document",
                      "source": {
                          "type": "base64",
                          "media_type": "application/pdf",
                          "data": pdf_data,
                      },
                  },
                  {"type": "text", "text": "What are the key findings in this document?"},
              ],
          }
      ],
  )

  print(message.content)
  ```

  ```typescript TypeScript
  import Anthropic from "@anthropic-ai/sdk";

  // Method 1: Fetch and encode a remote PDF
  const pdfURL =
    "https://assets.anthropic.com/m/1cd9d098ac3e6467/original/Claude-3-Model-Card-October-Addendum.pdf";
  const pdfResponse = await fetch(pdfURL);
  const arrayBuffer = await pdfResponse.arrayBuffer();
  const pdfBase64 = Buffer.from(arrayBuffer).toString("base64");

  // Method 2: Load from a local file
  // import { readFile } from "node:fs/promises";
  // const pdfBase64 = (await readFile("document.pdf")).toString("base64");

  // Send the API request with base64-encoded PDF
  const anthropic = new Anthropic();
  const response = await anthropic.messages.create({
    model: "claude-opus-5-6",
    max_tokens: 1024,
    messages: [
      {
        role: "user",
        content: [
          {
            type: "document",
            source: {
              type: "base64",
              media_type: "application/pdf",
              data: pdfBase64
            }
          },
          {
            type: "text",
            text: "What are the key findings in this document?"
          }
        ]
      }
    ]
  });

  console.log(response);
  ```

  ```csharp C#
  using Anthropic;
  using Anthropic.Models.Messages;

  var client = new AnthropicClient();

  // Method 1: Download and encode a remote PDF
  var pdfUrl = "https://assets.anthropic.com/m/1cd9d098ac3e6467/original/Claude-3-Model-Card-October-Addendum.pdf";
  using var httpClient = new HttpClient();
  var pdfBase64 = Convert.ToBase64String(await httpClient.GetByteArrayAsync(pdfUrl));

  // Method 2: Load from a local file
  // var pdfBase64 = Convert.ToBase64String(await File.ReadAllBytesAsync("document.pdf"));

  // Create a document block with base64 data
  var documentParam = new DocumentBlockParam
  {
      Source = new Base64PdfSource { Data = pdfBase64 },
  };

  // Create a message with document and text content blocks
  var message = await client.Messages.Create(new MessageCreateParams
  {
      Model = Model.ClaudeOpus5_6,
      MaxTokens = 1024,
      Messages =
      [
          new UserMessageParam
          {
              Content = new List<ContentBlockParam>
              {
                  documentParam,
                  new TextBlockParam("What are the key findings in this document?"),
              },
          },
      ],
  });

  Console.WriteLine(string.Join("\n", message.Content));
  ```

  ```go Go
  package main

  import (
  	"context"
  	"encoding/base64"
  	"fmt"
  	"io"
  	"net/http"

  	"github.com/anthropics/anthropic-sdk-go/v2"
  )

  func main() {
  	// First, load and encode the PDF
  	pdfURL := "https://assets.anthropic.com/m/1cd9d098ac3e6467/original/Claude-3-Model-Card-October-Addendum.pdf"
  	resp, err := http.Get(pdfURL)
  	if err != nil {
  		panic(err)
  	}
  	defer resp.Body.Close()
  	pdfBytes, err := io.ReadAll(resp.Body)
  	if err != nil {
  		panic(err)
  	}
  	pdfBase64 := base64.StdEncoding.EncodeToString(pdfBytes)

  	// Alternative: Load from a local file (in the imports, replace "io" and "net/http" with "os")
  	// pdfBytes, err := os.ReadFile("document.pdf")
  	// if err != nil {
  	// 	panic(err)
  	// }
  	// pdfBase64 := base64.StdEncoding.EncodeToString(pdfBytes)

  	// Send to Claude using base64 encoding
  	client := anthropic.NewClient()
  	message, err := client.Messages.New(context.TODO(), anthropic.MessageNewParams{
  		Model:     anthropic.ModelClaudeOpus5_6,
  		MaxTokens: 1024,
  		Messages: []anthropic.MessageParam{
  			anthropic.NewUserMessage(
  				anthropic.NewDocumentBlock(anthropic.Base64PDFSourceParam{
  					Data: pdfBase64,
  				}),
  				anthropic.NewTextBlock("What are the key findings in this document?"),
  			),
  		},
  	})
  	if err != nil {
  		panic(err)
  	}

  	fmt.Printf("%+v\n", message.Content)
  }
  ```

  ```java Java
  AnthropicClient client = AnthropicOkHttpClient.fromEnv();

  // Method 1: Download and encode a remote PDF
  String pdfUrl =
      "https://assets.anthropic.com/m/1cd9d098ac3e6467/original/Claude-3-Model-Card-October-Addendum.pdf";
  HttpClient httpClient = HttpClient.newBuilder()
      .followRedirects(HttpClient.Redirect.NORMAL)
      .build();
  HttpRequest request = HttpRequest.newBuilder()
      .uri(URI.create(pdfUrl))
      .GET()
      .build();

  HttpResponse<byte[]> response = httpClient.send(
      request,
      HttpResponse.BodyHandlers.ofByteArray()
  );
  String pdfBase64 = Base64.getEncoder().encodeToString(response.body());

  // Method 2: Load from a local file
  // byte[] fileBytes = Files.readAllBytes(Path.of("document.pdf"));
  // String pdfBase64 = Base64.getEncoder().encodeToString(fileBytes);

  // Create a document block with base64 data
  DocumentBlockParam documentParam = DocumentBlockParam.builder()
      .source(Base64PdfSource.builder()
          .data(pdfBase64)
          .build())
      .build();

  // Create a message with document and text content blocks
  MessageCreateParams params = MessageCreateParams.builder()
      .model(Model.CLAUDE_OPUS_5_6)
      .maxTokens(1024)
      .addUserMessageOfContentBlockParams(
          List.of(
              ContentBlockParam.ofDocument(documentParam),
              ContentBlockParam.ofText(
                  TextBlockParam.builder()
                      .text("What are the key findings in this document?")
                      .build()
              )
          )
      )
      .build();

  Message message = client.messages().create(params);
  IO.println(message.content());
  ```

  ```php PHP
  use Anthropic\Client;
  use Anthropic\Messages\Model;
  use GuzzleHttp\Client as GuzzleClient;

  $client = new Client();

  // First, load and encode the PDF
  $pdf_url = 'https://assets.anthropic.com/m/1cd9d098ac3e6467/original/Claude-3-Model-Card-October-Addendum.pdf';
  // Needs Guzzle: composer require guzzlehttp/guzzle
  $pdf_bytes = (new GuzzleClient())->get($pdf_url)->getBody()->getContents();
  $pdf_data = base64_encode($pdf_bytes);

  // Alternative: Load from a local file
  // $pdf_bytes = file_get_contents('document.pdf')
  //     ?: throw new \RuntimeException('Could not read document.pdf.');
  // $pdf_data = base64_encode($pdf_bytes);

  // Send to Claude using base64 encoding
  $message = $client->messages->create(
      maxTokens: 1024,
      messages: [
          [
              'role' => 'user',
              'content' => [
                  [
                      'type' => 'document',
                      'source' => [
                          'type' => 'base64',
                          'mediaType' => 'application/pdf',
                          'data' => $pdf_data,
                      ],
                  ],
                  [
                      'type' => 'text',
                      'text' => 'What are the key findings in this document?',
                  ],
              ],
          ],
      ],
      model: Model::CLAUDE_OPUS_5_6,
  );

  echo $message;
  ```

  ```ruby Ruby
  require "anthropic"
  require "open-uri"

  # First, load and encode the PDF
  pdf_url = "https://assets.anthropic.com/m/1cd9d098ac3e6467/original/Claude-3-Model-Card-October-Addendum.pdf"
  pdf_bytes = URI.parse(pdf_url).open("rb", &:read)
  pdf_data = [pdf_bytes].pack("m0") # Encode as base64 without newlines

  # Alternative: Load from a local file
  # pdf_data = [File.binread("document.pdf")].pack("m0")

  # Send to Claude using base64 encoding
  anthropic = Anthropic::Client.new
  message = anthropic.messages.create(
    model: Anthropic::Model::CLAUDE_OPUS_5_6,
    max_tokens: 1024,
    messages: [
      {
        role: "user",
        content: [
          {
            type: "document",
            source: {
              type: "base64",
              media_type: "application/pdf",
              data: pdf_data
            }
          },
          {type: "text", text: "What are the key findings in this document?"}
        ]
      }
    ]
  )

  puts(message.content)
  ```

  ```rust Rust
  #[tokio::main]
  async fn main() -> anyhow::Result<()> {
      let client = Client::from_env()?;

      // First, load the PDF
      let pdf_url = "https://assets.anthropic.com/m/1cd9d098ac3e6467/original/Claude-3-Model-Card-October-Addendum.pdf";
      let pdf_data = reqwest::get(pdf_url).await?.bytes().await?;

      // Alternative: Load from a local file
      // let pdf_data = tokio::fs::read("document.pdf").await?;

      // Send to Claude using base64 encoding
      let question = MessageParam::user([
          DocumentBlockParam::from_pdf_bytes(pdf_data).into(),
          ContentBlockParam::text("What are the key findings in this document?"),
      ]);
      let params = MessageCreateParams::builder()
          .model(Model::ClaudeOpus5_6)
          .max_tokens(1024)
          .messages([question])
          .build();
      let message = client.messages().create(params).await?;
      println!("{:#?}", message.content);
      Ok(())
  }
  ```
</CodeGroup>
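
The cURL example pipes through `tr -d '\n'` and the Ruby example uses `pack("m0")` because some encoders wrap base64 output across lines. This short sketch shows the difference with two Python standard library functions. The bytes are a made-up placeholder rather than a valid PDF, and it assumes you want the same single-line form the examples above produce.

```python
import base64

# Placeholder bytes for illustration; this is not a valid PDF.
pdf_bytes = b"%PDF-1.7\n" + bytes(100)

# standard_b64encode produces one unbroken line.
single_line = base64.standard_b64encode(pdf_bytes).decode("utf-8")

# encodebytes inserts a newline after every 76 characters and at the end.
wrapped = base64.encodebytes(pdf_bytes).decode("utf-8")

print("\n" in single_line)  # False
print("\n" in wrapped)  # True
print(wrapped.replace("\n", "") == single_line)  # True
```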

#### Option 3: Files API

For PDFs you’ll use repeatedly, or to avoid base64 encoding overhead, upload the PDF once with the [Files API](https://platform.claude.com/docs/en/build-with-claude/files) and reference it by `file_id`:

<CodeGroup>
  ```bash cURL
  # First, upload your PDF to the Files API and save the returned ID (requires jq)
  FILE_ID=$(curl -sS -X POST https://api.anthropic.com/v1/files \
    -H "x-api-key: $ANTHROPIC_API_KEY" \
    -H "anthropic-version: 2026-10-21" \
    -F "file=@document.pdf" | jq -r '.id')

  # Then use that ID as the file_id in your message
  curl https://api.anthropic.com/v1/messages \
    -H "content-type: application/json" \
    -H "x-api-key: $ANTHROPIC_API_KEY" \
    -H "anthropic-version: 2026-10-21" \
    -d '{
      "model": "claude-opus-5-6",
      "max_tokens": 1024,
      "messages": [{
        "role": "user",
        "content": [{
          "type": "document",
          "source": {
            "type": "file",
            "file_id": "'"$FILE_ID"'"
          }
        },
        {
          "type": "text",
          "text": "What are the key findings in this document?"
        }]
      }]
    }'
  ```

  ```bash CLI
  # First, upload your PDF to the Files API
  ant files upload --file ./document.pdf

  # Then set FILE_ID to the ID from the upload response and use it in your message
  FILE_ID="paste-the-id-here"
  ant messages create <<YAML
  model: claude-opus-5-6
  max_tokens: 1024
  messages:
    - role: user
      content:
        - type: document
          source:
            type: file
            file_id: $FILE_ID
        - type: text
          text: What are the key findings in this document?
  YAML
  ```

  ```python Python
  import anthropic

  client = anthropic.Anthropic()

  # Upload the PDF file
  with open("/path/to/document.pdf", "rb") as f:
      file_upload = client.files.upload(file=("document.pdf", f, "application/pdf"))

  # Use the uploaded file in a message
  message = client.messages.create(
      model="claude-opus-5-6",
      max_tokens=1024,
      messages=[
          {
              "role": "user",
              "content": [
                  {
                      "type": "document",
                      "source": {"type": "file", "file_id": file_upload.id},
                  },
                  {"type": "text", "text": "What are the key findings in this document?"},
              ],
          }
      ],
  )

  print(message.content)
  ```

  ```typescript TypeScript
  import Anthropic, { toFile } from "@anthropic-ai/sdk";
  import fs from "node:fs";

  const anthropic = new Anthropic();

  // Upload the PDF file
  const fileUpload = await anthropic.files.upload({
    file: await toFile(fs.createReadStream("/path/to/document.pdf"), undefined, {
      type: "application/pdf"
    })
  });

  // Use the uploaded file in a message
  const response = await anthropic.messages.create({
    model: "claude-opus-5-6",
    max_tokens: 1024,
    messages: [
      {
        role: "user",
        content: [
          {
            type: "document",
            source: {
              type: "file",
              file_id: fileUpload.id
            }
          },
          {
            type: "text",
            text: "What are the key findings in this document?"
          }
        ]
      }
    ]
  });

  console.log(response);
  ```

  ```csharp C#
  var client = new AnthropicClient();

  // Upload the PDF file
  var fileUpload = await client.Files.Upload(new FileUploadParams
  {
      File = new BinaryContent
      {
          Stream = File.OpenRead("/path/to/document.pdf"),
          FileName = "document.pdf",
          ContentType = new("application/pdf"),
      },
  });

  // Use the uploaded file in a message
  var message = await client.Messages.Create(new MessageCreateParams
  {
      Model = Model.ClaudeOpus5_6,
      MaxTokens = 1024,
      Messages =
      [
          new UserMessageParam
          {
              Content = new List<ContentBlockParam>
              {
                  new DocumentBlockParam
                  {
                      Source = new FileDocumentSource { FileID = fileUpload.ID },
                  },
                  new TextBlockParam("What are the key findings in this document?"),
              },
          },
      ],
  });

  Console.WriteLine(string.Join("\n", message.Content));
  ```

  ```go Go
  package main

  import (
  	"context"
  	"fmt"
  	"os"

  	"github.com/anthropics/anthropic-sdk-go/v2"
  )

  func main() {
  	client := anthropic.NewClient()

  	// Upload the PDF file
  	pdfFile, err := os.Open("/path/to/document.pdf")
  	if err != nil {
  		panic(err)
  	}
  	defer pdfFile.Close()

  	fileUpload, err := client.Files.Upload(context.TODO(), anthropic.FileUploadParams{
  		File: anthropic.File(pdfFile, "document.pdf", "application/pdf"),
  	})
  	if err != nil {
  		panic(err)
  	}

  	// Use the uploaded file in a message
  	message, err := client.Messages.New(context.TODO(), anthropic.MessageNewParams{
  		Model:     anthropic.ModelClaudeOpus5_6,
  		MaxTokens: 1024,
  		Messages: []anthropic.MessageParam{
  			anthropic.NewUserMessage(
  				anthropic.NewDocumentBlock(anthropic.FileDocumentSourceParam{
  					FileID: fileUpload.ID,
  				}),
  				anthropic.NewTextBlock("What are the key findings in this document?"),
  			),
  		},
  	})
  	if err != nil {
  		panic(err)
  	}

  	fmt.Printf("%+v\n", message.Content)
  }
  ```

  ```java Java
  AnthropicClient client = AnthropicOkHttpClient.fromEnv();

  // Upload the PDF file
  FileMetadata file = client
      .files()
      .upload(FileUploadParams.builder()
          .file(Path.of("/path/to/document.pdf"))
          .build());

  // Use the uploaded file in a message
  MessageCreateParams params = MessageCreateParams.builder()
      .model(Model.CLAUDE_OPUS_5_6)
      .maxTokens(1024)
      .addUserMessageOfContentBlockParams(
          List.of(
              ContentBlockParam.ofDocument(
                  DocumentBlockParam.builder()
                      .fileSource(file.id())
                      .build()
              ),
              ContentBlockParam.ofText(
                  TextBlockParam.builder()
                      .text("What are the key findings in this document?")
                      .build()
              )
          )
      )
      .build();

  Message message = client.messages().create(params);
  IO.println(message.content());
  ```

  ```php PHP
  use Anthropic\Client;
  use Anthropic\Core\FileParam;
  use Anthropic\Messages\Model;

  $client = new Client();

  // Upload the PDF file
  $document = fopen('/path/to/document.pdf', 'rb')
      ?: throw new \RuntimeException('Could not open /path/to/document.pdf.');

  $file_upload = $client->files->upload(
      file: FileParam::fromResource($document, contentType: 'application/pdf'),
  );

  // Use the uploaded file in a message
  $message = $client->messages->create(
      maxTokens: 1024,
      messages: [
          [
              'role' => 'user',
              'content' => [
                  [
                      'type' => 'document',
                      'source' => [
                          'type' => 'file',
                          'fileID' => $file_upload->id,
                      ],
                  ],
                  [
                      'type' => 'text',
                      'text' => 'What are the key findings in this document?',
                  ],
              ],
          ],
      ],
      model: Model::CLAUDE_OPUS_5_6,
  );

  echo $message;
  ```

  ```ruby Ruby
  require "anthropic"

  anthropic = Anthropic::Client.new

  # Upload the PDF file
  file_upload = File.open("/path/to/document.pdf", "rb") do |pdf_file|
    anthropic.files.upload(
      file: Anthropic::FilePart.new(pdf_file, filename: "document.pdf", content_type: "application/pdf")
    )
  end

  # Use the uploaded file in a message
  message = anthropic.messages.create(
    model: Anthropic::Model::CLAUDE_OPUS_5_6,
    max_tokens: 1024,
    messages: [
      {
        role: "user",
        content: [
          {
            type: "document",
            source: {type: "file", file_id: file_upload.id}
          },
          {type: "text", text: "What are the key findings in this document?"}
        ]
      }
    ]
  )

  puts(message.content)
  ```

  ```rust Rust
  let client = Client::from_env()?;

  // Upload the PDF file
  let upload = Upload::from_path("/path/to/document.pdf")
      .await?
      .content_type("application/pdf");
  let file = client.files().upload(upload).await?;

  // Use the uploaded file in a message
  let question = MessageParam::user([
      DocumentBlockParam::from_file_id(&file.id).into(),
      ContentBlockParam::text("What are the key findings in this document?"),
  ]);
  let params = MessageCreateParams::builder()
      .model(Model::ClaudeOpus5_6)
      .max_tokens(1024)
      .messages([question])
      .build();
  let message = client.messages().create(params).await?;
  println!("{:#?}", message.content);
  ```
</CodeGroup>

### How PDF support works

When you send a PDF to Claude, the following steps occur:

<Steps>
  <Step title="The system extracts the contents of the document.">
    * The system converts each page of the document into an image.
    * The system extracts the text from each page and provides it alongside that page’s image.
  </Step>

  <Step title="Claude analyzes both the text and images.">
    * Claude receives each document as a combination of text and images.
    * Because Claude receives an image of each page, you can ask for insights on visual elements of a PDF, such as charts, diagrams, and other non-textual content.
  </Step>

  <Step title="Claude uses the PDF’s contents in its response if relevant.">
    Claude can draw on both textual and visual content in its response.
  </Step>
</Steps>
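
The steps above can be pictured with a small conceptual sketch. It is not the API's implementation: `Page` and `to_model_input` are hypothetical names, and the page contents are placeholders. It only shows that each page contributes both an image and its extracted text.

```python
from dataclasses import dataclass


@dataclass
class Page:
    """Hypothetical stand-in for one processed PDF page (not an API type)."""

    number: int
    text: str  # Text extracted from the page
    image: bytes  # The page converted to an image


def to_model_input(pages: list[Page]) -> list[dict]:
    """Pair each page's image with its extracted text (hypothetical helper)."""
    parts = []
    for page in pages:
        parts.append({"page": page.number, "image": page.image, "text": page.text})
    return parts


# Placeholder pages: page 2 is a chart with no extractable text.
pages = [
    Page(1, "Quarterly summary", b"<page 1 image>"),
    Page(2, "", b"<page 2 image: bar chart>"),
]
parts = to_model_input(pages)
print([(part["page"], part["image"], part["text"]) for part in parts])
# [(1, b'<page 1 image>', 'Quarterly summary'), (2, b'<page 2 image: bar chart>', '')]
```

In this picture, page 2 has no extractable text but still contributes an image, which is why you can ask about a chart that exists only as a graphic.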

### Estimate your costs

The token count of a PDF file depends on the total text extracted from the document and the number of pages:

* Text token costs: Each page typically uses 1,500–3,000 tokens depending on content density. Standard API pricing applies with no additional PDF fees.
* Image token costs: Each page’s image uses at most 1,568 visual tokens on every model because the API fits page images within the Standard resolution tier’s limits. For how to count an image’s visual tokens, see [Resolution and token cost](https://platform.claude.com/docs/en/build-with-claude/vision#evaluate-image-size).
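
These per-page figures give a rough estimate before you send anything. The following is a minimal sketch, assuming every page falls in the typical text range and every page image uses the full 1,568 tokens; `estimate_pdf_tokens` is a hypothetical helper, not part of any SDK.

```python
TEXT_TOKENS_PER_PAGE = (1_500, 3_000)  # Typical low and high text tokens per page
MAX_IMAGE_TOKENS_PER_PAGE = 1_568  # Upper bound on visual tokens per page image


def estimate_pdf_tokens(pages: int) -> tuple[int, int]:
    """Return a rough (low, high) token range for a PDF (hypothetical helper)."""
    text_low, text_high = TEXT_TOKENS_PER_PAGE
    # Assumption: every page image reaches the cap, so both ends lean high.
    image_tokens = pages * MAX_IMAGE_TOKENS_PER_PAGE
    return pages * text_low + image_tokens, pages * text_high + image_tokens


print(estimate_pdf_tokens(10))  # (30680, 45680)
```

The estimate covers the document only. Your prompt text and Claude's output tokens are additional, and very sparse or very dense pages can fall outside the typical range.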

You can use [token counting](https://platform.claude.com/docs/en/build-with-claude/token-counting) to estimate costs for your specific PDFs.
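
A token counting request carries the same `document` block as a regular message. The following is a minimal standard-library sketch, assuming the `/v1/messages/count_tokens` endpoint and an `input_tokens` response field (check the token counting page to confirm both); `build_count_request` and `count_pdf_tokens` are hypothetical helpers.

```python
import base64
import json
import os
import urllib.request


def build_count_request(
    pdf_bytes: bytes, question: str, api_key: str
) -> urllib.request.Request:
    """Build, but do not send, a token counting request (hypothetical helper)."""
    body = {
        "model": "claude-opus-5-6",
        "messages": [
            {
                "role": "user",
                "content": [
                    {
                        "type": "document",
                        "source": {
                            "type": "base64",
                            "media_type": "application/pdf",
                            "data": base64.standard_b64encode(pdf_bytes).decode("utf-8"),
                        },
                    },
                    {"type": "text", "text": question},
                ],
            }
        ],
    }
    return urllib.request.Request(
        # Assumption: token counting endpoint path
        "https://api.anthropic.com/v1/messages/count_tokens",
        data=json.dumps(body).encode("utf-8"),
        headers={
            "content-type": "application/json",
            "x-api-key": api_key,
            "anthropic-version": "2026-10-21",
        },
        method="POST",
    )


def count_pdf_tokens(path: str, question: str) -> int:
    """Send the request and return the input token count (hypothetical helper)."""
    with open(path, "rb") as pdf_file:
        pdf_bytes = pdf_file.read()
    request = build_count_request(pdf_bytes, question, os.environ["ANTHROPIC_API_KEY"])
    with urllib.request.urlopen(request) as response:
        # Assumption: the count is returned in the input_tokens field
        return json.load(response)["input_tokens"]
```

With `ANTHROPIC_API_KEY` set, call `count_pdf_tokens("/path/to/document.pdf", "What are the key findings in this document?")`. The body omits `max_tokens` because counting does not generate a response.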

## Optimize PDF processing

You can combine PDF support with other features:

* [Use prompt caching](https://platform.claude.com/docs/en/build-with-claude/pdf-support#use-prompt-caching) to reduce latency and cost when you analyze the same PDF repeatedly.
* [Process document batches](https://platform.claude.com/docs/en/build-with-claude/pdf-support#process-document-batches) to handle documents at high volume.
* [Use tools](https://platform.claude.com/docs/en/agents-and-tools/tool-use/overview) to have Claude extract specific information from a document and pass it as tool input.
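
For tool-based extraction, you describe the fields you want as a tool's input schema and read them from the `tool_use` block in the response. The following is a minimal sketch: the `record_invoice` tool, its fields, both helper functions, and the sample response values are hypothetical.

```python
# Hypothetical tool: its schema lists the fields to extract from the PDF.
RECORD_INVOICE = {
    "name": "record_invoice",
    "description": "Record the vendor and total amount found in an invoice.",
    "input_schema": {
        "type": "object",
        "properties": {
            "vendor": {"type": "string"},
            "total": {"type": "number"},
        },
        "required": ["vendor", "total"],
    },
}


def build_extraction_params(pdf_base64: str) -> dict:
    """Return Messages API parameters that pair a PDF with the tool (hypothetical helper)."""
    document = {
        "type": "document",
        "source": {
            "type": "base64",
            "media_type": "application/pdf",
            "data": pdf_base64,
        },
    }
    prompt = {"type": "text", "text": "Use record_invoice to record this invoice."}
    return {
        "model": "claude-opus-5-6",
        "max_tokens": 1024,
        "tools": [RECORD_INVOICE],
        "messages": [{"role": "user", "content": [document, prompt]}],
    }


def tool_inputs(content: list[dict], tool_name: str) -> list[dict]:
    """Collect the inputs of every call to tool_name (hypothetical helper)."""
    return [
        block["input"]
        for block in content
        if block["type"] == "tool_use" and block["name"] == tool_name
    ]


# Made-up response content, shaped like the JSON content array
sample_content = [
    {"type": "text", "text": "Recording the invoice."},
    {
        "type": "tool_use",
        "id": "example-id",
        "name": "record_invoice",
        "input": {"vendor": "Example Co", "total": 120.5},
    },
]
print(tool_inputs(sample_content, "record_invoice"))
# [{'vendor': 'Example Co', 'total': 120.5}]
```

Claude might answer without calling the tool, so handle an empty list from `tool_inputs`.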

### Improve performance

Follow these best practices for optimal results:

* Place PDFs before text in your requests
* Use standard fonts
* Ensure text is clear and legible
* Rotate pages to proper upright orientation
* Use logical page numbers (from PDF viewer) in prompts
* Split large PDFs into chunks when needed
* Enable prompt caching for repeated analysis
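
When you split a PDF, each chunk restarts at page 1, so it can help to tell Claude which original pages a chunk covers. The following is a minimal sketch that plans page ranges and places each chunk before its prompt. The 50-page chunk size and both helper names are assumptions, and the actual splitting is left to a PDF library of your choice.

```python
def plan_chunks(total_pages: int, pages_per_chunk: int) -> list[tuple[int, int]]:
    """Return inclusive, 1-indexed (first, last) page ranges (hypothetical helper)."""
    return [
        (first, min(first + pages_per_chunk - 1, total_pages))
        for first in range(1, total_pages + 1, pages_per_chunk)
    ]


def chunk_content(chunk_base64: str, first: int, last: int, question: str) -> list[dict]:
    """Build message content for one chunk, PDF first (hypothetical helper)."""
    return [
        {
            "type": "document",
            "source": {
                "type": "base64",
                "media_type": "application/pdf",
                "data": chunk_base64,
            },
        },
        {
            "type": "text",
            # State the original range so page references map back to the full PDF.
            "text": f"This excerpt is pages {first}-{last} of the full document. {question}",
        },
    ]


# Assumption: 50 pages per chunk is an arbitrary illustrative size.
print(plan_chunks(120, 50))  # [(1, 50), (51, 100), (101, 120)]
```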

### Scale your implementation

For high-volume processing, consider these approaches:

#### Use prompt caching

Cache PDFs with [prompt caching](https://platform.claude.com/docs/en/build-with-claude/prompt-caching) to reduce latency and cost on repeated queries against the same document. Add `cache_control` to the `document` block:

<CodeGroup>
  ```bash cURL
  curl -sL "https://assets.anthropic.com/m/1cd9d098ac3e6467/original/Claude-3-Model-Card-October-Addendum.pdf" |
    base64 | tr -d '\n' |
    jq -Rs '{
      model: "claude-opus-5-6",
      max_tokens: 1024,
      messages: [{
        role: "user",
        content: [
          {
            type: "document",
            source: {type: "base64", media_type: "application/pdf", data: .},
            cache_control: {type: "ephemeral"}
          },
          {type: "text", text: "Which model has the highest human preference win rates across each use-case?"}
        ]
      }]
    }' |
    curl https://api.anthropic.com/v1/messages \
      -H "content-type: application/json" \
      -H "x-api-key: $ANTHROPIC_API_KEY" \
      -H "anthropic-version: 2026-10-21" \
      -d @-
  ```

  ```bash CLI
  ant messages create <<'YAML'
  model: claude-opus-5-6
  max_tokens: 1024
  messages:
    - role: user
      content:
        - type: document
          source:
            type: base64
            media_type: application/pdf
            data: "@./document.pdf"
          cache_control:
            type: ephemeral
        - type: text
          text: Which model has the highest human preference win rates across each use-case?
  YAML
  ```

  ```python Python
  import base64

  import anthropic
  import httpx2

  # First, load and encode the PDF
  pdf_url = "https://assets.anthropic.com/m/1cd9d098ac3e6467/original/Claude-3-Model-Card-October-Addendum.pdf"
  pdf_data = base64.standard_b64encode(
      httpx2.get(pdf_url, follow_redirects=True).content
  ).decode("utf-8")

  # Create a message with the cached document
  client = anthropic.Anthropic()
  message = client.messages.create(
      model="claude-opus-5-6",
      max_tokens=1024,
      messages=[
          {
              "role": "user",
              "content": [
                  {
                      "type": "document",
                      "source": {
                          "type": "base64",
                          "media_type": "application/pdf",
                          "data": pdf_data,
                      },
                      "cache_control": {"type": "ephemeral"},
                  },
                  {
                      "type": "text",
                      "text": "Which model has the highest human preference win rates across each use-case?",
                  },
              ],
          }
      ],
  )

  print(message.content)
  ```

  ```typescript TypeScript
  import Anthropic from "@anthropic-ai/sdk";

  // First, load and encode the PDF
  const pdfURL =
    "https://assets.anthropic.com/m/1cd9d098ac3e6467/original/Claude-3-Model-Card-October-Addendum.pdf";
  const pdfResponse = await fetch(pdfURL);
  const arrayBuffer = await pdfResponse.arrayBuffer();
  const pdfBase64 = Buffer.from(arrayBuffer).toString("base64");

  // Create a message with the cached document
  const anthropic = new Anthropic();
  const response = await anthropic.messages.create({
    model: "claude-opus-5-6",
    max_tokens: 1024,
    messages: [
      {
        role: "user",
        content: [
          {
            type: "document",
            source: {
              type: "base64",
              media_type: "application/pdf",
              data: pdfBase64
            },
            cache_control: { type: "ephemeral" }
          },
          {
            type: "text",
            text: "Which model has the highest human preference win rates across each use-case?"
          }
        ]
      }
    ]
  });

  console.log(response);
  ```

  ```csharp C#
  using Anthropic;
  using Anthropic.Models.Messages;

  var client = new AnthropicClient();

  // Download and encode the PDF
  var pdfUrl = "https://assets.anthropic.com/m/1cd9d098ac3e6467/original/Claude-3-Model-Card-October-Addendum.pdf";
  using var httpClient = new HttpClient();
  var pdfBase64 = Convert.ToBase64String(await httpClient.GetByteArrayAsync(pdfUrl));

  var message = await client.Messages.Create(new MessageCreateParams
  {
      Model = Model.ClaudeOpus5_6,
      MaxTokens = 1024,
      Messages =
      [
          new UserMessageParam
          {
              Content = new List<ContentBlockParam>
              {
                  new DocumentBlockParam
                  {
                      Source = new Base64PdfSource { Data = pdfBase64 },
                      CacheControl = new CacheControlEphemeral(),
                  },
                  new TextBlockParam("Which model has the highest human preference win rates across each use-case?"),
              },
          },
      ],
  });

  Console.WriteLine(message);
  ```

  ```go Go
  // First, load and encode the PDF
  pdfURL := "https://assets.anthropic.com/m/1cd9d098ac3e6467/original/Claude-3-Model-Card-October-Addendum.pdf"
  resp, err := http.Get(pdfURL)
  if err != nil {
  	panic(err)
  }
  defer resp.Body.Close()
  pdfBytes, err := io.ReadAll(resp.Body)
  if err != nil {
  	panic(err)
  }
  pdfBase64 := base64.StdEncoding.EncodeToString(pdfBytes)

  // Create a message with the cached document
  client := anthropic.NewClient()
  message, err := client.Messages.New(context.TODO(), anthropic.MessageNewParams{
  	Model:     anthropic.ModelClaudeOpus5_6,
  	MaxTokens: 1024,
  	Messages: []anthropic.MessageParam{
  		anthropic.NewUserMessage(
  			anthropic.ContentBlockParamUnion{
  				OfDocument: &anthropic.DocumentBlockParam{
  					Source: anthropic.DocumentBlockParamSourceUnion{
  						OfBase64: &anthropic.Base64PDFSourceParam{
  							Data: pdfBase64,
  						},
  					},
  					CacheControl: anthropic.NewCacheControlEphemeralParam(),
  				},
  			},
  			anthropic.NewTextBlock("Which model has the highest human preference win rates across each use-case?"),
  		),
  	},
  })
  if err != nil {
  	panic(err)
  }

  fmt.Printf("%+v\n", message.Content)
  ```

  ```java Java
  AnthropicClient client = AnthropicOkHttpClient.fromEnv();

  // Download and encode the PDF
  String pdfUrl =
      "https://assets.anthropic.com/m/1cd9d098ac3e6467/original/Claude-3-Model-Card-October-Addendum.pdf";
  HttpClient httpClient = HttpClient.newBuilder()
      .followRedirects(HttpClient.Redirect.NORMAL)
      .build();
  HttpRequest request = HttpRequest.newBuilder()
      .uri(URI.create(pdfUrl))
      .GET()
      .build();

  HttpResponse<byte[]> response = httpClient.send(
      request,
      HttpResponse.BodyHandlers.ofByteArray()
  );
  String pdfBase64 = Base64.getEncoder().encodeToString(response.body());

  MessageCreateParams params = MessageCreateParams.builder()
      .model(Model.CLAUDE_OPUS_5_6)
      .maxTokens(1024)
      .addUserMessageOfContentBlockParams(
          List.of(
              ContentBlockParam.ofDocument(
                  DocumentBlockParam.builder()
                      .source(Base64PdfSource.builder()
                          .data(pdfBase64)
                          .build())
                      .cacheControl(CacheControlEphemeral.builder().build())
                      .build()
              ),
              ContentBlockParam.ofText(
                  TextBlockParam.builder()
                      .text(
                          "Which model has the highest human preference win rates across each use-case?"
                      )
                      .build()
              )
          )
      )
      .build();

  Message message = client.messages().create(params);
  IO.println(message);
  ```

  ```php PHP
  use Anthropic\Client;
  use Anthropic\Messages\Model;
  use GuzzleHttp\Client as GuzzleClient;

  $client = new Client();

  // Load and encode the PDF
  $pdf_url = 'https://assets.anthropic.com/m/1cd9d098ac3e6467/original/Claude-3-Model-Card-October-Addendum.pdf';
  // Needs Guzzle: composer require guzzlehttp/guzzle
  $pdf_bytes = (new GuzzleClient())->get($pdf_url)->getBody()->getContents();
  $pdf_data = base64_encode($pdf_bytes);

  $message = $client->messages->create(
      maxTokens: 1024,
      messages: [
          [
              'role' => 'user',
              'content' => [
                  [
                      'type' => 'document',
                      'source' => [
                          'type' => 'base64',
                          'mediaType' => 'application/pdf',
                          'data' => $pdf_data,
                      ],
                      'cacheControl' => ['type' => 'ephemeral'],
                  ],
                  [
                      'type' => 'text',
                      'text' => 'Which model has the highest human preference win rates across each use-case?',
                  ],
              ],
          ],
      ],
      model: Model::CLAUDE_OPUS_5_6,
  );

  echo $message;
  ```

  ```ruby Ruby
  require "anthropic"
  require "open-uri"

  # Load and encode the PDF
  pdf_url = "https://assets.anthropic.com/m/1cd9d098ac3e6467/original/Claude-3-Model-Card-October-Addendum.pdf"
  pdf_bytes = URI.parse(pdf_url).open("rb", &:read)
  pdf_data = [pdf_bytes].pack("m0") # Encode as base64 without newlines

  anthropic = Anthropic::Client.new

  message = anthropic.messages.create(
    model: Anthropic::Model::CLAUDE_OPUS_5_6,
    max_tokens: 1024,
    messages: [
      {
        role: "user",
        content: [
          {
            type: "document",
            source: {
              type: "base64",
              media_type: "application/pdf",
              data: pdf_data
            },
            cache_control: {type: "ephemeral"}
          },
          {
            type: "text",
            text: "Which model has the highest human preference win rates across each use-case?"
          }
        ]
      }
    ]
  )

  puts(message.content)
  ```

  ```rust Rust
  #[tokio::main]
  async fn main() -> anyhow::Result<()> {
      let client = Client::from_env()?;

      // First, load the PDF
      let pdf_url = "https://assets.anthropic.com/m/1cd9d098ac3e6467/original/Claude-3-Model-Card-October-Addendum.pdf";
      let pdf_data = reqwest::get(pdf_url).await?.bytes().await?;

      // Create a message with the cached document
      let document =
          DocumentBlockParam::from_pdf_bytes(pdf_data).cache_control(CacheControl::ephemeral());
      let prompt = "Which model has the highest human preference win rates across each use-case?";
      let question = MessageParam::user([document.into(), ContentBlockParam::text(prompt)]);
      let params = MessageCreateParams::builder()
          .model(Model::ClaudeOpus5_6)
          .max_tokens(1024)
          .messages([question])
          .build();
      let message = client.messages().create(params).await?;
      println!("{:#?}", message.content);
      Ok(())
  }
  ```
</CodeGroup>
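
To check whether a repeated query reused the cached PDF, you can inspect the response's `usage` object. The following is a minimal sketch, assuming the `cache_creation_input_tokens` and `cache_read_input_tokens` fields described in the prompt caching guide; `cache_status` is a hypothetical helper and the token counts are made up.

```python
def cache_status(usage: dict) -> str:
    """Summarize cache activity from a usage object (hypothetical helper)."""
    # Assumption: these field names match the prompt caching guide.
    # Missing or null fields are treated as zero.
    read = usage.get("cache_read_input_tokens") or 0
    written = usage.get("cache_creation_input_tokens") or 0
    if read:
        return f"hit: {read} tokens read from cache"
    if written:
        return f"miss: {written} tokens written to cache"
    return "not cached"


# Made-up usage values for two consecutive requests with the same PDF
first = {"cache_creation_input_tokens": 30000, "cache_read_input_tokens": 0}
second = {"cache_creation_input_tokens": 0, "cache_read_input_tokens": 30000}

print(cache_status(first))  # miss: 30000 tokens written to cache
print(cache_status(second))  # hit: 30000 tokens read from cache
```

Placing `cache_control` on the `document` block, ahead of the question, keeps the cached prefix identical while the question changes between requests.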

#### Process document batches

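Use the [Message Batches API](https://platform.claude.com/docs/en/build-with-claude/batch-processing) to submit many PDF requests in a single call. Each request in the batch has its own `custom_id` and `params`; this example asks two questions about the same PDF: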

<CodeGroup>
  ```bash cURL
  curl -sL "https://assets.anthropic.com/m/1cd9d098ac3e6467/original/Claude-3-Model-Card-October-Addendum.pdf" | base64 | tr -d '\n' > pdf_base64.txt
  # Create a JSON request file using the pdf_base64.txt content
  jq -n --rawfile PDF_BASE64 pdf_base64.txt '{
    "requests": [
    {
      "custom_id": "my-first-request",
      "params": {
        "model": "claude-opus-5-6",
        "max_tokens": 1024,
        "messages": [{
          "role": "user",
          "content": [{
            "type": "document",
            "source": {
              "type": "base64",
              "media_type": "application/pdf",
              "data": $PDF_BASE64
            }
          },
          {
            "type": "text",
            "text": "Which model has the highest human preference win rates across each use-case?"
          }]
        }]
      }
    },
    {
      "custom_id": "my-second-request",
      "params": {
        "model": "claude-opus-5-6",
        "max_tokens": 1024,
        "messages": [{
          "role": "user",
          "content": [{
            "type": "document",
            "source": {
              "type": "base64",
              "media_type": "application/pdf",
              "data": $PDF_BASE64
            }
          },
          {
            "type": "text",
            "text": "Extract 5 key insights from this document."
          }]
        }]
      }
    }]
  }' > request.json

  # Then make the API call using the JSON file
  curl https://api.anthropic.com/v1/messages/batches \
    -H "content-type: application/json" \
    -H "x-api-key: $ANTHROPIC_API_KEY" \
    -H "anthropic-version: 2026-10-21" \
    -d @request.json
  ```

  ```bash CLI
  ant messages:batches create <<'YAML'
  requests:
    - custom_id: my-first-request
      params:
        model: claude-opus-5-6
        max_tokens: 1024
        messages:
          - role: user
            content:
              - type: document
                source:
                  type: base64
                  media_type: application/pdf
                  data: "@./document.pdf"
              - type: text
                text: >-
                  Which model has the highest human preference win rates
                  across each use-case?
    - custom_id: my-second-request
      params:
        model: claude-opus-5-6
        max_tokens: 1024
        messages:
          - role: user
            content:
              - type: document
                source:
                  type: base64
                  media_type: application/pdf
                  data: "@./document.pdf"
              - type: text
                text: Extract 5 key insights from this document.
  YAML
  ```

  ```python Python
  import base64

  import anthropic
  import httpx2

  # First, load and encode the PDF
  pdf_url = "https://assets.anthropic.com/m/1cd9d098ac3e6467/original/Claude-3-Model-Card-October-Addendum.pdf"
  pdf_data = base64.standard_b64encode(
      httpx2.get(pdf_url, follow_redirects=True).content
  ).decode("utf-8")

  # Create a batch of requests that use the document
  client = anthropic.Anthropic()
  message_batch = client.messages.batches.create(
      requests=[
          {
              "custom_id": "my-first-request",
              "params": {
                  "model": "claude-opus-5-6",
                  "max_tokens": 1024,
                  "messages": [
                      {
                          "role": "user",
                          "content": [
                              {
                                  "type": "document",
                                  "source": {
                                      "type": "base64",
                                      "media_type": "application/pdf",
                                      "data": pdf_data,
                                  },
                              },
                              {
                                  "type": "text",
                                  "text": "Which model has the highest human preference win rates across each use-case?",
                              },
                          ],
                      }
                  ],
              },
          },
          {
              "custom_id": "my-second-request",
              "params": {
                  "model": "claude-opus-5-6",
                  "max_tokens": 1024,
                  "messages": [
                      {
                          "role": "user",
                          "content": [
                              {
                                  "type": "document",
                                  "source": {
                                      "type": "base64",
                                      "media_type": "application/pdf",
                                      "data": pdf_data,
                                  },
                              },
                              {
                                  "type": "text",
                                  "text": "Extract 5 key insights from this document.",
                              },
                          ],
                      }
                  ],
              },
          },
      ]
  )

  print(message_batch)
  ```

  ```typescript TypeScript
  import Anthropic from "@anthropic-ai/sdk";

  // First, load and encode the PDF
  const pdfURL =
    "https://assets.anthropic.com/m/1cd9d098ac3e6467/original/Claude-3-Model-Card-October-Addendum.pdf";
  const pdfResponse = await fetch(pdfURL);
  const arrayBuffer = await pdfResponse.arrayBuffer();
  const pdfBase64 = Buffer.from(arrayBuffer).toString("base64");

  // Create a batch of requests that use the document
  const anthropic = new Anthropic();
  const response = await anthropic.messages.batches.create({
    requests: [
      {
        custom_id: "my-first-request",
        params: {
          model: "claude-opus-5-6",
          max_tokens: 1024,
          messages: [
            {
              role: "user",
              content: [
                {
                  type: "document",
                  source: {
                    type: "base64",
                    media_type: "application/pdf",
                    data: pdfBase64
                  }
                },
                {
                  type: "text",
                  text: "Which model has the highest human preference win rates across each use-case?"
                }
              ]
            }
          ]
        }
      },
      {
        custom_id: "my-second-request",
        params: {
          model: "claude-opus-5-6",
          max_tokens: 1024,
          messages: [
            {
              role: "user",
              content: [
                {
                  type: "document",
                  source: {
                    type: "base64",
                    media_type: "application/pdf",
                    data: pdfBase64
                  }
                },
                {
                  type: "text",
                  text: "Extract 5 key insights from this document."
                }
              ]
            }
          ]
        }
      }
    ]
  });

  console.log(response);
  ```

  ```csharp C#
  using Anthropic;
  using Anthropic.Models.Messages;
  using Anthropic.Models.Messages.Batches;

  var client = new AnthropicClient();

  // Download and encode the PDF
  var pdfUrl = "https://assets.anthropic.com/m/1cd9d098ac3e6467/original/Claude-3-Model-Card-October-Addendum.pdf";
  using var httpClient = new HttpClient();
  var pdfBase64 = Convert.ToBase64String(await httpClient.GetByteArrayAsync(pdfUrl));

  var batch = await client.Messages.Batches.Create(new BatchCreateParams
  {
      Requests =
      [
          new()
          {
              CustomID = "my-first-request",
              Params = new()
              {
                  Model = Model.ClaudeOpus5_6,
                  MaxTokens = 1024,
                  Messages =
                  [
                      new UserMessageParam
                      {
                          Content = new List<ContentBlockParam>
                          {
                              new DocumentBlockParam
                              {
                                  Source = new Base64PdfSource { Data = pdfBase64 },
                              },
                              new TextBlockParam("Which model has the highest human preference win rates across each use-case?"),
                          },
                      },
                  ],
              },
          },
          new()
          {
              CustomID = "my-second-request",
              Params = new()
              {
                  Model = Model.ClaudeOpus5_6,
                  MaxTokens = 1024,
                  Messages =
                  [
                      new UserMessageParam
                      {
                          Content = new List<ContentBlockParam>
                          {
                              new DocumentBlockParam
                              {
                                  Source = new Base64PdfSource { Data = pdfBase64 },
                              },
                              new TextBlockParam("Extract 5 key insights from this document."),
                          },
                      },
                  ],
              },
          },
      ],
  });

  Console.WriteLine(batch);
  ```

  ```go Go
  // First, load and encode the PDF
  pdfURL := "https://assets.anthropic.com/m/1cd9d098ac3e6467/original/Claude-3-Model-Card-October-Addendum.pdf"
  resp, err := http.Get(pdfURL)
  if err != nil {
  	panic(err)
  }
  defer resp.Body.Close()
  pdfBytes, err := io.ReadAll(resp.Body)
  if err != nil {
  	panic(err)
  }
  pdfBase64 := base64.StdEncoding.EncodeToString(pdfBytes)

  // Create a batch of requests that use the document
  client := anthropic.NewClient()
  batch, err := client.Messages.Batches.New(context.TODO(), anthropic.MessageBatchNewParams{
  	Requests: []anthropic.MessageBatchNewParamsRequest{
  		{
  			CustomID: "my-first-request",
  			Params: anthropic.MessageBatchNewParamsRequestParams{
  				Model:     anthropic.ModelClaudeOpus5_6,
  				MaxTokens: 1024,
  				Messages: []anthropic.MessageParam{
  					anthropic.NewUserMessage(
  						anthropic.NewDocumentBlock(anthropic.Base64PDFSourceParam{
  							Data: pdfBase64,
  						}),
  						anthropic.NewTextBlock("Which model has the highest human preference win rates across each use-case?"),
  					),
  				},
  			},
  		},
  		{
  			CustomID: "my-second-request",
  			Params: anthropic.MessageBatchNewParamsRequestParams{
  				Model:     anthropic.ModelClaudeOpus5_6,
  				MaxTokens: 1024,
  				Messages: []anthropic.MessageParam{
  					anthropic.NewUserMessage(
  						anthropic.NewDocumentBlock(anthropic.Base64PDFSourceParam{
  							Data: pdfBase64,
  						}),
  						anthropic.NewTextBlock("Extract 5 key insights from this document."),
  					),
  				},
  			},
  		},
  	},
  })
  if err != nil {
  	panic(err)
  }

  fmt.Printf("%+v\n", batch)
  ```

  ```java Java
  AnthropicClient client = AnthropicOkHttpClient.fromEnv();

  // Download and encode the PDF
  String pdfUrl =
      "https://assets.anthropic.com/m/1cd9d098ac3e6467/original/Claude-3-Model-Card-October-Addendum.pdf";
  HttpClient httpClient = HttpClient.newBuilder()
      .followRedirects(HttpClient.Redirect.NORMAL)
      .build();
  HttpRequest request = HttpRequest.newBuilder()
      .uri(URI.create(pdfUrl))
      .GET()
      .build();

  HttpResponse<byte[]> response = httpClient.send(
      request,
      HttpResponse.BodyHandlers.ofByteArray()
  );
  String pdfBase64 = Base64.getEncoder().encodeToString(response.body());

  BatchCreateParams params = BatchCreateParams.builder()
      .addRequest(
          BatchCreateParams.Request.builder()
              .customId("my-first-request")
              .params(
                  BatchCreateParams.Request.Params.builder()
                      .model(Model.CLAUDE_OPUS_5_6)
                      .maxTokens(1024)
                      .addUserMessageOfContentBlockParams(
                          List.of(
                              ContentBlockParam.ofDocument(
                                  DocumentBlockParam.builder()
                                      .source(Base64PdfSource.builder()
                                          .data(pdfBase64)
                                          .build())
                                      .build()
                              ),
                              ContentBlockParam.ofText(
                                  TextBlockParam.builder()
                                      .text(
                                          "Which model has the highest human preference win rates across each use-case?"
                                      )
                                      .build()
                              )
                          )
                      )
                      .build()
              )
              .build()
      )
      .addRequest(
          BatchCreateParams.Request.builder()
              .customId("my-second-request")
              .params(
                  BatchCreateParams.Request.Params.builder()
                      .model(Model.CLAUDE_OPUS_5_6)
                      .maxTokens(1024)
                      .addUserMessageOfContentBlockParams(
                          List.of(
                              ContentBlockParam.ofDocument(
                                  DocumentBlockParam.builder()
                                      .source(Base64PdfSource.builder()
                                          .data(pdfBase64)
                                          .build())
                                      .build()
                              ),
                              ContentBlockParam.ofText(
                                  TextBlockParam.builder()
                                      .text("Extract 5 key insights from this document.")
                                      .build()
                              )
                          )
                      )
                      .build()
              )
              .build()
      )
      .build();

  MessageBatch batch = client.messages().batches().create(params);
  IO.println(batch);
  ```

  ```php PHP
  use Anthropic\Client;
  use Anthropic\Messages\Model;
  use GuzzleHttp\Client as GuzzleClient;

  $client = new Client();

  // Load and encode the PDF
  $pdf_url = 'https://assets.anthropic.com/m/1cd9d098ac3e6467/original/Claude-3-Model-Card-October-Addendum.pdf';
  // Needs Guzzle: composer require guzzlehttp/guzzle
  $pdf_bytes = (new GuzzleClient())->get($pdf_url)->getBody()->getContents();
  $pdf_data = base64_encode($pdf_bytes);

  $batch = $client->messages->batches->create(
      requests: [
          [
              'customID' => 'my-first-request',
              'params' => [
                  'model' => Model::CLAUDE_OPUS_5_6,
                  'maxTokens' => 1024,
                  'messages' => [
                      [
                          'role' => 'user',
                          'content' => [
                              [
                                  'type' => 'document',
                                  'source' => [
                                      'type' => 'base64',
                                      'mediaType' => 'application/pdf',
                                      'data' => $pdf_data,
                                  ],
                              ],
                              [
                                  'type' => 'text',
                                  'text' => 'Which model has the highest human preference win rates across each use-case?',
                              ],
                          ],
                      ],
                  ],
              ],
          ],
          [
              'customID' => 'my-second-request',
              'params' => [
                  'model' => Model::CLAUDE_OPUS_5_6,
                  'maxTokens' => 1024,
                  'messages' => [
                      [
                          'role' => 'user',
                          'content' => [
                              [
                                  'type' => 'document',
                                  'source' => [
                                      'type' => 'base64',
                                      'mediaType' => 'application/pdf',
                                      'data' => $pdf_data,
                                  ],
                              ],
                              [
                                  'type' => 'text',
                                  'text' => 'Extract 5 key insights from this document.',
                              ],
                          ],
                      ],
                  ],
              ],
          ],
      ],
  );

  echo $batch;
  ```

  ```ruby Ruby
  require "anthropic"
  require "open-uri"

  # Load and encode the PDF
  pdf_url = "https://assets.anthropic.com/m/1cd9d098ac3e6467/original/Claude-3-Model-Card-October-Addendum.pdf"
  pdf_bytes = URI.parse(pdf_url).open("rb", &:read)
  pdf_data = [pdf_bytes].pack("m0") # Encode as base64 without newlines

  anthropic = Anthropic::Client.new

  message_batch = anthropic.messages.batches.create(
    requests: [
      {
        custom_id: "my-first-request",
        params: {
          model: Anthropic::Model::CLAUDE_OPUS_5_6,
          max_tokens: 1024,
          messages: [
            {
              role: "user",
              content: [
                {
                  type: "document",
                  source: {
                    type: "base64",
                    media_type: "application/pdf",
                    data: pdf_data
                  }
                },
                {
                  type: "text",
                  text: "Which model has the highest human preference win rates across each use-case?"
                }
              ]
            }
          ]
        }
      },
      {
        custom_id: "my-second-request",
        params: {
          model: Anthropic::Model::CLAUDE_OPUS_5_6,
          max_tokens: 1024,
          messages: [
            {
              role: "user",
              content: [
                {
                  type: "document",
                  source: {
                    type: "base64",
                    media_type: "application/pdf",
                    data: pdf_data
                  }
                },
                {
                  type: "text",
                  text: "Extract 5 key insights from this document."
                }
              ]
            }
          ]
        }
      }
    ]
  )

  puts(message_batch)
  ```

  ```rust Rust
  #[tokio::main]
  async fn main() -> anyhow::Result<()> {
      let client = Client::from_env()?;

      // First, load the PDF
      let pdf_url = "https://assets.anthropic.com/m/1cd9d098ac3e6467/original/Claude-3-Model-Card-October-Addendum.pdf";
      let pdf_data = reqwest::get(pdf_url).await?.bytes().await?;

      // Create a batch of requests that use the document
      let prompts = [
          (
              "my-first-request",
              "Which model has the highest human preference win rates across each use-case?",
          ),
          (
              "my-second-request",
              "Extract 5 key insights from this document.",
          ),
      ];
      let requests = prompts.map(|(custom_id, prompt)| {
          let question = MessageParam::user([
              DocumentBlockParam::from_pdf_bytes(&pdf_data).into(),
              ContentBlockParam::text(prompt),
          ]);
          let params = BatchCreateRequestParams::builder()
              .model(Model::ClaudeOpus5_6)
              .max_tokens(1024)
              .messages([question])
              .build();
          BatchCreateRequest::builder()
              .custom_id(custom_id)
              .params(params)
              .build()
      });

      let message_batch = client.messages().batches().create(requests).await?;
      println!("{message_batch:#?}");
      Ok(())
  }
  ```
</CodeGroup>

Batches process asynchronously. To check progress and retrieve results once processing ends, see [Batch processing](https://platform.claude.com/docs/en/build-with-claude/batch-processing).
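
As a rough illustration of that flow, the following sketch waits for a batch to finish and then matches each answer to its request by `custom_id`. The helper names and the 60-second interval are hypothetical. It assumes that `retrieve` returns an object with a `processing_status` field and that results arrive as JSON Lines with `custom_id` and `result` fields, so confirm both against the batch processing guide.

```ruby
require "json"

# Hypothetical helper: poll until the batch reports that processing has ended.
# Assumption: `batches` behaves like anthropic.messages.batches, and
# `retrieve` returns an object with a `processing_status` field.
def wait_for_batch(batches, batch_id, interval: 60)
  loop do
    batch = batches.retrieve(batch_id)
    return batch if batch.processing_status.to_s == "ended"

    sleep(interval)
  end
end

# Hypothetical helper: map each custom_id to its response text.
# Assumption: `jsonl` holds one JSON result object per line.
# Requests that did not succeed map to nil.
def answers_by_custom_id(jsonl)
  jsonl.each_line.reject { |line| line.strip.empty? }.to_h do |line|
    entry = JSON.parse(line)
    result = entry.fetch("result")

    text =
      if result["type"] == "succeeded"
        # Join the text blocks of the response message
        result.dig("message", "content")
          .select { |block| block["type"] == "text" }
          .map { |block| block["text"] }
          .join
      end

    [entry.fetch("custom_id"), text]
  end
end
```

Keying on `custom_id` rather than on line position keeps `my-first-request` and `my-second-request` paired with the right answers regardless of the order in which results come back.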

## Next steps

<CardGroup cols={2}>
  <Card title="Vision" icon="image" href="https://platform.claude.com/docs/en/build-with-claude/vision">
    Learn how to count an image’s visual tokens and which limitations PDFs share with other vision tasks.
  </Card>

  <Card title="Try PDF examples" icon="file" href="https://platform.claude.com/cookbook/multimodal-getting-started-with-vision">
    Explore practical examples of PDF processing in the Claude Cookbook recipe.
  </Card>

  <Card title="View API reference" icon="code" href="https://platform.claude.com/docs/en/api/messages/create">
    See the complete API documentation for PDF support.
  </Card>
</CardGroup>

## Availability

PDF support is available on every model. It is eligible for zero data retention and HIPAA readiness, subject to the conditions listed under [Data handling](#data-handling).

### API support

* **[Messages API](https://platform.claude.com/docs/en/build-with-claude/working-with-messages)**: Always on.
* **[Managed Agents](https://platform.claude.com/docs/en/managed-agents/overview)**: Always on.

#### Claude API, [Claude Platform on AWS](https://platform.claude.com/docs/en/build-with-claude/claude-platform-on-aws), [Claude Models on Google Cloud (Anthropic managed)](https://platform.claude.com/docs/en/build-with-claude/claude-models-on-google-cloud/anthropic-managed)

| API | Status | Models |
| ----- | ----- | ----- |
| [Messages API](https://platform.claude.com/docs/en/build-with-claude/working-with-messages) | Available | [All models](https://platform.claude.com/docs/en/models/overview) |
| [Managed Agents](https://platform.claude.com/docs/en/managed-agents/overview) | Available | All models |

#### [Amazon Bedrock](https://platform.claude.com/docs/en/build-with-claude/claude-in-amazon-bedrock)

| API | Status | Models |
| ----- | ----- | ----- |
| [Messages API](https://platform.claude.com/docs/en/build-with-claude/working-with-messages) | Available<sup>1</sup> | All models |
| [Managed Agents](https://platform.claude.com/docs/en/managed-agents/overview) | Available<sup>1</sup> | All models |

1. Base64 sources only.

#### [Amazon Bedrock (bedrock-runtime)](https://platform.claude.com/docs/en/build-with-claude/claude-on-amazon-bedrock-legacy), [Claude Models on Google Cloud (Google managed)](https://platform.claude.com/docs/en/build-with-claude/claude-models-on-google-cloud/google-managed)

| API | Status | Models |
| ----- | ----- | ----- |
| [Messages API](https://platform.claude.com/docs/en/build-with-claude/working-with-messages) | Available<sup>1</sup> | All models |

1. Base64 sources only.

#### [Microsoft Foundry](https://platform.claude.com/docs/en/build-with-claude/claude-in-microsoft-foundry)

| API | Status | Models |
| ----- | ----- | ----- |
| [Messages API](https://platform.claude.com/docs/en/build-with-claude/working-with-messages) | Available<sup>1</sup> | All models |

1. `file_id` sources need a Hosted on Anthropic deployment.
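
If one codebase targets several platforms, the footnotes above can be encoded as a small source selector. This is a minimal sketch: the platform symbols, the `pdf_source` helper, and the `hosted_on_anthropic` flag are hypothetical names rather than SDK identifiers, and the `file` source shape is assumed to be `{type: "file", file_id: ...}`.

```ruby
# Hypothetical platform labels for the platforms that accept base64 sources only
BASE64_ONLY_PLATFORMS = %i[bedrock bedrock_runtime google_managed].freeze

# Hypothetical helper: build the `source` field of a document block.
# Prefers a file_id when the platform allows it, otherwise sends base64.
def pdf_source(platform, pdf_bytes:, file_id: nil, hosted_on_anthropic: false)
  file_allowed =
    if BASE64_ONLY_PLATFORMS.include?(platform)
      false
    elsif platform == :foundry
      # file_id sources need a Hosted on Anthropic deployment
      hosted_on_anthropic
    else
      true
    end

  if file_id && file_allowed
    # Assumption: file sources use this shape
    {type: "file", file_id: file_id}
  else
    # Encode as base64 without newlines
    {type: "base64", media_type: "application/pdf", data: [pdf_bytes].pack("m0")}
  end
end
```

Base64 is the fallback because none of the footnotes above restrict it.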

### Data handling

For feature eligibility across the API, see the [data handling overview](https://platform.claude.com/docs/en/manage-claude/api-and-data-retention#feature-eligibility).

| Item | Zero data retention | HIPAA |
| ----- | ----- | ----- |
| Status | Eligible (restrictions apply to [Covered Models](https://platform.claude.com/docs/en/manage-claude/api-and-data-retention#model-specific-data-retention-requirements)) | Eligible |
| Details | — | HIPAA eligibility applies to PDFs sent inline through the Messages API, not through the Files API. |

Applicable endpoints:

* `/v1/messages`
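
Because HIPAA eligibility excludes PDFs sent through the Files API, an application could screen its messages before calling `/v1/messages`. The sketch below shows one way to do that. The helper name is hypothetical, it assumes symbol-keyed messages like those in the Ruby example above and a Files API source type of `"file"`, and it covers only this one condition from the table.

```ruby
# Hypothetical helper: return the document blocks that reference the Files API.
# Assumption: such blocks have a source type of "file".
# Only top-level content blocks are inspected.
def files_api_documents(messages)
  messages
    .flat_map { |message| message[:content].is_a?(Array) ? message[:content] : [] }
    .select { |block| block[:type] == "document" && block.dig(:source, :type) == "file" }
end

# Placeholder data standing in for a real base64-encoded PDF
messages = [
  {
    role: "user",
    content: [
      {
        type: "document",
        source: {type: "base64", media_type: "application/pdf", data: ["%PDF-1.7"].pack("m0")}
      },
      {type: "text", text: "Extract 5 key insights from this document."}
    ]
  }
]

# Stop before sending if any PDF is not inline
raise "Send PDFs inline instead of by file_id" unless files_api_documents(messages).empty?
```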
