---
title: Coordinates and bounding boxes
url: https://platform.claude.com/docs/en/build-with-claude/vision-coordinates
description: How Claude resizes images, and how to work with the pixel coordinates it returns for bounding boxes, points, and UI elements.
---

Claude can locate and label regions of an image (for example, returning bounding boxes for tables, form fields, chart elements, or UI components). This guide covers how Claude resizes images before processing them and how to work with the pixel coordinates it returns, so that boxes and points line up with your original image.

You’ll need this for OCR pipelines, form extraction, chart parsing, UI element location, and any task where you act on a specific region of an image. For sending images, supported formats, and per-model resolution limits, see [Vision](https://platform.claude.com/docs/en/build-with-claude/vision).

<Note>
  **Claude works best with absolute pixel coordinates.** Ask for them explicitly in your prompt. For example: *“Return the bounding box of each table as `[x1, y1, x2, y2]` (top-left and bottom-right corners) in pixel coordinates.”* Results are less reliable when you ask for normalized coordinates, as in *“Return bounding box coordinates between `0` and `1000`.”* Always ask for pixel coordinates and normalize in your own code if you need to. To get coordinates as machine-readable JSON instead of prose, define a schema with [structured outputs](https://platform.claude.com/docs/en/build-with-claude/structured-outputs), for example an object with an `[x1, y1, x2, y2]` array for each detected element.
</Note>
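
As a minimal sketch, one possible schema and a parser for its output might look like the following. The field names `elements`, `label`, and `bbox`, the `parse_boxes` helper, and the sample response are hypothetical; check the structured outputs page for which JSON Schema features are supported and how to attach the schema to a request.

```python
import json

# Hypothetical schema: one labeled pixel box for each detected element.
BOX_SCHEMA = {
    "type": "object",
    "properties": {
        "elements": {
            "type": "array",
            "items": {
                "type": "object",
                "properties": {
                    "label": {"type": "string"},
                    "bbox": {
                        "type": "array",
                        "items": {"type": "number"},
                        "description": "[x1, y1, x2, y2] in pixel coordinates",
                    },
                },
                "required": ["label", "bbox"],
                "additionalProperties": False,
            },
        }
    },
    "required": ["elements"],
    "additionalProperties": False,
}


def parse_boxes(text: str) -> list[tuple[str, tuple[float, float, float, float]]]:
    """Hypothetical helper: parse a JSON response into (label, box) pairs."""
    boxes = []
    for element in json.loads(text)["elements"]:
        # Unpacking raises ValueError unless there are exactly four values.
        x1, y1, x2, y2 = element["bbox"]
        if not (x1 < x2 and y1 < y2):
            raise ValueError(f"corners out of order: {element['bbox']}")
        boxes.append((element["label"], (x1, y1, x2, y2)))
    return boxes


# Illustrative response text, not real model output.
sample = '{"elements": [{"label": "table", "bbox": [40, 120, 880, 640]}]}'
print(parse_boxes(sample))  # [('table', (40, 120, 880, 640))]
```

The schema above doesn’t constrain the array length or the corner order, so the parser checks both in code.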

Coordinates follow the standard image convention: the origin `(0, 0)` is the top-left corner of the image, with x increasing to the right and y increasing downward. The coordinates Claude returns are pixel positions in the image Claude processes: your image after Claude resizes it to fit the model’s native resolution (see [How Claude resizes and pads images](https://platform.claude.com/docs/en/build-with-claude/vision-coordinates#how-claude-resizes-and-pads-images)). To get coordinates you can use directly, either pre-resize your image so the coordinates map one-to-one onto the image you have (see [Resize your image before uploading](https://platform.claude.com/docs/en/build-with-claude/vision-coordinates#resize-your-image-before-uploading)), or rescale the coordinates Claude returns (see [Rescale coordinates when you cannot pre-resize](https://platform.claude.com/docs/en/build-with-claude/vision-coordinates#rescale-coordinates-when-you-cannot-pre-resize)).
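
The following sketch shows what this convention means when you index into pixel data: y selects the row and x selects the column. The `crop` and `center` helpers are hypothetical, and treating the bottom-right corner as exclusive is an assumption made for this example.

```python
def crop(pixels: list[list[int]], box: tuple[int, int, int, int]) -> list[list[int]]:
    """Hypothetical helper: cut a [x1, y1, x2, y2] box out of row-major pixels."""
    x1, y1, x2, y2 = box
    # Rows are indexed by y (downward) and columns by x (rightward).
    # Assumption: the bottom-right corner (x2, y2) is exclusive.
    return [row[x1:x2] for row in pixels[y1:y2]]


def center(box: tuple[int, int, int, int]) -> tuple[float, float]:
    """Hypothetical helper: the midpoint of a box, for example a click target."""
    x1, y1, x2, y2 = box
    return ((x1 + x2) / 2, (y1 + y2) / 2)


# A 4x3 toy image where each value encodes its position as 10 * y + x.
pixels = [[10 * y + x for x in range(4)] for y in range(3)]
print(crop(pixels, (1, 0, 3, 2)))  # [[1, 2], [11, 12]]
print(center((1, 0, 3, 2)))  # (2.0, 1.0)
```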

<Note>
  Claude’s spatial reasoning has limits (see [Limitations](https://platform.claude.com/docs/en/build-with-claude/vision#limitations)). Coordinate accuracy is best when you state the expected coordinate format in your prompt and spot-check results visually before processing at scale.

  Small elements lose precision when an image is downscaled: for fine targets, crop the region of interest and send the crop (offset returned coordinates by the crop origin), or use a high-resolution-tier model.

  For [PDF support](https://platform.claude.com/docs/en/build-with-claude/pdf-support), pages are rasterized to images server-side at dimensions you don’t control, so the returned coordinates can’t be reliably mapped back onto the page. To work with coordinates on PDF content, rasterize the pages to images yourself and use the pre-resize approach.
</Note>
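
Both workarounds in the note come down to a small coordinate conversion. This sketch assumes the crop or rasterized page fits within the model’s limits (so Claude doesn’t resize it), and that the PDF page is unrotated with its origin at the bottom-left corner and units of 1/72 inch. The helper names and sample values are hypothetical.

```python
def crop_box_to_full_image(
    box: tuple[float, float, float, float], crop_origin: tuple[float, float]
) -> tuple[float, float, float, float]:
    """Hypothetical helper: shift a box found in a crop back onto the full image."""
    x1, y1, x2, y2 = box
    origin_x, origin_y = crop_origin  # top-left corner of the crop in the full image
    return (x1 + origin_x, y1 + origin_y, x2 + origin_x, y2 + origin_y)


def pixel_to_pdf_point(
    x: float, y: float, dpi: int, page_height_px: int
) -> tuple[float, float]:
    """Hypothetical helper: map a pixel on a page you rasterized to PDF points."""
    # Assumption: unrotated page, origin at the bottom-left, 72 points per inch.
    # Image y grows downward while PDF y grows upward, so flip the y axis.
    return (x * 72 / dpi, (page_height_px - y) * 72 / dpi)


print(crop_box_to_full_image((40, 25, 200, 60), (600, 900)))  # (640, 925, 800, 960)

# An A4 page rasterized at 100 DPI is about 827x1169 pixels.
print(pixel_to_pdf_point(200, 169, dpi=100, page_height_px=1169))  # (144.0, 720.0)
```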

## How Claude resizes and pads images

Claude keeps an image at its original size when it fits within both of the model’s image limits. Otherwise, Claude downscales it to the largest aspect-preserving size that satisfies both:

1. **Edge limit:** neither side exceeds the maximum edge length (1,568 px on the standard tier, 2,576 px on the high-resolution tier).
2. **Visual token limit:** the image’s token cost `⌈width / 28⌉ × ⌈height / 28⌉` does not exceed the model’s visual token budget (1,568 tokens on the standard tier, 4,784 on the high-resolution tier).

See [Resolution and token cost](https://platform.claude.com/docs/en/build-with-claude/vision#evaluate-image-size) for which models are in which tier.
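
The two limits are independent, so an image can exceed either one or both. As a minimal sketch, a check that reports which limit triggers a resize could look like this. The `TIERS` table restates the limits listed above; its keys and the `exceeded_limits` helper are hypothetical names.

```python
import math

# (max edge in pixels, max visual tokens). The dictionary keys are illustrative.
TIERS = {"standard": (1568, 1568), "high": (2576, 4784)}


def exceeded_limits(width: int, height: int, tier: str) -> list[str]:
    """Hypothetical helper: the limits an image exceeds (empty means no resize)."""
    max_edge, max_tokens = TIERS[tier]
    exceeded = []
    if max(width, height) > max_edge:
        exceeded.append("edge")
    if math.ceil(width / 28) * math.ceil(height / 28) > max_tokens:
        exceeded.append("tokens")
    return exceeded


print(exceeded_limits(2000, 400, "standard"))  # ['edge']
print(exceeded_limits(1400, 1000, "standard"))  # ['tokens']
print(exceeded_limits(1920, 1080, "standard"))  # ['edge', 'tokens']
print(exceeded_limits(1920, 1080, "high"))  # []
```

Both edge limits are multiples of 28 (56 × 28 and 92 × 28), so comparing the raw edge gives the same answer as comparing the edge rounded up to a whole patch.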

For nearly all photos and screenshots, the visual token limit determines the final size. The edge limit takes over only for elongated images such as panoramas or tall phone screenshots. Compute the size with the [reference implementation](https://platform.claude.com/docs/en/build-with-claude/vision-coordinates#resize-your-image-before-uploading) rather than scaling to the edge length by hand: on the standard tier, a 1920×1080 screenshot resizes to 1456×819, not 1568×882, so rescaling by the edge limit puts coordinates noticeably off target.
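
To see why 1568×882 is rejected and how far off the edge-limit assumption lands, this sketch works through the arithmetic. The point `(1400, 800)` is a made-up example of a coordinate Claude might return, and both helpers are hypothetical.

```python
import math


def tokens(width: int, height: int) -> int:
    """Visual token cost: one token for each 28x28 pixel patch."""
    return math.ceil(width / 28) * math.ceil(height / 28)


def to_original(
    point: tuple[int, int], resized: tuple[int, int], original: tuple[int, int]
) -> tuple[int, int]:
    """Hypothetical helper: rescale a point from the resized image to the original."""
    return (
        round(point[0] * original[0] / resized[0]),
        round(point[1] * original[1] / resized[1]),
    )


print(tokens(1568, 882))  # 1792, over the 1,568-token standard budget
print(tokens(1456, 819))  # 1560, within the budget

point = (1400, 800)  # illustrative coordinate in the 1456x819 image
print(to_original(point, (1456, 819), (1920, 1080)))  # (1846, 1055), correct
print(to_original(point, (1568, 882), (1920, 1080)))  # (1714, 980), wrong size assumed
```

The error grows with distance from the origin: here it is 132 px horizontally, enough to miss a button entirely.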

The token limit can also trigger a resize when neither side exceeds the edge limit. Overlooking this is the most common cause of misaligned coordinates. For example, an A4 page scanned at 130 DPI is 1075×1520 pixels: both sides are under 1,568 px, but it costs `39 × 55 = 2145` visual tokens, so Claude resizes it to 924×1307.

<Note>
  This example assumes a model on the standard resolution tier. A high-resolution-tier model doesn’t resize the same scan: 2,145 tokens is within its 4,784-token budget, so the coordinates it returns map directly onto the 1075×1520 original. Model tiers are listed in [Resolution and token cost](https://platform.claude.com/docs/en/build-with-claude/vision#evaluate-image-size).
</Note>
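
The following sketch reproduces the A4 arithmetic for both tiers and finds the highest whole DPI at which the page avoids a resize. It assumes a 210×297 mm page and a rasterizer that rounds to the nearest pixel; yours may round differently. The helper names are hypothetical.

```python
import math


def a4_pixels(dpi: int) -> tuple[int, int]:
    """Pixel size of a 210x297 mm page. Assumption: round to the nearest pixel."""
    return (round(210 / 25.4 * dpi), round(297 / 25.4 * dpi))


def fits(width: int, height: int, max_edge: int, max_tokens: int) -> bool:
    """Whether an image is within both the edge limit and the token limit."""
    token_cost = math.ceil(width / 28) * math.ceil(height / 28)
    return max(width, height) <= max_edge and token_cost <= max_tokens


def max_dpi_without_resize(max_edge: int, max_tokens: int) -> int:
    """Hypothetical helper: the highest whole DPI at which A4 still fits."""
    dpi = 1
    while fits(*a4_pixels(dpi + 1), max_edge, max_tokens):
        dpi += 1
    return dpi


print(a4_pixels(130))  # (1075, 1520)
print(fits(1075, 1520, 1568, 1568))  # False: resized on the standard tier
print(fits(1075, 1520, 2576, 4784))  # True: unchanged on the high-resolution tier
print(max_dpi_without_resize(1568, 1568))  # 111
print(max_dpi_without_resize(2576, 4784))  # 196
```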

Claude then pads every image, resized or not, on the bottom and right edges so that each side is a multiple of 28 pixels (924×1307 becomes 924×1316 in the example). The padding is empty: Claude perceives the padded image, but your content occupies only the unpadded, resized region. **Always normalize or rescale by the resized dimensions, not the padded dimensions**; dividing by the padded dimensions shrinks coordinates slightly along each padded axis.
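
As a quick check of that rule, this sketch maps the bottom edge of the resized A4 page back onto the 1520 px original using each height. The `padded_size` helper is a hypothetical name for the padding rule described above.

```python
import math


def padded_size(width: int, height: int) -> tuple[int, int]:
    """Hypothetical helper: round each side up to a multiple of 28 pixels."""
    return (math.ceil(width / 28) * 28, math.ceil(height / 28) * 28)


resized_w, resized_h = 924, 1307
padded_w, padded_h = padded_size(resized_w, resized_h)
print((padded_w, padded_h))  # (924, 1316)

y = 1307  # the bottom edge of the page content in the resized image
correct = round(y / resized_h * 1520, 1)
shifted = round(y / padded_h * 1520, 1)
print(correct)  # 1520.0, the bottom edge of the original
print(shifted)  # 1509.6, about 10 px too high
```

The width is already a multiple of 28, so only the y coordinates drift in this example.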

## Resize your image before uploading

The most reliable approach is to resize your image yourself before uploading, so the image you have is exactly the image Claude processes and the coordinates Claude returns need no conversion.

First check which resolution tier your model is on (see [Resolution and token cost](https://platform.claude.com/docs/en/build-with-claude/vision#evaluate-image-size)) and pass the matching edge and token limits. The following reference implementation computes the exact size Claude resizes an image to:

<CodeGroup exclude="shell">
  <CodeGroupItem language="cURL">
    Compute this size in code.
  </CodeGroupItem>

  <CodeGroupItem language="CLI">
    Compute this size in code.
  </CodeGroupItem>

  ```python Python
  import math


  def count_image_tokens(width: int, height: int) -> int:
      """Visual tokens consumed by an image: one token for each 28x28 pixel patch."""
      return math.ceil(width / 28) * math.ceil(height / 28)


  def resized_size(
      width: int,
      height: int,
      max_edge: int = 1568,
      max_tokens: int = 1568,
  ) -> tuple[int, int]:
      """The size Claude resizes an image to before padding.

      Defaults are for the standard resolution tier. For high-resolution-tier
      models, use max_edge=2576 and max_tokens=4784. Returns (width, height).
      Images that already fit within the limits are returned unchanged.
      """

      def fits(w: int, h: int) -> bool:
          return (
              math.ceil(w / 28) * 28 <= max_edge
              and math.ceil(h / 28) * 28 <= max_edge
              and count_image_tokens(w, h) <= max_tokens
          )

      if fits(width, height):
          return (width, height)
      if height > width:
          resized_h, resized_w = resized_size(height, width, max_edge, max_tokens)
          return (resized_w, resized_h)

      # Binary search along the long edge for the largest aspect-preserving
      # size that fits.
      aspect_ratio = width / height
      lo, hi = 1, width  # lo always fits; hi never fits
      while lo + 1 < hi:
          mid = (lo + hi) // 2
          if fits(mid, max(round(mid / aspect_ratio), 1)):
              lo = mid
          else:
              hi = mid
      return (lo, max(round(lo / aspect_ratio), 1))


  # The A4 example from "How Claude resizes and pads images":
  print(resized_size(1075, 1520))  # (924, 1307)

  # To apply the resize, use your image library, for example Pillow
  # (resize returns a new image rather than modifying it in place):
  # resized = image.resize(resized_size(*image.size))
  ```

  ```typescript TypeScript
  /** Visual tokens consumed by an image: one token for each 28x28 pixel patch. */
  function countImageTokens(width: number, height: number): number {
    return Math.ceil(width / 28) * Math.ceil(height / 28);
  }

  /**
   * Round half to even (banker's rounding), matching Python's round(). The
   * live API resolves exact .5 ties toward the even neighbor, so Math.round
   * (which rounds halves up) would compute a different size for some images.
   */
  function roundTiesToEven(value: number): number {
    const floor = Math.floor(value);
    if (value - floor !== 0.5) {
      return Math.round(value);
    }
    return floor % 2 === 0 ? floor : floor + 1;
  }

  /**
   * The size Claude resizes an image to before padding.
   *
   * Defaults are for the standard resolution tier. For high-resolution-tier
   * models, use maxEdge = 2576 and maxTokens = 4784. Returns [width, height].
   * Images that already fit within the limits are returned unchanged.
   */
  function resizedSize(
    width: number,
    height: number,
    maxEdge = 1568,
    maxTokens = 1568
  ): [number, number] {
    const fits = (w: number, h: number): boolean =>
      Math.ceil(w / 28) * 28 <= maxEdge &&
      Math.ceil(h / 28) * 28 <= maxEdge &&
      countImageTokens(w, h) <= maxTokens;

    if (fits(width, height)) {
      return [width, height];
    }
    if (height > width) {
      const [resizedH, resizedW] = resizedSize(height, width, maxEdge, maxTokens);
      return [resizedW, resizedH];
    }

    // Binary search along the long edge for the largest aspect-preserving
    // size that fits.
    const aspectRatio = width / height;
    let lo = 1; // lo always fits
    let hi = width; // hi never fits
    while (lo + 1 < hi) {
      const mid = Math.floor((lo + hi) / 2);
      if (fits(mid, Math.max(roundTiesToEven(mid / aspectRatio), 1))) {
        lo = mid;
      } else {
        hi = mid;
      }
    }
    return [lo, Math.max(roundTiesToEven(lo / aspectRatio), 1)];
  }

  // The A4 example from "How Claude resizes and pads images":
  console.log(resizedSize(1075, 1520)); // [ 924, 1307 ]

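  // To apply the resize, use your image library, for example sharp. Use
  // fit: "fill" so the image is scaled to the exact size instead of cropped:
  // const [width, height] = resizedSize(originalWidth, originalHeight);
  // await sharp(input).resize(width, height, { fit: "fill" }).toBuffer();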
  ```

  ```csharp C#
  // Visual tokens consumed by an image: one token for each 28x28 pixel patch.
  static int CountImageTokens(int width, int height)
  {
      return (width + 27) / 28 * ((height + 27) / 28); // ceil(w/28) * ceil(h/28)
  }

  // The size Claude resizes an image to before padding. Defaults are for the
  // standard resolution tier; for high-resolution-tier models, pass
  // maxEdge: 2576, maxTokens: 4784. Images that already fit within the limits
  // are returned unchanged.
  static (int Width, int Height) ResizedSize(
      int width, int height, int maxEdge = 1568, int maxTokens = 1568)
  {
      bool Fits(int w, int h) =>
          (w + 27) / 28 * 28 <= maxEdge
          && (h + 27) / 28 * 28 <= maxEdge
          && CountImageTokens(w, h) <= maxTokens;

      if (Fits(width, height))
      {
          return (width, height);
      }
      if (height > width)
      {
          (int resizedH, int resizedW) = ResizedSize(height, width, maxEdge, maxTokens);
          return (resizedW, resizedH);
      }

      // Binary search along the long edge for the largest aspect-preserving
      // size that fits. The short edge rounds half to even, matching the live
      // API at exact .5 ties (MidpointRounding.ToEven, Math.Round's default).
      double aspectRatio = (double)width / height;
      int lo = 1; // lo always fits
      int hi = width; // hi never fits
      while (lo + 1 < hi)
      {
          int mid = (lo + hi) / 2;
          if (Fits(mid, ShortEdge(mid)))
          {
              lo = mid;
          }
          else
          {
              hi = mid;
          }
      }
      return (lo, ShortEdge(lo));

      int ShortEdge(int longEdge) =>
          Math.Max((int)Math.Round(longEdge / aspectRatio, MidpointRounding.ToEven), 1);
  }

  // The A4 example from "How Claude resizes and pads images":
  Console.WriteLine(ResizedSize(1075, 1520)); // (924, 1307)
  ```

  ```go Go
  import "math" // The built-in max used below requires Go 1.21 or later.

  // countImageTokens returns the visual tokens consumed by an image: one token
  // for each 28x28 pixel patch.
  func countImageTokens(width, height int) int {
  	return ((width + 27) / 28) * ((height + 27) / 28) // ceil(w/28) * ceil(h/28)
  }

  // resizedSize returns the size Claude resizes an image to before padding, as
  // (width, height). Pass maxEdge 1568 and maxTokens 1568 for the standard
  // resolution tier, or 2576 and 4784 for the high-resolution tier. Images
  // that already fit within the limits are returned unchanged.
  // The A4 example from "How Claude resizes and pads images":
  // resizedSize(1075, 1520, 1568, 1568) returns (924, 1307).
  func resizedSize(width, height, maxEdge, maxTokens int) (int, int) {
  	fits := func(w, h int) bool {
  		return ((w+27)/28)*28 <= maxEdge &&
  			((h+27)/28)*28 <= maxEdge &&
  			countImageTokens(w, h) <= maxTokens
  	}

  	if fits(width, height) {
  		return width, height
  	}
  	if height > width {
  		resizedH, resizedW := resizedSize(height, width, maxEdge, maxTokens)
  		return resizedW, resizedH
  	}

  	// Binary search along the long edge for the largest aspect-preserving
  	// size that fits. The short edge rounds half to even (math.RoundToEven),
  	// matching the live API at exact .5 ties; math.Round would round them up.
  	aspectRatio := float64(width) / float64(height)
  	lo, hi := 1, width // lo always fits; hi never fits
  	for lo+1 < hi {
  		mid := (lo + hi) / 2
  		short := max(int(math.RoundToEven(float64(mid)/aspectRatio)), 1)
  		if fits(mid, short) {
  			lo = mid
  		} else {
  			hi = mid
  		}
  	}
  	return lo, max(int(math.RoundToEven(float64(lo)/aspectRatio)), 1)
  }
  ```

  ```java Java
  /** A resized image size, as returned by resizedSize. */
  record Size(int width, int height) {}

  /**
   * Visual tokens consumed by an image: one token for each 28x28 pixel patch.
   * Math.ceilDiv requires Java 18 or later.
   */
  static int countImageTokens(int width, int height) {
      return Math.ceilDiv(width, 28) * Math.ceilDiv(height, 28);
  }

  /**
   * The size Claude resizes an image to before padding.
   *
   * <p>Pass maxEdge 1568 and maxTokens 1568 for the standard resolution tier,
   * or 2576 and 4784 for the high-resolution tier. Images that already fit
   * within the limits are returned unchanged.
   *
   * <p>The A4 example from "How Claude resizes and pads images":
   * resizedSize(1075, 1520, 1568, 1568) returns new Size(924, 1307).
   */
  static Size resizedSize(int width, int height, int maxEdge, int maxTokens) {
      if (fits(width, height, maxEdge, maxTokens)) {
          return new Size(width, height);
      }
      if (height > width) {
          Size rotated = resizedSize(height, width, maxEdge, maxTokens);
          return new Size(rotated.height(), rotated.width());
      }

      // Binary search along the long edge for the largest aspect-preserving
      // size that fits. The short edge rounds half to even (Math.rint),
      // matching the live API at exact .5 ties; Math.round would round them up.
      double aspectRatio = (double) width / height;
      int lo = 1; // lo always fits
      int hi = width; // hi never fits
      while (lo + 1 < hi) {
          int mid = (lo + hi) / 2;
          if (fits(mid, shortEdge(mid, aspectRatio), maxEdge, maxTokens)) {
              lo = mid;
          } else {
              hi = mid;
          }
      }
      return new Size(lo, shortEdge(lo, aspectRatio));
  }

  private static boolean fits(int width, int height, int maxEdge, int maxTokens) {
      return Math.ceilDiv(width, 28) * 28 <= maxEdge
          && Math.ceilDiv(height, 28) * 28 <= maxEdge
          && countImageTokens(width, height) <= maxTokens;
  }

  private static int shortEdge(int longEdge, double aspectRatio) {
      return Math.max((int) Math.rint(longEdge / aspectRatio), 1);
  }
  ```

  ```php PHP
  // Visual tokens consumed by an image: one token for each 28x28 pixel patch.
  function countImageTokens(int $width, int $height): int
  {
      return intdiv($width + 27, 28) * intdiv($height + 27, 28);
  }

  /**
   * The size Claude resizes an image to before padding, as [width, height].
   *
   * Defaults are for the standard resolution tier. For high-resolution-tier
   * models, pass maxEdge: 2576, maxTokens: 4784. Images that already fit
   * within the limits are returned unchanged.
   */
  function resizedSize(int $width, int $height, int $maxEdge = 1568, int $maxTokens = 1568): array
  {
      $fits = fn (int $w, int $h): bool =>
          intdiv($w + 27, 28) * 28 <= $maxEdge
          && intdiv($h + 27, 28) * 28 <= $maxEdge
          && countImageTokens($w, $h) <= $maxTokens;

      if ($fits($width, $height)) {
          return [$width, $height];
      }
      if ($height > $width) {
          [$resizedH, $resizedW] = resizedSize($height, $width, $maxEdge, $maxTokens);
          return [$resizedW, $resizedH];
      }

      // Binary search along the long edge for the largest aspect-preserving
      // size that fits. The short edge rounds half to even
      // (PHP_ROUND_HALF_EVEN), matching the live API at exact .5 ties.
      $aspectRatio = $width / $height;
      $lo = 1; // lo always fits
      $hi = $width; // hi never fits
      while ($lo + 1 < $hi) {
          $mid = intdiv($lo + $hi, 2);
          $short = max((int) round($mid / $aspectRatio, 0, PHP_ROUND_HALF_EVEN), 1);
          if ($fits($mid, $short)) {
              $lo = $mid;
          } else {
              $hi = $mid;
          }
      }

      return [$lo, max((int) round($lo / $aspectRatio, 0, PHP_ROUND_HALF_EVEN), 1)];
  }

  // The A4 example from "How Claude resizes and pads images":
  [$resizedWidth, $resizedHeight] = resizedSize(1075, 1520);
  echo "({$resizedWidth}, {$resizedHeight})\n"; // (924, 1307)
  ```

  ```ruby Ruby
  # Visual tokens consumed by an image: one token for each 28x28 pixel patch.
  # Integer#ceildiv requires Ruby 3.2 or later.
  def count_image_tokens(width, height)
    width.ceildiv(28) * height.ceildiv(28)
  end

  # The size Claude resizes an image to before padding, as [width, height].
  #
  # Defaults are for the standard resolution tier. For high-resolution-tier
  # models, pass 2576 and 4784 as the positional max_edge and max_tokens
  # arguments. Images that already fit within the limits are returned unchanged.
  def resized_size(width, height, max_edge = 1568, max_tokens = 1568)
    fits = lambda do |w, h|
      w.ceildiv(28) * 28 <= max_edge &&
        h.ceildiv(28) * 28 <= max_edge &&
        count_image_tokens(w, h) <= max_tokens
    end

    return [width, height] if fits.call(width, height)

    if height > width
      resized_h, resized_w = resized_size(height, width, max_edge, max_tokens)
      return [resized_w, resized_h]
    end

    # Binary search along the long edge for the largest aspect-preserving
    # size that fits. The short edge rounds half to even (round(half: :even)),
    # matching the live API at exact .5 ties.
    aspect_ratio = width.fdiv(height)
    lo = 1      # lo always fits
    hi = width  # hi never fits
    while lo + 1 < hi
      mid = (lo + hi) / 2
      short = [(mid / aspect_ratio).round(half: :even), 1].max
      if fits.call(mid, short)
        lo = mid
      else
        hi = mid
      end
    end

    [lo, [(lo / aspect_ratio).round(half: :even), 1].max]
  end

  # The A4 example from "How Claude resizes and pads images":
  p resized_size(1075, 1520) # => [924, 1307]
  ```

  ```rust Rust
  /// Visual tokens consumed by an image: one token for each 28x28 pixel patch.
  fn count_image_tokens(width: u32, height: u32) -> u32 {
      width.div_ceil(28) * height.div_ceil(28)
  }

  /// The size Claude resizes an image to before padding, as (width, height).
  ///
  /// Pass max_edge 1568 and max_tokens 1568 for the standard resolution tier, or 2576 and 4784 for
  /// the high-resolution tier. Images that already fit within the limits are returned unchanged.
  ///
  /// The A4 example from "How Claude resizes and pads images":
  /// resized_size(1075, 1520, 1568, 1568) returns (924, 1307).
  fn resized_size(width: u32, height: u32, max_edge: u32, max_tokens: u32) -> (u32, u32) {
      let fits = |width: u32, height: u32| {
          width.max(height).next_multiple_of(28) <= max_edge
              && count_image_tokens(width, height) <= max_tokens
      };

      if fits(width, height) {
          return (width, height);
      }
      if height > width {
          let (resized_height, resized_width) = resized_size(height, width, max_edge, max_tokens);
          return (resized_width, resized_height);
      }

      // The short edge rounds half to even, matching the live API at exact 0.5 ties.
      // f64::round_ties_even requires Rust 1.77 or later.
      let aspect_ratio = f64::from(width) / f64::from(height);
      let short_edge = |long: u32| (f64::from(long) / aspect_ratio).round_ties_even().max(1.0) as u32;

      // Binary search along the long edge for the largest aspect-preserving size that fits.
      let (mut lo, mut hi) = (1, width); // lo always fits; hi never fits
      while lo + 1 < hi {
          let mid = (lo + hi) / 2;
          if fits(mid, short_edge(mid)) {
              lo = mid;
          } else {
              hi = mid;
          }
      }
      (lo, short_edge(lo))
  }
  ```
</CodeGroup>

Then use the helper in your pipeline:

1. Resize the image to the dimensions returned by the resize helper. If the image already fits within the model’s limits, the helper returns its dimensions unchanged and no resize is needed.
2. [Send the resized image](https://platform.claude.com/docs/en/build-with-claude/vision#send-images-to-claude) to the API. Don’t pad it yourself. Claude handles padding, and padding doesn’t shift the coordinate origin.
3. In your prompt, ask explicitly for pixel coordinates. For example: *“Return the click point for the Submit button as `[x, y]` in pixel coordinates.”*
4. Use the returned coordinates directly against the image you sent. If you need normalized coordinates, divide by the dimensions of the image you sent, not by the original image’s dimensions and not by the padded dimensions.
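
Steps 2 through 4 can be sketched as follows, assuming you already hold the resized PNG bytes and that Claude replies with only the JSON array. The `build_message` and `normalize_point` helpers, the second sentence of the prompt, and the sample reply are hypothetical.

```python
import base64
import json

PROMPT = (
    "Return the click point for the Submit button as [x, y] in pixel coordinates. "
    "Reply with only the JSON array."  # assumption: keeps the reply parseable
)


def build_message(resized_png: bytes) -> dict:
    """Hypothetical helper: a user message with the unpadded, resized image."""
    return {
        "role": "user",
        "content": [
            {
                "type": "image",
                "source": {
                    "type": "base64",
                    "media_type": "image/png",
                    "data": base64.b64encode(resized_png).decode("ascii"),
                },
            },
            {"type": "text", "text": PROMPT},
        ],
    }


def normalize_point(reply: str, sent_w: int, sent_h: int) -> tuple[float, float]:
    """Hypothetical helper: divide by the dimensions of the image you sent."""
    x, y = json.loads(reply)
    return (x / sent_w, y / sent_h)


# Illustrative reply for an image sent at 1456x819, not real model output.
rel_x, rel_y = normalize_point("[364, 273]", 1456, 819)
print(round(rel_x, 3), round(rel_y, 3))  # 0.25 0.333
```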

<Note>
  The [Token counting](https://platform.claude.com/docs/en/build-with-claude/token-counting) endpoint estimates an image’s token cost from its dimensions without fully processing it, so a successful count doesn’t mean the image is within the Messages API’s [request limits](https://platform.claude.com/docs/en/build-with-claude/vision#request-limits). An image can count successfully and still be rejected when you send it.
</Note>

## Turn resizing into an error with `transformations`

Pre-resizing only protects your coordinates while your pipeline keeps producing the right sizes. A new image source or a switch to a model on a different resolution tier can quietly reintroduce server-side resizing. To turn that silent drift into a visible error, set the optional `transformations` field on an image content block in a [Messages](https://platform.claude.com/docs/en/api/messages) request:

```json
{
  "type": "image",
  "source": { "type": "base64", "media_type": "image/png", "data": "..." },
  "transformations": { "oversized_image": "error" }
}
```

An image block that sets `"oversized_image": "error"` is a marked image. If a marked image would be resized, the request is rejected with a 400 `invalid_request_error` naming the image’s dimensions and the largest dimensions that fit. Whether an image triggers the rejection depends on the [limits of every model the request names](https://platform.claude.com/docs/en/build-with-claude/vision-coordinates#how-claude-resizes-and-pads-images): the 1920×1080 image in the following example is rejected for a standard-tier model but fits within the high-resolution tier:

```text wrap
messages.0.content.0: image dimensions 1920x1080 exceed the maximum image size of a model named on this request and would be downsized to 1456x819; scale the image to at most 1456x819 or set the image's oversized_image setting to "downsize"
```

Rescale to the reported target and resend: the target is the largest size, at your image’s aspect ratio, that every model named on the request accepts. For how marked images interact with server-side fallback, see the [server-side fallback beta](https://platform.claude.com/docs/en/build-with-claude/refusals-and-fallback/server-side-fallback/requests#other-features). In every mode, a marked image is never served resized.
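
If you want to automate the retry, one option is to read the target size out of the error message. This sketch assumes the message keeps the wording quoted above, which may change, so the hypothetical `target_size` helper returns `None` when the pattern doesn’t match.

```python
import re
from typing import Optional

# Assumption: the message keeps the phrase "at most <width>x<height>".
TARGET_PATTERN = re.compile(r"at most (\d+)x(\d+)")


def target_size(error_message: str) -> Optional[tuple[int, int]]:
    """Hypothetical helper: the (width, height) to rescale to, if reported."""
    match = TARGET_PATTERN.search(error_message)
    if match is None:
        return None
    return (int(match.group(1)), int(match.group(2)))


message = (
    "messages.0.content.0: image dimensions 1920x1080 exceed the maximum image "
    "size of a model named on this request and would be downsized to 1456x819; "
    "scale the image to at most 1456x819 or set the image's oversized_image "
    'setting to "downsize"'
)
print(target_size(message))  # (1456, 819)
```

When the helper returns `None`, surface the error or compute the size with the resize helper instead of retrying blindly.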

Each image has its own setting. `"oversized_image": "downsize"` (the default when the field is omitted) keeps automatic resizing as described on this page. Each image block is checked only against its own setting, so one request can mix images whose dimensions matter (a screenshot you’ll click) with images where resizing is harmless (a logo). What the setting does and does not change:

* [Padding](https://platform.claude.com/docs/en/build-with-claude/vision-coordinates#how-claude-resizes-and-pads-images) (which never discards content), format conversion, and orientation correction proceed as usual.
* The hard limits (8,000 px on the longest side, and the stricter per-image limit on [many-image requests](https://platform.claude.com/docs/en/build-with-claude/vision#request-limits)) are separate rejections; this setting never lets an image past them.
* Images supplied by URL or file ID are checked once their bytes have been fetched. Those rejections carry the same message without the leading position, so they don’t identify which image failed. Only embedded base64 images are named by position in the error.
* [PDF pages](https://platform.claude.com/docs/en/build-with-claude/pdf-support) are rasterized server-side at dimensions you don’t control; the `document` block does not accept the field (an image block nested inside a document’s content accepts it like any other).
* A marked image whose dimensions cannot be determined is rejected rather than passed through: that rejection reports that the image’s source dimensions could not be determined, not the resize message quoted earlier. No image that sets `"error"` reaches the model resized.
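
Because the setting is per image, a single message can mark only the images whose coordinates you act on. The following sketch builds such a message; the `image_block` helper, its `exact_size` parameter, the placeholder bytes, and the prompt text are hypothetical.

```python
import base64


def image_block(png_bytes: bytes, exact_size: bool) -> dict:
    """Hypothetical helper: a base64 image block, optionally marked."""
    block = {
        "type": "image",
        "source": {
            "type": "base64",
            "media_type": "image/png",
            "data": base64.b64encode(png_bytes).decode("ascii"),
        },
    }
    if exact_size:
        # Reject the request rather than resize this image.
        block["transformations"] = {"oversized_image": "error"}
    # Omitting the field keeps the default "downsize" behavior.
    return block


# Placeholder bytes stand in for real PNG files.
content = [
    image_block(b"screenshot-bytes", exact_size=True),  # you will click on this one
    image_block(b"logo-bytes", exact_size=False),  # resizing is harmless here
    {"type": "text", "text": "Return the logo's position in the screenshot as [x, y] in pixel coordinates."},
]
print(["transformations" in block for block in content])  # [True, False, False]
```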

The [Token counting](https://platform.claude.com/docs/en/build-with-claude/token-counting) endpoint also honors `transformations` and rejects an embedded image exactly as the Messages API would, so you can check before running inference whether an embedded image fits without being resized. Token counting rejects images supplied by URL or file ID rather than fetching them, so a marked image from those sources is checked only when you send the Messages request.
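
A preflight check along these lines might look like the following minimal sketch. The helper names are hypothetical.

```python
import json
import os
import urllib.error
import urllib.request
from typing import Callable

COUNT_URL = "https://api.anthropic.com/v1/messages/count_tokens"


def post_count_tokens(payload: dict) -> tuple[int, dict]:
    """POST the payload and return (HTTP status, parsed JSON body)."""
    request = urllib.request.Request(
        COUNT_URL,
        data=json.dumps(payload).encode("utf-8"),
        headers={
            "content-type": "application/json",
            "x-api-key": os.environ["ANTHROPIC_API_KEY"],
            "anthropic-version": "2026-10-21",
        },
    )
    try:
        with urllib.request.urlopen(request) as response:
            return response.status, json.load(response)
    except urllib.error.HTTPError as error:
        return error.code, json.load(error)


def fits_without_resize(
    png_base64: str,
    model: str,
    post: Callable[[dict], tuple[int, dict]] = post_count_tokens,
) -> bool:
    """Hypothetical helper: True if the embedded image would not be resized."""
    image = {
        "type": "image",
        "source": {"type": "base64", "media_type": "image/png", "data": png_base64},
        "transformations": {"oversized_image": "error"},
    }
    status, body = post({"model": model, "messages": [{"role": "user", "content": [image]}]})
    if status == 200:
        return True
    # Errors look like {"error": {"message": "..."}}.
    message = body.get("error", {}).get("message", "")
    if status == 400 and "would be downsized" in message:
        return False
    raise RuntimeError(f"unexpected response {status}: {message}")
```

Passing `post` as a parameter lets you substitute a stub in tests. A `True` result means only that the image won’t be resized; it can still fail other request limits.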

## Rescale coordinates when you cannot pre-resize

If you cannot pre-resize (for example, when the image comes from an upstream system you can’t modify), use the resize helper from [Resize your image before uploading](https://platform.claude.com/docs/en/build-with-claude/vision-coordinates#resize-your-image-before-uploading) to recover the dimensions of the image Claude processed, then map the coordinates Claude returns into normalized coordinates or back onto your original image. Pass the tier limits that match the model you called: the wrong tier’s limits recover the wrong resized dimensions and silently shift every coordinate. This approach requires knowing the pixel dimensions of the image you uploaded, so it does not apply to PDF uploads.

Unless an image opts into an [oversized-image error](https://platform.claude.com/docs/en/build-with-claude/vision-coordinates#oversized-image-error), Claude resizes oversized images rather than rejecting them, up to the API’s [request limits](https://platform.claude.com/docs/en/build-with-claude/vision#request-limits). Beyond those limits, the request fails with a validation error.

Screenshots and zoom images that you return to the [computer use](https://platform.claude.com/docs/en/agents-and-tools/tool-use/computer-use-tool#handle-coordinate-scaling-for-higher-resolutions) and [browser use](https://platform.claude.com/docs/en/agents-and-tools/tool-use/browser-use-tool#targets-and-coordinates) toolsets are an exception to automatic resizing. The API rejects a `tool_result` image that exceeds the model’s limits with a validation error instead of resizing it. Resize those images in your application before returning them, then scale the coordinates Claude returns back to your screen’s dimensions.
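
For a tool loop, the conversion back to the screen can be sketched as follows. The example assumes a 2560×1440 screen whose screenshot you resized to 1456×819 (the size the resize helper returns with standard-tier limits); the `to_screen` helper and its clamping are illustrative choices.

```python
def to_screen(
    x: float, y: float, sent: tuple[int, int], screen: tuple[int, int]
) -> tuple[int, int]:
    """Hypothetical helper: map a point in the screenshot you sent to the screen."""
    sent_w, sent_h = sent
    screen_w, screen_h = screen
    screen_x = round(x * screen_w / sent_w)
    screen_y = round(y * screen_h / sent_h)
    # Clamp so a point on the image edge stays on a valid screen pixel.
    return (
        min(max(screen_x, 0), screen_w - 1),
        min(max(screen_y, 0), screen_h - 1),
    )


print(to_screen(728, 273, sent=(1456, 819), screen=(2560, 1440)))  # (1280, 480)
print(to_screen(1456, 819, sent=(1456, 819), screen=(2560, 1440)))  # (2559, 1439)
```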

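For images that Claude resized server-side, the following helper converts a returned pixel coordinate to relative coordinates in `[0, 1]`. Multiply the result by your original dimensions to map it back onto the original image:

<CodeGroup exclude="shell">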
  <CodeGroupItem language="cURL">
    Convert the coordinates in code.
  </CodeGroupItem>

  <CodeGroupItem language="CLI">
    Convert the coordinates in code.
  </CodeGroupItem>

  ```python Python
  # This helper calls resized_size from the resize example on this page.
  def to_relative_coordinates(
      x: float,
      y: float,
      original_width: int,
      original_height: int,
      max_edge: int = 1568,
      max_tokens: int = 1568,
  ) -> tuple[float, float]:
      """Map a pixel coordinate returned by Claude to relative coordinates in [0, 1].

      Pass the dimensions of the image you uploaded. For high-resolution-tier
      models, use max_edge=2576 and max_tokens=4784.
      """
      resized_w, resized_h = resized_size(
          original_width, original_height, max_edge, max_tokens
      )
      return (x / resized_w, y / resized_h)


  # A table corner Claude returns at (462, 653.5) on the resized A4 page maps
  # back onto the 1075x1520 original like this:
  rel_x, rel_y = to_relative_coordinates(462, 653.5, 1075, 1520)
  print((rel_x * 1075, rel_y * 1520))  # (537.5, 760.0)
  ```

  ```typescript TypeScript
  // This helper calls resizedSize from the resize example on this page.
  /**
   * Map a pixel coordinate returned by Claude to relative coordinates in [0, 1].
   *
   * Pass the dimensions of the image you uploaded. For high-resolution-tier
   * models, use maxEdge = 2576 and maxTokens = 4784.
   */
  function toRelativeCoordinates(
    x: number,
    y: number,
    originalWidth: number,
    originalHeight: number,
    maxEdge = 1568,
    maxTokens = 1568
  ): [number, number] {
    const [resizedW, resizedH] = resizedSize(originalWidth, originalHeight, maxEdge, maxTokens);
    return [x / resizedW, y / resizedH];
  }

  // A table corner Claude returns at (462, 653.5) on the resized A4 page maps
  // back onto the 1075x1520 original like this:
  const [relX, relY] = toRelativeCoordinates(462, 653.5, 1075, 1520);
  console.log([relX * 1075, relY * 1520]); // [ 537.5, 760 ]
  ```

  ```csharp C#
  // This helper calls ResizedSize from the resize example on this page.
  // Map a pixel coordinate returned by Claude to relative coordinates in
  // [0, 1]. Pass the dimensions of the image you uploaded, and the same tier
  // limits used for ResizedSize.
  static (double X, double Y) ToRelativeCoordinates(
      double x, double y, int originalWidth, int originalHeight,
      int maxEdge = 1568, int maxTokens = 1568)
  {
      (int resizedW, int resizedH) =
          ResizedSize(originalWidth, originalHeight, maxEdge, maxTokens);
      return (x / resizedW, y / resizedH);
  }

  // A table corner Claude returns at (462, 653.5) on the resized A4 page maps
  // back onto the 1075x1520 original like this:
  (double relX, double relY) = ToRelativeCoordinates(462, 653.5, 1075, 1520);
  Console.WriteLine((relX * 1075, relY * 1520)); // (537.5, 760)
  ```

  ```go Go
  // This helper calls resizedSize from the resize example on this page.

  // toRelativeCoordinates maps a pixel coordinate returned by Claude to
  // relative coordinates in [0, 1]. Pass the dimensions of the image you
  // uploaded, and the same tier limits used for resizedSize.
  func toRelativeCoordinates(
  	x, y float64,
  	originalWidth, originalHeight, maxEdge, maxTokens int,
  ) (float64, float64) {
  	resizedW, resizedH := resizedSize(originalWidth, originalHeight, maxEdge, maxTokens)
  	return x / float64(resizedW), y / float64(resizedH)
  }

  // To map back to your original image's pixel space, multiply by the original
  // dimensions. For a table corner returned at (462, 653.5) on the resized A4
  // page:
  //
  //	relX, relY := toRelativeCoordinates(462, 653.5, 1075, 1520, 1568, 1568)
  //
  // (relX*1075, relY*1520) is (537.5, 760) on the 1075x1520 original.
  ```

  ```java Java
  // This helper calls resizedSize from the resize example on this page.
  /** A coordinate scaled into the [0, 1] range on both axes. */
  record RelativeCoordinate(double x, double y) {}

  /**
   * Map a pixel coordinate returned by Claude to relative coordinates in
   * [0, 1]. Pass the dimensions of the image you uploaded, and the same tier
   * limits used for resizedSize.
   */
  static RelativeCoordinate toRelativeCoordinates(
          double x, double y, int originalWidth, int originalHeight, int maxEdge, int maxTokens) {
      Size resized = resizedSize(originalWidth, originalHeight, maxEdge, maxTokens);
      return new RelativeCoordinate(x / resized.width(), y / resized.height());
  }

  // To map back to your original image's pixel space, multiply by the original
  // dimensions. For a table corner returned at (462, 653.5) on the resized A4
  // page:
  //
  //   RelativeCoordinate relative =
  //           toRelativeCoordinates(462, 653.5, 1075, 1520, 1568, 1568);
  //
  // (relative.x() * 1075, relative.y() * 1520) is (537.5, 760) on the
  // 1075x1520 original.
  ```

  ```php PHP
  // This helper calls resizedSize() from the resize example on this page.
  /**
   * Map a pixel coordinate returned by Claude to relative coordinates in
   * [0, 1], as [x, y]. Pass the dimensions of the image you uploaded, and the
   * same tier limits used for resizedSize.
   */
  function toRelativeCoordinates(
      float $x,
      float $y,
      int $originalWidth,
      int $originalHeight,
      int $maxEdge = 1568,
      int $maxTokens = 1568,
  ): array {
      [$resizedW, $resizedH] = resizedSize($originalWidth, $originalHeight, $maxEdge, $maxTokens);

      return [$x / $resizedW, $y / $resizedH];
  }

  // A table corner Claude returns at (462, 653.5) on the resized A4 page maps
  // back onto the 1075x1520 original like this:
  [$relX, $relY] = toRelativeCoordinates(462, 653.5, 1075, 1520);
  echo '(' . $relX * 1075 . ', ' . $relY * 1520 . ")\n"; // (537.5, 760)
  ```

  ```ruby Ruby
  # This helper calls resized_size from the resize example on this page.

  # Map a pixel coordinate returned by Claude to relative coordinates in
  # [0, 1], as [x, y]. Pass the dimensions of the image you uploaded, and the
  # same tier limits used for resized_size.
  def to_relative_coordinates(
    x, y, original_width, original_height, max_edge = 1568, max_tokens = 1568
  )
    resized_w, resized_h = resized_size(original_width, original_height, max_edge, max_tokens)
    [x.fdiv(resized_w), y.fdiv(resized_h)]
  end

  # A table corner Claude returns at (462, 653.5) on the resized A4 page maps
  # back onto the 1075x1520 original like this:
  rel_x, rel_y = to_relative_coordinates(462, 653.5, 1075, 1520)
  p [rel_x * 1075, rel_y * 1520] # => [537.5, 760.0]
  ```

  ```rust Rust
  // This helper calls resized_size from the resize example on this page.

  /// Map a pixel coordinate returned by Claude to relative coordinates in [0, 1].
  ///
  /// Pass the dimensions of the image you uploaded, and the same tier limits used for resized_size.
  fn to_relative_coordinates(
      x: f64,
      y: f64,
      original_width: u32,
      original_height: u32,
      max_edge: u32,
      max_tokens: u32,
  ) -> (f64, f64) {
      let (width, height) = resized_size(original_width, original_height, max_edge, max_tokens);
      (x / f64::from(width), y / f64::from(height))
  }

  fn main() {
      // A table corner Claude returns at (462, 653.5) on the resized A4 page maps
      // back onto the 1075x1520 original like this:
      let (rel_x, rel_y) = to_relative_coordinates(462.0, 653.5, 1075, 1520, 1568, 1568);
      let original_point = (rel_x * 1075.0, rel_y * 1520.0);
      println!("{original_point:?}"); // (537.5, 760.0)
  }
  ```
</CodeGroup>

Padding is applied only to the bottom and right edges, so the origin doesn’t shift and a per-axis linear rescale is sufficient. Clamp returned coordinates to the resized dimensions before rescaling, so a point slightly outside the image can’t map outside your original.
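
The following minimal sketch shows one way to clamp and then rescale a whole `[x1, y1, x2, y2]` box. The `clamp` and `box_to_original` helpers are hypothetical names, and the sample box is made up so that it overshoots two edges. The sketch assumes you already computed the resized dimensions: here 924x1307, the size implied by the A4 example, where `(462, 653.5)` is the center of the page.

```python
def clamp(value: float, upper: float) -> float:
    """Limit value to the range [0, upper]. Hypothetical helper."""
    return min(max(value, 0.0), upper)


def box_to_original(
    box: list[float],
    resized: tuple[int, int],
    original: tuple[int, int],
) -> list[float]:
    """Map a box from resized-image pixels to original-image pixels.

    Hypothetical helper. Both sizes are (width, height).
    """
    x1, y1, x2, y2 = box
    resized_w, resized_h = resized
    original_w, original_h = original
    # Clamp in resized space first, then rescale each axis independently.
    # No offset is needed because padding never moves the top-left origin.
    return [
        clamp(x1, resized_w) / resized_w * original_w,
        clamp(y1, resized_h) / resized_h * original_h,
        clamp(x2, resized_w) / resized_w * original_w,
        clamp(y2, resized_h) / resized_h * original_h,
    ]


# Illustrative box: x1 overshoots the left edge and y2 overshoots the bottom edge.
# Assumption: the 1075x1520 page was resized to 924x1307.
print(box_to_original([-3, 653.5, 462, 1310], (924, 1307), (1075, 1520)))
# [0.0, 760.0, 537.5, 1520.0]
```

The clamped range includes the width and height themselves, which suits box edges. If you use a coordinate to index a single pixel, you likely want to cap it at `width - 1` or `height - 1` after rounding.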

Multiply the relative coordinates by the width and height of whatever surface you act on: the original image, a full-resolution scan, or a screen. When you act on a screen whose screenshot pixels differ from its logical coordinates (as on HiDPI displays), also divide the result by the display scale factor. The [Computer use tool’s scaling guidance](https://platform.claude.com/docs/en/agents-and-tools/tool-use/computer-use-tool#handle-coordinate-scaling-for-higher-resolutions) covers that pattern.
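
As a rough sketch of the HiDPI case, the hypothetical `to_logical_point` helper below converts a relative coordinate into logical screen coordinates. The 2880x1800 screenshot size and the scale factor of 2 are illustrative assumptions, and the sketch assumes the same scale factor applies to both axes.

```python
def to_logical_point(
    rel_x: float,
    rel_y: float,
    screenshot_width: int,
    screenshot_height: int,
    scale_factor: float,
) -> tuple[float, float]:
    """Map a relative coordinate in [0, 1] to logical screen coordinates.

    Hypothetical helper. scale_factor is screenshot pixels per logical unit,
    assumed to be the same on both axes.
    """
    # Step 1: relative coordinates to screenshot pixels.
    pixel_x = rel_x * screenshot_width
    pixel_y = rel_y * screenshot_height
    # Step 2: screenshot pixels to logical coordinates.
    return pixel_x / scale_factor, pixel_y / scale_factor


# Assumption: a 2880x1800 screenshot of a display with a scale factor of 2.
print(to_logical_point(0.25, 0.5, 2880, 1800, 2.0))  # (360.0, 450.0)
```

With a scale factor of 1, screenshot pixels and logical coordinates match and the second step changes nothing.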

## Next steps

<CardGroup cols={2}>
  <Card title="Agent Skills" icon="stack" href="https://platform.claude.com/docs/en/agents-and-tools/agent-skills/overview">
    Agent Skills are modular capabilities that extend Claude’s functionality. Each Skill packages instructions, metadata, and optional resources (scripts, templates) that Claude uses automatically when relevant.
  </Card>

  <Card title="Computer use tool" icon="computer" href="https://platform.claude.com/docs/en/agents-and-tools/tool-use/computer-use-tool">
    Give Claude screenshot, mouse, and keyboard control of a desktop environment with the computer use tool.
  </Card>

  <Card title="PDF support" icon="file" href="https://platform.claude.com/docs/en/build-with-claude/pdf-support">
    Process PDFs with Claude. Extract text, analyze charts, and understand visual content from your documents.
  </Card>

  <Card title="Token counting" icon="calculator" href="https://platform.claude.com/docs/en/build-with-claude/token-counting">
    Count the tokens in a message before you send it to Claude. Use token counts to manage rate limits and costs, make model routing decisions, and fit prompts to a target length.
  </Card>
</CardGroup>