---
title: Using Agent Skills with the API
url: https://platform.claude.com/docs/en/build-with-claude/skills-guide
description: Learn how to use Agent Skills to extend Claude's capabilities through the API.
featureMetadata:
  status: stable
  zdr:
    eligibility: not-eligible
    note: Skill data retained according to standard policy.
  supportedModels:
    - claude-fable-5-2
    - claude-mythos-5-2
    - claude-fable-5-1
    - claude-mythos-5-1
    - claude-fable-5
    - claude-mythos-5
    - claude-mythos-preview
    - claude-opus-5-6
    - claude-opus-5-5
    - claude-opus-5
    - claude-sonnet-5-6
    - claude-sonnet-5-5
    - claude-sonnet-5
    - claude-haiku-5-5
    - claude-haiku-4-5-20251001
    - claude-opus-4-8
    - claude-opus-4-7
    - claude-opus-4-6
    - claude-sonnet-4-6
    - claude-opus-4-5-20251101
  supportedPlatforms:
    Claude API: stable
    Claude Platform on AWS: stable
    Claude Models on Google Cloud (Anthropic managed): stable
    Microsoft Foundry (hosted on Anthropic):
      availability: stable
      note: Hosted on Anthropic deployments only; the skill version download endpoint (`GET /v1/skills/{skill_id}/versions/{version}/content`) is not supported on Foundry.
---

Agent Skills extend Claude’s capabilities through organized folders of instructions, scripts, and resources. This guide shows you how to use pre-built and custom Skills through the API and how to create and manage custom Skills.

<Note>
  For the complete API reference, including request/response schemas and all parameters, see:

  * [Skill management API reference](https://platform.claude.com/docs/en/api/skills/list) - CRUD operations for Skills
  * [Skill versions API reference](https://platform.claude.com/docs/en/api/skills/versions/list) - Version management
</Note>

## Quick links

<CardGroup cols={2}>
  <Card title="Get started with Agent Skills in the API" icon="rocket" href="https://platform.claude.com/docs/en/agents-and-tools/agent-skills/quickstart">
    Learn how to use Agent Skills to create documents with the Claude API in under 10 minutes.
  </Card>

  <Card title="Skill authoring best practices" icon="hammer" href="https://platform.claude.com/docs/en/agents-and-tools/agent-skills/best-practices">
    Learn how to write effective Skills that Claude can discover and use successfully.
  </Card>
</CardGroup>

## Overview

<Note>
  For a detailed look at the architecture and real-world applications of Agent Skills, read the engineering blog post: [Equipping agents for the real world with Agent Skills](https://www.anthropic.com/engineering/equipping-agents-for-the-real-world-with-agent-skills).
</Note>

Skills integrate with the Messages API through the [code execution tool](https://platform.claude.com/docs/en/agents-and-tools/tool-use/code-execution-tool). Whether you use pre-built Skills managed by Anthropic or custom Skills you’ve uploaded, the request has the same shape: both require code execution and use the same `container` structure.

### Using Skills

You specify each Skill in the `container` parameter of the Messages API with a `skill_id`, a `type`, and an optional `version`. Skills run in the code execution environment regardless of their source.

You can use Skills from two sources:

| Aspect | Anthropic Skills | Custom Skills |
| ----- | ----- | ----- |
| **Type value** | `anthropic` | `custom` |
| **Skill IDs** | Short names: `pptx`, `xlsx`, `docx`, `pdf` | Generated: `skill_01AbCdEfGhIjKlMnOpQrStUv` |
| **Version format** | Date-based: `20251013` or `latest` | Version ID: `skver_01AbCdEfGhIjKlMnOpQrStUv` or `latest` |
| **Management** | Pre-built and maintained by Anthropic | Upload and manage through the [Skills API](https://platform.claude.com/docs/en/api/skills/create) |
| **Availability** | Available to all users | Private to your workspace |

The [List Skills endpoint](https://platform.claude.com/docs/en/api/skills/list) returns Skills from both sources (use the `source` parameter to filter). The request shape and execution environment are identical for both. They differ in where the Skills come from, how they’re identified and versioned, and how they’re managed.
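
To see how the filter might look over plain HTTP, here is a minimal sketch that uses only the Python standard library. It assumes the endpoint is `GET /v1/skills`, that `source` is a query parameter, and that it accepts the same values as `type` (`anthropic` or `custom`); confirm these against the endpoint reference. The helper names are hypothetical.

```python
import json
import urllib.parse
import urllib.request
from typing import Optional

# Assumption: the List Skills endpoint is served at this path.
SKILLS_URL = "https://api.anthropic.com/v1/skills"


def build_list_skills_request(
    api_key: str, source: Optional[str] = None
) -> urllib.request.Request:
    """Hypothetical helper: build, but do not send, a List Skills request."""
    url = SKILLS_URL
    if source is not None:
        # Assumption: `source` is a query parameter ("anthropic" or "custom").
        url += "?" + urllib.parse.urlencode({"source": source})
    headers = {"x-api-key": api_key, "anthropic-version": "2026-10-21"}
    return urllib.request.Request(url, headers=headers, method="GET")


def list_skills(api_key: str, source: Optional[str] = None) -> dict:
    """Hypothetical helper: send the request and return the decoded JSON body."""
    request = build_list_skills_request(api_key, source)
    with urllib.request.urlopen(request) as response:
        return json.load(response)


# Build a request for custom Skills only and inspect its URL (no network call).
print(build_list_skills_request("example-key", source="custom").full_url)
# https://api.anthropic.com/v1/skills?source=custom
```

Omitting `source` leaves the list unfiltered, so it covers both sources. The sketch reads a single response and does not handle pagination.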

### Prerequisites

To use Skills, you need:

1. **Credentials** for the Claude API (see [Authentication](https://platform.claude.com/docs/en/manage-claude/authentication)) or for a [cloud platform that offers Skills](https://platform.claude.com/docs/en/agents-and-tools/agent-skills/overview#feature-availability).
2. **[Code execution tool](https://platform.claude.com/docs/en/agents-and-tools/tool-use/code-execution-tool)** in your request’s `tools` array.

Skills require the code execution tool, so use a model listed in its [API support section](https://platform.claude.com/docs/en/agents-and-tools/tool-use/code-execution-tool#availability-feature-support).
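
If you assemble request parameters dynamically, a client-side check can catch a missing code execution tool before you send the request. This sketch uses a hypothetical `check_skills_request` helper and assumes that every version of the tool has a `type` starting with `code_execution_`, as `code_execution_20250825` does.

```python
def check_skills_request(params: dict) -> None:
    """Hypothetical helper: raise if Skills are requested without code execution."""
    container = params.get("container")
    uses_skills = isinstance(container, dict) and bool(container.get("skills"))
    # Assumption: all code execution tool versions share this type prefix.
    has_code_execution = any(
        tool.get("type", "").startswith("code_execution_")
        for tool in params.get("tools", [])
    )
    if uses_skills and not has_code_execution:
        raise ValueError("Skills require the code execution tool in `tools`.")


params = {
    "container": {"skills": [{"type": "anthropic", "skill_id": "pptx"}]},
    "tools": [{"type": "code_execution_20250825", "name": "code_execution"}],
}
check_skills_request(params)  # Returns without raising: the tool is present.
```

The check covers only the `tools` array. It does not verify credentials or model support.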

***

## Using Skills in Messages

### Container parameter

Specify Skills in the `container` parameter of the Messages API. You can include up to 20 Skills per request.

The structure is identical for Anthropic and custom Skills. Specify the required `type` and `skill_id`, and optionally include `version` to pin a specific version:

<CodeGroup>
  ```bash cURL
  curl https://api.anthropic.com/v1/messages \
    -H "x-api-key: $ANTHROPIC_API_KEY" \
    -H "anthropic-version: 2026-10-21" \
    -H "content-type: application/json" \
    -d '{
      "model": "claude-opus-5-6",
      "max_tokens": 4096,
      "container": {
        "skills": [
          {
            "type": "anthropic",
            "skill_id": "pptx",
            "version": "latest"
          }
        ]
      },
      "messages": [{
        "role": "user",
        "content": "Create a presentation about renewable energy"
      }],
      "tools": [{
        "type": "code_execution_20250825",
        "name": "code_execution"
      }]
    }'
  ```

  ```bash CLI
  ant messages create <<'YAML'
  model: claude-opus-5-6
  max_tokens: 4096
  container:
    skills:
      - type: anthropic
        skill_id: pptx
        version: latest
  messages:
    - role: user
      content: Create a presentation about renewable energy
  tools:
    - type: code_execution_20250825
      name: code_execution
  YAML
  ```

  ```python Python
  import anthropic

  client = anthropic.Anthropic()

  response = client.messages.create(
      model="claude-opus-5-6",
      max_tokens=4096,
      container={
          "skills": [{"type": "anthropic", "skill_id": "pptx", "version": "latest"}]
      },
      messages=[
          {"role": "user", "content": "Create a presentation about renewable energy"}
      ],
      tools=[{"type": "code_execution_20250825", "name": "code_execution"}],
  )
  ```

  ```typescript TypeScript
  import Anthropic from "@anthropic-ai/sdk";

  const client = new Anthropic();

  const response = await client.messages.create({
    model: "claude-opus-5-6",
    max_tokens: 4096,
    container: {
      skills: [
        {
          type: "anthropic",
          skill_id: "pptx",
          version: "latest"
        }
      ]
    },
    messages: [
      {
        role: "user",
        content: "Create a presentation about renewable energy"
      }
    ],
    tools: [
      {
        type: "code_execution_20250825",
        name: "code_execution"
      }
    ]
  });
  ```

  ```csharp C#
  using Anthropic;
  using Anthropic.Models.Messages;

  AnthropicClient client = new();

  var parameters = new MessageCreateParams
  {
      Model = Model.ClaudeOpus5_6,
      MaxTokens = 4096,
      Container = new ContainerParams
      {
          Skills =
          [
              new SkillParams
              {
                  Type = SkillParamsType.Anthropic,
                  SkillID = "pptx",
                  Version = "latest",
              },
          ],
      },
      Messages = [new UserMessageParam { Content = "Create a presentation about renewable energy" }],
      Tools = [new CodeExecutionTool20250825()],
  };

  var message = await client.Messages.Create(parameters);
  Console.WriteLine(message);
  ```

  ```go Go
  package main

  import (
  	"context"
  	"fmt"
  	"log"

  	"github.com/anthropics/anthropic-sdk-go/v2"
  )

  func main() {
  	client := anthropic.NewClient()

  	response, err := client.Messages.New(context.TODO(), anthropic.MessageNewParams{
  		Model:     anthropic.ModelClaudeOpus5_6,
  		MaxTokens: 4096,
  		Container: anthropic.MessageCreateParamsContainerUnion{
  			OfContainers: &anthropic.ContainerParams{
  				Skills: []anthropic.SkillParams{
  					{
  						Type:    anthropic.SkillParamsTypeAnthropic,
  						SkillID: "pptx",
  						Version: anthropic.String("latest"),
  					},
  				},
  			},
  		},
  		Messages: []anthropic.MessageParam{
  			anthropic.NewUserMessage(anthropic.NewTextBlock("Create a presentation about renewable energy")),
  		},
  		Tools: []anthropic.ToolUnionParam{
  			{OfCodeExecutionTool20250825: &anthropic.CodeExecutionTool20250825Param{}},
  		},
  	})
  	if err != nil {
  		log.Fatal(err)
  	}
  	fmt.Println(response)
  }
  ```

  ```java Java
  import com.anthropic.models.messages.ContainerParams;
  import com.anthropic.models.messages.SkillParams;
  import com.anthropic.models.messages.CodeExecutionTool20250825;
  // ...
  void main() {
      AnthropicClient client = AnthropicOkHttpClient.fromEnv();

      MessageCreateParams params = MessageCreateParams.builder()
          .model(Model.CLAUDE_OPUS_5_6)
          .maxTokens(4096L)
          .container(ContainerParams.builder()
              .addSkill(SkillParams.builder()
                  .type(SkillParams.Type.ANTHROPIC)
                  .skillId("pptx")
                  .version("latest")
                  .build())
              .build())
          .addUserMessage("Create a presentation about renewable energy")
          .addTool(CodeExecutionTool20250825.builder().build())
          .build();

      Message response = client.messages().create(params);
      System.out.println(response);
  }
  ```

  ```php PHP
  use Anthropic\Client;
  use Anthropic\Messages\Model;

  $client = new Client();

  $message = $client->messages->create(
      maxTokens: 4096,
      messages: [
          ['role' => 'user', 'content' => 'Create a presentation about renewable energy']
      ],
      model: Model::CLAUDE_OPUS_5_6,
      container: [
          'skills' => [
              [
                  'type' => 'anthropic',
                  'skillID' => 'pptx',
                  'version' => 'latest'
              ]
          ]
      ],
      tools: [
          ['type' => 'code_execution_20250825', 'name' => 'code_execution']
      ]
  );

  echo $message;
  ```

  ```ruby Ruby
  require "anthropic"

  client = Anthropic::Client.new

  message = client.messages.create(
    model: Anthropic::Model::CLAUDE_OPUS_5_6,
    max_tokens: 4096,
    container: {
      skills: [
        {
          type: "anthropic",
          skill_id: "pptx",
          version: "latest"
        }
      ]
    },
    messages: [
      { role: "user", content: "Create a presentation about renewable energy" }
    ],
    tools: [
      { type: "code_execution_20250825", name: "code_execution" }
    ]
  )
  puts message
  ```

  ```rust Rust
  let client = anthropic::Client::from_env()?;

  let skill = SkillParams::anthropic("pptx").version("latest");
  let question = MessageParam::user("Create a presentation about renewable energy");
  let params = MessageCreateParams::new(Model::ClaudeOpus5_6, [question], 4096)
      .container(ContainerParams::new().add_skill(skill))
      .add_tool(CodeExecutionTool20250825::new());
  let response = client.messages().create(params).await?;
  ```
</CodeGroup>
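
Because both sources share one structure, a single `skills` list can mix them. This sketch builds a `container` value with a pinned Anthropic Skill and a custom Skill, and enforces the 20-Skill limit locally. The helpers `skill` and `build_container` are hypothetical, and the IDs and versions are the sample values from the comparison table, so substitute ones that exist for your workspace.

```python
from typing import Optional

MAX_SKILLS_PER_REQUEST = 20


def skill(skill_type: str, skill_id: str, version: Optional[str] = None) -> dict:
    """Hypothetical helper: build one entry for the `skills` list."""
    entry = {"type": skill_type, "skill_id": skill_id}
    if version is not None:  # `version` is optional, so omit the key when unset.
        entry["version"] = version
    return entry


def build_container(skills: list) -> dict:
    """Hypothetical helper: wrap entries in a `container` value and check the limit."""
    if len(skills) > MAX_SKILLS_PER_REQUEST:
        raise ValueError(f"At most {MAX_SKILLS_PER_REQUEST} Skills per request.")
    return {"skills": skills}


container = build_container(
    [
        # Anthropic Skill pinned to a date-based version (sample value).
        skill("anthropic", "xlsx", "20251013"),
        # Custom Skill pinned to a version ID (sample values).
        skill(
            "custom",
            "skill_01AbCdEfGhIjKlMnOpQrStUv",
            "skver_01AbCdEfGhIjKlMnOpQrStUv",
        ),
    ]
)
```

Pass the result as `container=container` in `client.messages.create`. Pinning keeps a request on one version of a Skill, while `latest` follows new versions as they are published.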

### Downloading generated files

When Skills create documents (Excel, PowerPoint, PDF, Word), the response contains a `file_id` for each file rather than the file content itself. You must use the Files API to download these files.

**How it works:**

1. Skills create files during code execution.
2. The response includes a `file_id` for each created file, inside code execution tool result blocks (see [Response format](https://platform.claude.com/docs/en/agents-and-tools/tool-use/code-execution-tool#response-format)).
3. Use the Files API to download the file content.
4. Save the file locally or process it as needed.
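
Step 2 is easier to follow with the nesting laid out. This sketch walks a response that has already been decoded from JSON, as you would have it after a raw HTTP call. The block types match the SDK examples on this page; the sample response is hand-written and trimmed to the fields the code reads, and `file_ids_from_json` is a hypothetical helper.

```python
def file_ids_from_json(response: dict) -> list:
    """Hypothetical helper: collect file IDs from a decoded Messages response."""
    file_ids = []
    for block in response.get("content", []):
        if block.get("type") != "bash_code_execution_tool_result":
            continue  # Skip text and other block types.
        result = block.get("content", {})
        if result.get("type") != "bash_code_execution_result":
            continue  # Skip tool results of any other type.
        file_ids.extend(output["file_id"] for output in result.get("content", []))
    return file_ids


# Illustrative, trimmed response: real blocks carry additional fields.
sample_response = {
    "content": [
        {"type": "text", "text": "Creating the spreadsheet."},
        {
            "type": "bash_code_execution_tool_result",
            "content": {
                "type": "bash_code_execution_result",
                "content": [
                    {
                        "type": "bash_code_execution_output",
                        "file_id": "file_011CNha8iCJcU1wXNR6q4V8w",
                    }
                ],
            },
        },
    ]
}

print(file_ids_from_json(sample_response))
# ['file_011CNha8iCJcU1wXNR6q4V8w']
```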

To provide input files for Skills to work on, [upload them with the Files API](https://platform.claude.com/docs/en/build-with-claude/files#uploading-a-file) and reference them in your request with a [container upload block](https://platform.claude.com/docs/en/build-with-claude/files#container-upload-blocks).
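
As a minimal sketch, a user message can pair an instruction with one block per uploaded file. It assumes a container upload block has the shape `{"type": "container_upload", "file_id": ...}`; check the linked section for the exact schema. The helper `message_with_files` is hypothetical, and the file ID is a placeholder for one returned by your upload.

```python
def message_with_files(prompt: str, file_ids: list) -> dict:
    """Hypothetical helper: build a user message that references uploaded files."""
    content = [{"type": "text", "text": prompt}]
    for file_id in file_ids:
        # Assumption: shape of a container upload block.
        content.append({"type": "container_upload", "file_id": file_id})
    return {"role": "user", "content": content}


# Placeholder ID: replace it with the ID returned when you uploaded the file.
message = message_with_files(
    "Add a summary sheet to this workbook",
    ["file_011CNha8iCJcU1wXNR6q4V8w"],
)
```

Pass it as `messages=[message]`, with the same `container` and `tools` values as any other request that uses Skills.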

**Example: creating and downloading an Excel file**

<CodeGroup exclude="shell:cURL, shell:CLI">
  <CodeGroupItem language="cURL">
    This workflow needs more logic than a single shell command. Use the [Anthropic SDK](https://platform.claude.com/docs/en/cli-sdks-libraries/overview) to run it.
  </CodeGroupItem>

  <CodeGroupItem language="CLI">
    This workflow needs more logic than a single shell command. Use the [Anthropic SDK](https://platform.claude.com/docs/en/cli-sdks-libraries/overview) to run it.
  </CodeGroupItem>

  ```python Python
  import anthropic

  client = anthropic.Anthropic()

  # Step 1: Use a Skill to create a file
  response = client.messages.create(
      model="claude-opus-5-6",
      max_tokens=4096,
      container={
          "skills": [{"type": "anthropic", "skill_id": "xlsx", "version": "latest"}]
      },
      messages=[
          {
              "role": "user",
              "content": "Create an Excel file with a simple budget spreadsheet",
          }
      ],
      tools=[{"type": "code_execution_20250825", "name": "code_execution"}],
  )


  # Step 2: Extract file IDs from the response
  def extract_file_ids(response):
      file_ids = []
      for item in response.content:
          if item.type == "bash_code_execution_tool_result":
              content_item = item.content
              if content_item.type == "bash_code_execution_result":
                  # Each item is a bash_code_execution_output block with a file_id
                  for file in content_item.content:
                      file_ids.append(file.file_id)
      return file_ids


  # Step 3: Download the file using Files API
  for file_id in extract_file_ids(response):
      file_metadata = client.files.retrieve_metadata(file_id=file_id)
      file_content = client.files.download(file_id=file_id)

      # Step 4: Save to disk
      file_content.write_to_file(file_metadata.filename)
      print(f"Downloaded: {file_metadata.filename}")
  ```

  ```typescript TypeScript
  import { writeFile } from "node:fs/promises";
  import Anthropic from "@anthropic-ai/sdk";

  const client = new Anthropic();

  // Step 1: Use a Skill to create a file
  const response = await client.messages.create({
    model: "claude-opus-5-6",
    max_tokens: 4096,
    container: {
      skills: [{ type: "anthropic", skill_id: "xlsx", version: "latest" }]
    },
    messages: [
      {
        role: "user",
        content: "Create an Excel file with a simple budget spreadsheet"
      }
    ],
    tools: [{ type: "code_execution_20250825", name: "code_execution" }]
  });

  // Step 2: Extract file IDs from the response
  const fileIds: string[] = [];
  for (const block of response.content) {
    if (
      block.type === "bash_code_execution_tool_result" &&
      block.content.type === "bash_code_execution_result"
    ) {
      for (const outputBlock of block.content.content) {
        fileIds.push(outputBlock.file_id);
      }
    }
  }

  // Step 3: Download each file and save to disk
  for (const fileId of fileIds) {
    const fileMetadata = await client.files.retrieveMetadata(fileId);
    const fileResponse = await client.files.download(fileId);

    await writeFile(fileMetadata.filename, Buffer.from(await fileResponse.arrayBuffer()));
    console.log(`Downloaded: ${fileMetadata.filename}`);
  }
  ```

  ```csharp C#
  using Anthropic;
  using Anthropic.Models.Messages;

  AnthropicClient client = new();

  // Step 1: Use a Skill to create a file
  var parameters = new MessageCreateParams
  {
      Model = Model.ClaudeOpus5_6,
      MaxTokens = 4096,
      Container = new ContainerParams
      {
          Skills =
          [
              new SkillParams
              {
                  Type = SkillParamsType.Anthropic,
                  SkillID = "xlsx",
                  Version = "latest",
              },
          ],
      },
      Messages = [new UserMessageParam { Content = "Create an Excel file with a simple budget spreadsheet" }],
      Tools = [new CodeExecutionTool20250825()],
  };

  var response = await client.Messages.Create(parameters);

  // Step 2: Extract file IDs from the response
  List<string> fileIds = [];
  foreach (var block in response.Content)
  {
      if (block.TryPickBashCodeExecutionToolResult(out var toolResult)
          && toolResult.Content.TryPickBashCodeExecutionResultBlock(out var result))
      {
          foreach (var output in result.Content)
          {
              fileIds.Add(output.FileID);
          }
      }
  }

  // Step 3: Download each file and save to disk
  foreach (var fileId in fileIds)
  {
      var fileMetadata = await client.Files.RetrieveMetadata(fileId);
      using var download = await client.Files.Download(fileId);
      using var downloadStream = await download.ReadAsStream();
      using var outputFile = File.Create(fileMetadata.Filename);
      await downloadStream.CopyToAsync(outputFile);
      Console.WriteLine($"Downloaded: {fileMetadata.Filename}");
  }
  ```

  ```go Go
  package main

  import (
  	"context"
  	"fmt"
  	"io"
  	"log"
  	"os"

  	"github.com/anthropics/anthropic-sdk-go/v2"
  )

  func main() {
  	client := anthropic.NewClient()

  	// Step 1: Use a Skill to create a file
  	response, err := client.Messages.New(context.TODO(), anthropic.MessageNewParams{
  		Model:     anthropic.ModelClaudeOpus5_6,
  		MaxTokens: 4096,
  		Container: anthropic.MessageCreateParamsContainerUnion{
  			OfContainers: &anthropic.ContainerParams{
  				Skills: []anthropic.SkillParams{
  					{
  						Type:    anthropic.SkillParamsTypeAnthropic,
  						SkillID: "xlsx",
  						Version: anthropic.String("latest"),
  					},
  				},
  			},
  		},
  		Messages: []anthropic.MessageParam{
  			anthropic.NewUserMessage(anthropic.NewTextBlock("Create an Excel file with a simple budget spreadsheet")),
  		},
  		Tools: []anthropic.ToolUnionParam{
  			{OfCodeExecutionTool20250825: &anthropic.CodeExecutionTool20250825Param{}},
  		},
  	})
  	if err != nil {
  		log.Fatal(err)
  	}

  	// Step 2: Extract file IDs from the response
  	fileIDs := extractFileIDs(response)

  	// Step 3: Download the file using Files API
  	for _, fileID := range fileIDs {
  		fileMetadata, err := client.Files.GetMetadata(context.TODO(), fileID, anthropic.FileGetMetadataParams{})
  		if err != nil {
  			log.Fatal(err)
  		}

  		fileContent, err := client.Files.Download(context.TODO(), fileID, anthropic.FileDownloadParams{})
  		if err != nil {
  			log.Fatal(err)
  		}

  		// Step 4: Save to disk
  		out, err := os.Create(fileMetadata.Filename)
  		if err != nil {
  			log.Fatal(err)
  		}
  		if _, err := io.Copy(out, fileContent.Body); err != nil {
  			log.Fatal(err)
  		}
  		out.Close()
  		fileContent.Body.Close()
  		fmt.Printf("Downloaded: %s\n", fileMetadata.Filename)
  	}
  }

  func extractFileIDs(response *anthropic.Message) []string {
  	var fileIDs []string
  	for _, item := range response.Content {
  		switch v := item.AsAny().(type) {
  		case anthropic.BashCodeExecutionToolResultBlock:
  			if v.Content.Type == "bash_code_execution_result" {
  				for _, output := range v.Content.Content {
  					fileIDs = append(fileIDs, output.FileID)
  				}
  			}
  		}
  	}
  	return fileIDs
  }
  ```

  ```java Java
  import com.anthropic.models.messages.ContainerParams;
  import com.anthropic.models.messages.SkillParams;
  import com.anthropic.models.messages.CodeExecutionTool20250825;
  import com.anthropic.models.messages.ContentBlock;
  import com.anthropic.models.files.FileMetadata;
  import com.anthropic.core.http.HttpResponse;
  // ...
  void main() throws Exception {
      AnthropicClient client = AnthropicOkHttpClient.fromEnv();

      // Step 1: Use a Skill to create a file
      MessageCreateParams params = MessageCreateParams.builder()
          .model(Model.CLAUDE_OPUS_5_6)
          .maxTokens(4096L)
          .container(ContainerParams.builder()
              .addSkill(SkillParams.builder()
                  .type(SkillParams.Type.ANTHROPIC)
                  .skillId("xlsx")
                  .version("latest")
                  .build())
              .build())
          .addUserMessage("Create an Excel file with a simple budget spreadsheet")
          .addTool(CodeExecutionTool20250825.builder().build())
          .build();

      Message response = client.messages().create(params);

      // Step 2: Extract file IDs from the response
      List<String> fileIds = new ArrayList<>();
      for (ContentBlock block : response.content()) {
          if (block.isBashCodeExecutionToolResult()) {
              var content = block.asBashCodeExecutionToolResult().content();
              if (content.isBashCodeExecutionResultBlock()) {
                  for (var outputBlock : content.asBashCodeExecutionResultBlock().content()) {
                      fileIds.add(outputBlock.fileId());
                  }
              }
          }
      }

      // Step 3: Download the file using Files API
      for (String fileId : fileIds) {
          FileMetadata fileMetadata = client.files().retrieveMetadata(fileId);
          HttpResponse fileContent = client.files().download(fileId);

          // Step 4: Save to disk
          try (InputStream is = fileContent.body();
               FileOutputStream fos = new FileOutputStream(fileMetadata.filename())) {
              is.transferTo(fos);
          }
          System.out.println("Downloaded: " + fileMetadata.filename());
      }
  }
  ```

  ```php PHP
  use Anthropic\Client;

  $client = new Client();

  // Step 1: Use a Skill to create a file
  $response = $client->messages->create(
      maxTokens: 4096,
      messages: [
          ['role' => 'user', 'content' => 'Create an Excel file with a simple budget spreadsheet']
      ],
      model: 'claude-opus-5-6',
      container: [
          'skills' => [
              ['type' => 'anthropic', 'skillID' => 'xlsx', 'version' => 'latest']
          ]
      ],
      tools: [
          ['type' => 'code_execution_20250825', 'name' => 'code_execution']
      ]
  );

  // Step 2: Extract file IDs from the response
  function extractFileIds($response)
  {
      $fileIds = [];
      foreach ($response->content as $item) {
          if ($item->type === 'bash_code_execution_tool_result') {
              $contentItem = $item->content;
              if ($contentItem->type === 'bash_code_execution_result') {
                  foreach ($contentItem->content as $file) {
                      $fileIds[] = $file->fileID;
                  }
              }
          }
      }
      return $fileIds;
  }

  // Step 3: Download the file using Files API
  foreach (extractFileIds($response) as $fileId) {
      $fileMetadata = $client->files->retrieveMetadata($fileId);
      $fileContent = $client->files->download($fileId);

      // Step 4: Save to disk
      file_put_contents($fileMetadata->filename, $fileContent);
      echo "Downloaded: {$fileMetadata->filename}\n";
  }
  ```

  ```ruby Ruby
  require "anthropic"

  client = Anthropic::Client.new

  # Step 1: Use a Skill to create a file
  response = client.messages.create(
    model: "claude-opus-5-6",
    max_tokens: 4096,
    container: {
      skills: [{ type: "anthropic", skill_id: "xlsx", version: "latest" }]
    },
    messages: [
      {
        role: "user",
        content: "Create an Excel file with a simple budget spreadsheet"
      }
    ],
    tools: [{ type: "code_execution_20250825", name: "code_execution" }]
  )

  # Step 2: Extract file IDs from the response
  def extract_file_ids(response)
    file_ids = []
    response.content.each do |item|
      if item.type == :bash_code_execution_tool_result
        content_item = item.content
        if content_item.type == :bash_code_execution_result
          content_item.content.each do |file|
            file_ids << file.file_id
          end
        end
      end
    end
    file_ids
  end

  # Step 3: Download the file using Files API
  extract_file_ids(response).each do |file_id|
    file_metadata = client.files.retrieve_metadata(file_id)

    file_content = client.files.download(file_id)

    # Step 4: Save to disk
    File.binwrite(file_metadata.filename, file_content.read)
    puts "Downloaded: #{file_metadata.filename}"
  end
  ```

  ```rust Rust
  let client = anthropic::Client::from_env()?;

  // Step 1: Use a Skill to create a file
  let skill = SkillParams::anthropic("xlsx").version("latest");
  let question = MessageParam::user("Create an Excel file with a simple budget spreadsheet");
  let params = MessageCreateParams::new(Model::ClaudeOpus5_6, [question], 4096)
      .container(ContainerParams::new().add_skill(skill))
      .add_tool(CodeExecutionTool20250825::new());
  let response = client.messages().create(params).await?;

  // Step 2: Extract file IDs from the response
  let mut file_ids = Vec::new();
  for block in &response.content {
      if let ContentBlock::BashCodeExecutionToolResult(block) = block
          && let BashCodeExecutionToolResultBlockContent::Result(result) = &block.content
      {
          file_ids.extend(result.content.iter().map(|output| &output.file_id));
      }
  }

  // Step 3: Download the file using Files API
  for file_id in file_ids {
      let file_metadata = client.files().retrieve_metadata(file_id).await?;
      let file_content = client.files().download(file_id).await?;

      // Step 4: Save to disk
      file_content.save_to(&file_metadata.filename).await?;
      println!("Downloaded: {}", file_metadata.filename);
  }
  ```
</CodeGroup>
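
These examples write each file to the working directory under the name from its metadata, which overwrites any existing file with that name. One way to avoid that is sketched here with a hypothetical `safe_output_path` helper: it keeps only the final path component and appends a counter on collisions. The fallback name `download` is an arbitrary choice.

```python
from pathlib import Path, PurePosixPath


def safe_output_path(directory: Path, filename: str) -> Path:
    """Hypothetical helper: pick an unused path for `filename` inside `directory`."""
    # Drop any directory components, whichever separator they use.
    name = PurePosixPath(filename.replace("\\", "/")).name
    if name in ("", ".."):
        name = "download"  # Arbitrary fallback for unusable names.
    candidate = directory / name
    stem, suffix = candidate.stem, candidate.suffix
    counter = 1
    while candidate.exists():
        # budget.xlsx becomes budget_1.xlsx, then budget_2.xlsx, and so on.
        candidate = directory / f"{stem}_{counter}{suffix}"
        counter += 1
    return candidate
```

In the Python example, the save step would become `file_content.write_to_file(safe_output_path(Path("."), file_metadata.filename))`. The existence check is not atomic, so concurrent writers to the same directory need their own coordination.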

**Additional Files API operations:**

<CodeGroup>
  ```bash cURL
  # Get file metadata
  curl "https://api.anthropic.com/v1/files/file_011CNha8iCJcU1wXNR6q4V8w" \
    -H "x-api-key: $ANTHROPIC_API_KEY" \
    -H "anthropic-version: 2026-10-21"

  # List all files
  curl "https://api.anthropic.com/v1/files" \
    -H "x-api-key: $ANTHROPIC_API_KEY" \
    -H "anthropic-version: 2026-10-21"

  # Delete a file
  curl -X DELETE "https://api.anthropic.com/v1/files/file_011CNha8iCJcU1wXNR6q4V8w" \
    -H "x-api-key: $ANTHROPIC_API_KEY" \
    -H "anthropic-version: 2026-10-21"
  ```

  ```bash CLI
  FILE_ID="file_011CNha8iCJcU1wXNR6q4V8w"

  # Get file metadata
  ant files retrieve-metadata --file-id "$FILE_ID"

  # List all files
  ant files list

  # Delete a file
  ant files delete --file-id "$FILE_ID"
  ```

  ```python Python
  import anthropic

  client = anthropic.Anthropic()
  file_id = "file_011CNha8iCJcU1wXNR6q4V8w"

  # Get file metadata
  file_info = client.files.retrieve_metadata(file_id=file_id)
  print(f"Filename: {file_info.filename}, Size: {file_info.size_bytes} bytes")

  # List all files
  for file in client.files.list():
      print(f"{file.filename} - {file.created_at}")

  # Delete a file
  client.files.delete(file_id=file_id)
  ```

  ```typescript TypeScript
  import Anthropic from "@anthropic-ai/sdk";

  const client = new Anthropic();
  const fileId = "file_011CNha8iCJcU1wXNR6q4V8w";

  // Get file metadata
  const fileInfo = await client.files.retrieveMetadata(fileId);
  console.log(`Filename: ${fileInfo.filename}, Size: ${fileInfo.size_bytes} bytes`);

  // List all files
  for await (const file of client.files.list()) {
    console.log(`${file.filename} - ${file.created_at}`);
  }

  // Delete a file
  await client.files.delete(fileId);
  ```

  ```csharp C#
  using Anthropic;

  AnthropicClient client = new();

  var fileId = "file_011CNha8iCJcU1wXNR6q4V8w";

  // Get file metadata
  var fileInfo = await client.Files.RetrieveMetadata(fileId);
  Console.WriteLine($"Filename: {fileInfo.Filename}, Size: {fileInfo.SizeBytes} bytes");

  // List files
  await foreach (var file in (await client.Files.List()).Paginate())
  {
      Console.WriteLine($"{file.Filename} - {file.CreatedAt}");
  }

  // Delete the file
  await client.Files.Delete(fileId);
  ```

  ```go Go
  package main

  import (
  	"context"
  	"fmt"
  	"log"

  	"github.com/anthropics/anthropic-sdk-go/v2"
  )

  func main() {
  	client := anthropic.NewClient()
  	fileID := "file_011CNha8iCJcU1wXNR6q4V8w"

  	// Get file metadata
  	fileInfo, err := client.Files.GetMetadata(context.TODO(), fileID, anthropic.FileGetMetadataParams{})
  	if err != nil {
  		log.Fatal(err)
  	}
  	fmt.Printf("Filename: %s, Size: %d bytes\n", fileInfo.Filename, fileInfo.SizeBytes)

  	// List all files
  	files := client.Files.ListAutoPaging(context.TODO(), anthropic.FileListParams{})
  	for files.Next() {
  		file := files.Current()
  		fmt.Printf("%s - %s\n", file.Filename, file.CreatedAt)
  	}
  	if files.Err() != nil {
  		log.Fatal(files.Err())
  	}

  	// Delete a file
  	_, err = client.Files.Delete(context.TODO(), fileID, anthropic.FileDeleteParams{})
  	if err != nil {
  		log.Fatal(err)
  	}
  }
  ```

  ```java Java
  import com.anthropic.models.files.FileMetadata;
  import com.anthropic.models.files.FileListPage;
  // ...
  void main() {
      AnthropicClient client = AnthropicOkHttpClient.fromEnv();
      String fileId = "file_011CNha8iCJcU1wXNR6q4V8w";

      // Get file metadata
      FileMetadata fileInfo = client.files().retrieveMetadata(fileId);
      System.out.println("Filename: " + fileInfo.filename() + ", Size: " + fileInfo.sizeBytes() + " bytes");

      // List files (first page)
      FileListPage files = client.files().list();
      for (var file : files.data()) {
          System.out.println(file.filename() + " - " + file.createdAt());
      }

      // Delete a file
      client.files().delete(fileId);
  }
  ```

  ```php PHP
  use Anthropic\Client;

  $client = new Client();
  $fileId = 'file_011CNha8iCJcU1wXNR6q4V8w';

  // Get file metadata
  $fileInfo = $client->files->retrieveMetadata($fileId);
  echo "Filename: {$fileInfo->filename}, Size: {$fileInfo->sizeBytes} bytes\n";

  // List files (first page)
  foreach ($client->files->list()->getItems() as $file) {
      echo "{$file->filename} - {$file->createdAt->format(DATE_ATOM)}\n";
  }

  // Delete a file
  $client->files->delete($fileId);
  ```

  ```ruby Ruby
  require "anthropic"

  client = Anthropic::Client.new
  file_id = "file_011CNha8iCJcU1wXNR6q4V8w"

  # Get file metadata
  file_info = client.files.retrieve_metadata(file_id)
  puts "Filename: #{file_info.filename}, Size: #{file_info.size_bytes} bytes"

  # List all files
  client.files.list.auto_paging_each do |file|
    puts "#{file.filename} - #{file.created_at}"
  end

  # Delete a file
  client.files.delete(file_id)
  ```

  ```rust Rust
  let client = anthropic::Client::from_env()?;
  let file_id = "file_011CNha8iCJcU1wXNR6q4V8w";

  // Get file metadata
  let file = client.files().retrieve_metadata(file_id).await?;
  println!(
      "Filename: {}, Size: {} bytes",
      file.filename, file.size_bytes
  );

  // List all files
  let mut files = client.files().list(FileListParams::new()).auto_pager();
  while let Some(file) = files.try_next().await? {
      println!("{} - {}", file.filename, file.created_at);
  }

  // Delete a file
  client.files().delete(file_id).await?;
  ```
</CodeGroup>
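
These operations can be chained, for example to remove generated files from the Files API once you have a local copy. This sketch uses a hypothetical `download_and_delete` helper and assumes `client` is an `anthropic.Anthropic()` instance with the `files` methods used on this page.

```python
from pathlib import Path


def download_and_delete(client, file_ids: list, directory: Path) -> list:
    """Hypothetical helper: save each file locally, then delete the remote copy."""
    directory.mkdir(parents=True, exist_ok=True)
    saved = []
    for file_id in file_ids:
        metadata = client.files.retrieve_metadata(file_id=file_id)
        # Keep only the final path component so the file lands in `directory`.
        target = directory / Path(metadata.filename).name
        client.files.download(file_id=file_id).write_to_file(target)
        # Reached only if the download and the write both succeeded.
        client.files.delete(file_id=file_id)
        saved.append(target)
    return saved
```

Deleting after the write means that an exception during the download or the write leaves the remote file in place, so you can retry it.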

<Note>
  For complete details, see [Files API](https://platform.claude.com/docs/en/build-with-claude/files).
</Note>

### Multi-turn conversations

The response’s `container` object includes the container’s `id` and its `expires_at` timestamp (see [Container reuse](https://platform.claude.com/docs/en/agents-and-tools/tool-use/code-execution-tool#container-reuse) for lifetime details). To reuse the same container across multiple requests, pass that ID as `container.id`:

<CodeGroup exclude="shell:cURL, shell:CLI">
  <CodeGroupItem language="cURL">
    Multi-turn container reuse needs more logic than a single shell command, so use the Anthropic SDK for it. To build the requests yourself, capture `container.id` from the first response. Then pass it in the next request as `"container": {"id": "...", "skills": [...]}`, together with the conversation history.
  </CodeGroupItem>

  <CodeGroupItem language="CLI">
    This workflow needs more logic than a single shell command. Use the [Anthropic SDK](https://platform.claude.com/docs/en/cli-sdks-libraries/overview) to run it.
  </CodeGroupItem>

  ```python Python
  import anthropic

  client = anthropic.Anthropic()

  # First request creates container
  response1 = client.messages.create(
      model="claude-opus-5-6",
      max_tokens=4096,
      container={
          "skills": [{"type": "anthropic", "skill_id": "xlsx", "version": "latest"}]
      },
      messages=[
          {"role": "user", "content": "Create a sample sales dataset and analyze it"}
      ],
      tools=[{"type": "code_execution_20250825", "name": "code_execution"}],
  )

  # Continue conversation with same container
  messages = [
      {"role": "user", "content": "Create a sample sales dataset and analyze it"},
      {
          # Carry the assistant's text forward; container.id carries the execution state
          "role": "assistant",
          "content": "\n".join(
              block.text for block in response1.content if block.type == "text"
          ),
      },
      {"role": "user", "content": "What was the total revenue?"},
  ]

  response2 = client.messages.create(
      model="claude-opus-5-6",
      max_tokens=4096,
      container={
          "id": response1.container.id,  # Reuse container
          "skills": [{"type": "anthropic", "skill_id": "xlsx", "version": "latest"}],
      },
      messages=messages,
      tools=[{"type": "code_execution_20250825", "name": "code_execution"}],
  )

  print(response2)
  ```

  ```typescript TypeScript
  import Anthropic from "@anthropic-ai/sdk";

  const client = new Anthropic();

  // First request creates container
  const response1 = await client.messages.create({
    model: "claude-opus-5-6",
    max_tokens: 4096,
    container: {
      skills: [{ type: "anthropic", skill_id: "xlsx", version: "latest" }]
    },
    messages: [{ role: "user", content: "Create a sample sales dataset and analyze it" }],
    tools: [{ type: "code_execution_20250825", name: "code_execution" }]
  });

  // Continue conversation with same container
  const messages: Anthropic.MessageParam[] = [
    { role: "user", content: "Create a sample sales dataset and analyze it" },
    {
      role: "assistant",
      // Carry the assistant's text forward; container.id carries the execution state
      content: response1.content
        .filter((block) => block.type === "text")
        .map((block) => block.text)
        .join("\n")
    },
    { role: "user", content: "What was the total revenue?" }
  ];

  const response2 = await client.messages.create({
    model: "claude-opus-5-6",
    max_tokens: 4096,
    container: {
      id: response1.container!.id, // Reuse container
      skills: [{ type: "anthropic", skill_id: "xlsx", version: "latest" }]
    },
    messages,
    tools: [{ type: "code_execution_20250825", name: "code_execution" }]
  });

  console.log(response2);
  ```

  ```csharp C#
  AnthropicClient client = new();

  // First request with a Skill
  var parameters1 = new MessageCreateParams
  {
      Model = Model.ClaudeOpus5_6,
      MaxTokens = 4096,
      Container = new ContainerParams
      {
          Skills =
          [
              new SkillParams
              {
                  Type = SkillParamsType.Anthropic,
                  SkillID = "xlsx",
                  Version = "latest",
              },
          ],
      },
      Messages = [new UserMessageParam { Content = "Create a sample sales dataset and analyze it" }],
      Tools = [new CodeExecutionTool20250825()],
  };

  var response1 = await client.Messages.Create(parameters1);

  // Continue the conversation in the same container
  // Carry the assistant's text forward; container.id carries the execution state
  var assistantText = string.Join(
      "\n",
      response1.Content.Select(block => block.TryPickText(out var text) ? text.Text : null).Where(text => text is not null)
  );

  var parameters2 = new MessageCreateParams
  {
      Model = Model.ClaudeOpus5_6,
      MaxTokens = 4096,
      Container = new ContainerParams
      {
          ID = response1.Container!.ID,
          Skills =
          [
              new SkillParams
              {
                  Type = SkillParamsType.Anthropic,
                  SkillID = "xlsx",
                  Version = "latest",
              },
          ],
      },
      Messages =
      [
          new UserMessageParam { Content = "Create a sample sales dataset and analyze it" },
          new AssistantMessageParam { Content = assistantText },
          new UserMessageParam { Content = "What was the total revenue?" },
      ],
      Tools = [new CodeExecutionTool20250825()],
  };

  var response2 = await client.Messages.Create(parameters2);
  Console.WriteLine(response2);
  ```

  ```go Go
  client := anthropic.NewClient()

  response1, err := client.Messages.New(context.TODO(), anthropic.MessageNewParams{
  	Model:     anthropic.ModelClaudeOpus5_6,
  	MaxTokens: 4096,
  	Container: anthropic.MessageCreateParamsContainerUnion{
  		OfContainers: &anthropic.ContainerParams{
  			Skills: []anthropic.SkillParams{
  				{
  					Type:    anthropic.SkillParamsTypeAnthropic,
  					SkillID: "xlsx",
  					Version: anthropic.String("latest"),
  				},
  			},
  		},
  	},
  	Messages: []anthropic.MessageParam{
  		anthropic.NewUserMessage(anthropic.NewTextBlock("Create a sample sales dataset and analyze it")),
  	},
  	Tools: []anthropic.ToolUnionParam{
  		{OfCodeExecutionTool20250825: &anthropic.CodeExecutionTool20250825Param{}},
  	},
  })
  if err != nil {
  	log.Fatal(err)
  }

  // Carry the assistant's text forward; container.id carries the execution state
  var textParts []string
  for _, block := range response1.Content {
  	if block.Type == "text" {
  		textParts = append(textParts, block.Text)
  	}
  }
  assistantText := strings.Join(textParts, "\n")

  response2, err := client.Messages.New(context.TODO(), anthropic.MessageNewParams{
  	Model:     anthropic.ModelClaudeOpus5_6,
  	MaxTokens: 4096,
  	Container: anthropic.MessageCreateParamsContainerUnion{
  		OfContainers: &anthropic.ContainerParams{
  			ID: anthropic.String(response1.Container.ID), // Reuse container
  			Skills: []anthropic.SkillParams{
  				{
  					Type:    anthropic.SkillParamsTypeAnthropic,
  					SkillID: "xlsx",
  					Version: anthropic.String("latest"),
  				},
  			},
  		},
  	},
  	Messages: []anthropic.MessageParam{
  		anthropic.NewUserMessage(anthropic.NewTextBlock("Create a sample sales dataset and analyze it")),
  		anthropic.NewAssistantMessage(anthropic.NewTextBlock(assistantText)),
  		anthropic.NewUserMessage(anthropic.NewTextBlock("What was the total revenue?")),
  	},
  	Tools: []anthropic.ToolUnionParam{
  		{OfCodeExecutionTool20250825: &anthropic.CodeExecutionTool20250825Param{}},
  	},
  })
  if err != nil {
  	log.Fatal(err)
  }

  fmt.Println(response2)
  ```

  ```java Java
  import com.anthropic.models.messages.ContainerParams;
  import com.anthropic.models.messages.SkillParams;
  import com.anthropic.models.messages.CodeExecutionTool20250825;
  import com.anthropic.models.messages.ContentBlock;
  // ...
  void main() {
      AnthropicClient client = AnthropicOkHttpClient.fromEnv();

      MessageCreateParams params1 = MessageCreateParams.builder()
          .model(Model.CLAUDE_OPUS_5_6)
          .maxTokens(4096L)
          .container(ContainerParams.builder()
              .addSkill(SkillParams.builder()
                  .type(SkillParams.Type.ANTHROPIC)
                  .skillId("xlsx")
                  .version("latest")
                  .build())
              .build())
          .addUserMessage("Create a sample sales dataset and analyze it")
          .addTool(CodeExecutionTool20250825.builder().build())
          .build();

      Message response1 = client.messages().create(params1);

      MessageCreateParams params2 = MessageCreateParams.builder()
          .model(Model.CLAUDE_OPUS_5_6)
          .maxTokens(4096L)
          .container(ContainerParams.builder()
              .id(response1.container().get().id())
              .addSkill(SkillParams.builder()
                  .type(SkillParams.Type.ANTHROPIC)
                  .skillId("xlsx")
                  .version("latest")
                  .build())
              .build())
          .addUserMessage("Create a sample sales dataset and analyze it")
          // Carry the assistant's text forward; container.id carries the execution state
          .addAssistantMessage(response1.content().stream()
              .filter(ContentBlock::isText)
              .map(block -> block.asText().text())
              .collect(Collectors.joining("\n")))
          .addUserMessage("What was the total revenue?")
          .addTool(CodeExecutionTool20250825.builder().build())
          .build();

      Message response2 = client.messages().create(params2);
      System.out.println(response2);
  }
  ```

  ```php PHP
  $client = new Client();

  $response1 = $client->messages->create(
      maxTokens: 4096,
      messages: [
          ['role' => 'user', 'content' => 'Create a sample sales dataset and analyze it']
      ],
      model: 'claude-opus-5-6',
      container: [
          'skills' => [
              ['type' => 'anthropic', 'skillID' => 'xlsx', 'version' => 'latest']
          ]
      ],
      tools: [
          ['type' => 'code_execution_20250825', 'name' => 'code_execution']
      ]
  );

  $messages = [
      ['role' => 'user', 'content' => 'Create a sample sales dataset and analyze it'],
      // Carry the assistant's text forward; container.id carries the execution state
      ['role' => 'assistant', 'content' => implode("\n", array_map(
          fn ($block) => $block->text,
          array_filter($response1->content, fn ($block) => $block->type === 'text'),
      ))],
      ['role' => 'user', 'content' => 'What was the total revenue?']
  ];

  $response2 = $client->messages->create(
      maxTokens: 4096,
      messages: $messages,
      model: 'claude-opus-5-6',
      container: [
          'id' => $response1->container->id,
          'skills' => [
              ['type' => 'anthropic', 'skillID' => 'xlsx', 'version' => 'latest']
          ]
      ],
      tools: [
          ['type' => 'code_execution_20250825', 'name' => 'code_execution']
      ]
  );

  echo $response2;
  ```

  ```ruby Ruby
  require "anthropic"

  client = Anthropic::Client.new

  response1 = client.messages.create(
    model: "claude-opus-5-6",
    max_tokens: 4096,
    container: {
      skills: [{ type: "anthropic", skill_id: "xlsx", version: "latest" }]
    },
    messages: [
      { role: "user", content: "Create a sample sales dataset and analyze it" }
    ],
    tools: [
      { type: "code_execution_20250825", name: "code_execution" }
    ]
  )

  messages = [
    { role: "user", content: "Create a sample sales dataset and analyze it" },
    {
      # Carry the assistant's text forward; container.id carries the execution state
      role: "assistant",
      content: response1.content.filter_map { |block| block.text if block.type == :text }.join("\n")
    },
    { role: "user", content: "What was the total revenue?" }
  ]

  response2 = client.messages.create(
    model: "claude-opus-5-6",
    max_tokens: 4096,
    container: {
      id: response1.container.id,
      skills: [
        { type: "anthropic", skill_id: "xlsx", version: "latest" }
      ]
    },
    messages: messages,
    tools: [
      { type: "code_execution_20250825", name: "code_execution" }
    ]
  )

  puts response2
  ```

  ```rust Rust
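  use anthropic::types::messages::{
      CodeExecutionTool20250825, ContainerParams, MessageCreateParams, MessageParam, Model,
      SkillParams,
  };
  use anyhow::Context; // Provides `.context()` on `Option`

  #[tokio::main]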
  async fn main() -> anyhow::Result<()> {
      let client = anthropic::Client::from_env()?;

      // First request creates container
      let skill = SkillParams::anthropic("xlsx").version("latest");
      let container = ContainerParams::new().add_skill(skill);
      let question = MessageParam::user("Create a sample sales dataset and analyze it");
      let params = MessageCreateParams::new(Model::ClaudeOpus5_6, [question], 4096)
          .container(container.clone())
          .add_tool(CodeExecutionTool20250825::new());
      let response1 = client.messages().create(&params).await?;

      // Continue conversation with same container
      // Carry the assistant's text forward; container.id carries the execution state
      let reply = MessageParam::assistant(response1.text());
      let container_id = response1.container.context("No container")?.id;
      let params = params
          .container(container.id(container_id)) // Reuse container
          .add_message(reply)
          .add_message(MessageParam::user("What was the total revenue?"));
      let response2 = client.messages().create(params).await?;
      Ok(())
  }
  ```
</CodeGroup>
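
If you build the request bodies yourself, pass the container ID from the first response in the next request. The following is a minimal sketch that works on raw JSON dictionaries. The `follow_up_request` helper and the sample response values are hypothetical.

```python
def follow_up_request(request, response, question):
    """Hypothetical helper: build the next request body from raw JSON dicts."""
    # Carry only the assistant's text forward
    text = "\n".join(
        block["text"] for block in response["content"] if block["type"] == "text"
    )

    # Keep the Skills and reuse the container ID
    container = {
        "id": response["container"]["id"],
        "skills": request["container"]["skills"],
    }

    return {
        **request,
        "container": container,
        "messages": request["messages"]
        + [
            {"role": "assistant", "content": text},
            {"role": "user", "content": question},
        ],
    }


first_request = {
    "model": "claude-opus-5-6",
    "max_tokens": 4096,
    "container": {
        "skills": [{"type": "anthropic", "skill_id": "xlsx", "version": "latest"}]
    },
    "messages": [
        {"role": "user", "content": "Create a sample sales dataset and analyze it"}
    ],
    "tools": [{"type": "code_execution_20250825", "name": "code_execution"}],
}

# Placeholder response; the ID and text are made up for illustration
first_response = {
    "content": [{"type": "text", "text": "Dataset created."}],
    "container": {"id": "container_example"},
}

second_request = follow_up_request(
    first_request,
    first_response,
    "What was the total revenue?",
)
print(second_request["container"]["id"])  # container_example
```

Without the ID, the request runs in a new container without the earlier files.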

### Long-running operations

Some Skill operations take more than one request to finish. When the API pauses a long-running operation, the response has the stop reason `pause_turn`. Pass the response’s content back unchanged as an assistant message in a subsequent request to [let Claude continue its turn](https://platform.claude.com/docs/en/agents-and-tools/tool-use/server-tools#the-server-side-loop-and-pause-turn).

<Note>
  Send the response’s container ID back with that request, in the same `container` object as your Skills. Without it, the request runs in a new container, and files from earlier in the turn are lost.
</Note>
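
As a minimal sketch of what changes between a paused request and its continuation, the following works on raw JSON dictionaries. The `continuation_request` helper and the sample response values are hypothetical.

```python
def continuation_request(request, response):
    """Hypothetical helper: build the request that resumes a paused turn."""
    return {
        **request,
        # Add the container ID next to the Skills that were already listed
        "container": {**request["container"], "id": response["container"]["id"]},
        # Append the paused content unchanged; no new user message is added
        "messages": request["messages"]
        + [{"role": "assistant", "content": response["content"]}],
    }


request = {
    "model": "claude-opus-5-6",
    "max_tokens": 4096,
    "container": {
        "skills": [
            {
                "type": "custom",
                "skill_id": "skill_01AbCdEfGhIjKlMnOpQrStUv",
                "version": "latest",
            }
        ]
    },
    "messages": [
        {"role": "user", "content": "Generate and process a large sample dataset"}
    ],
    "tools": [{"type": "code_execution_20250825", "name": "code_execution"}],
}

# Placeholder paused response; the ID and text are made up for illustration
paused = {
    "stop_reason": "pause_turn",
    "content": [{"type": "text", "text": "Generating the dataset."}],
    "container": {"id": "container_example"},
}

resumed = continuation_request(request, paused)
print([message["role"] for message in resumed["messages"]])  # ['user', 'assistant']
```

Unlike a new conversational turn, the continuation sends every content block back rather than only the text, and it ends on the assistant message.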

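To handle `pause_turn`, resend the conversation with the same container until the stop reason changes, up to a fixed number of retries: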

<CodeGroup exclude="shell:cURL, shell:CLI">
  <CodeGroupItem language="cURL">
    This workflow needs more logic than a single shell command. Use the [Anthropic SDK](https://platform.claude.com/docs/en/cli-sdks-libraries/overview) to run it.
  </CodeGroupItem>

  <CodeGroupItem language="CLI">
    This workflow needs more logic than a single shell command. Use the [Anthropic SDK](https://platform.claude.com/docs/en/cli-sdks-libraries/overview) to run it.
  </CodeGroupItem>

  ```python Python
  import anthropic

  client = anthropic.Anthropic()

  messages = [{"role": "user", "content": "Generate and process a large sample dataset"}]
  max_retries = 10

  response = client.messages.create(
      model="claude-opus-5-6",
      max_tokens=4096,
      container={
          "skills": [
              {
                  "type": "custom",
                  "skill_id": "skill_01AbCdEfGhIjKlMnOpQrStUv",
                  "version": "latest",
              }
          ]
      },
      messages=messages,
      tools=[{"type": "code_execution_20250825", "name": "code_execution"}],
  )

  # Handle pause_turn for long operations
  for _ in range(max_retries):
      if response.stop_reason != "pause_turn":
          break

      messages.append({"role": "assistant", "content": response.content})
      response = client.messages.create(
          model="claude-opus-5-6",
          max_tokens=4096,
          container={
              "id": response.container.id,
              "skills": [
                  {
                      "type": "custom",
                      "skill_id": "skill_01AbCdEfGhIjKlMnOpQrStUv",
                      "version": "latest",
                  }
              ],
          },
          messages=messages,
          tools=[{"type": "code_execution_20250825", "name": "code_execution"}],
      )
  ```

  ```typescript TypeScript
  import Anthropic from "@anthropic-ai/sdk";

  const client = new Anthropic();
  const messages: Anthropic.MessageParam[] = [
    { role: "user", content: "Generate and process a large sample dataset" }
  ];
  const maxRetries = 10;

  let response = await client.messages.create({
    model: "claude-opus-5-6",
    max_tokens: 4096,
    container: {
      skills: [{ type: "custom", skill_id: "skill_01AbCdEfGhIjKlMnOpQrStUv", version: "latest" }]
    },
    messages,
    tools: [{ type: "code_execution_20250825", name: "code_execution" }]
  });

  // Handle pause_turn for long operations
  for (let i = 0; i < maxRetries; i++) {
    if (response.stop_reason !== "pause_turn") {
      break;
    }

    messages.push({
      role: "assistant",
      content: response.content as Anthropic.ContentBlockParam[]
    });
    response = await client.messages.create({
      model: "claude-opus-5-6",
      max_tokens: 4096,
      container: {
        id: response.container!.id,
        skills: [
          { type: "custom", skill_id: "skill_01AbCdEfGhIjKlMnOpQrStUv", version: "latest" }
        ]
      },
      messages,
      tools: [{ type: "code_execution_20250825", name: "code_execution" }]
    });
  }
  ```

  ```csharp C#
  using System.Text.Json;
  // ...
  AnthropicClient client = new();

  List<MessageParam> messages =
  [
      new UserMessageParam { Content = "Generate and process a large sample dataset" },
  ];

  var maxRetries = 10;
  string? containerId = null;
  Message? response = null;

  for (var i = 0; i < maxRetries; i++)
  {
      var parameters = new MessageCreateParams
      {
          Model = Model.ClaudeOpus5_6,
          MaxTokens = 4096,
          Container = containerId is null
              ? new ContainerParams
              {
                  Skills =
                  [
                      new SkillParams
                      {
                          Type = SkillParamsType.Custom,
                          SkillID = "skill_01AbCdEfGhIjKlMnOpQrStUv",
                          Version = "latest",
                      },
                  ],
              }
              : new ContainerParams
              {
                  ID = containerId,
                  Skills =
                  [
                      new SkillParams
                      {
                          Type = SkillParamsType.Custom,
                          SkillID = "skill_01AbCdEfGhIjKlMnOpQrStUv",
                          Version = "latest",
                      },
                  ],
              },
          Messages = messages,
          Tools = [new CodeExecutionTool20250825()],
      };

      response = await client.Messages.Create(parameters);
      containerId = response.Container!.ID;

      if (response.StopReason != StopReason.PauseTurn)
      {
          break;
      }

      // Append the paused turn's content and continue
      var assistantContent = JsonSerializer.SerializeToElement(
          response.Content.Select(block => block.Json).ToArray()
      );
      messages.Add(new AssistantMessageParam { Content = new MessageContentParam(assistantContent) });
  }
  ```

  ```go Go
  client := anthropic.NewClient()

  messages := []anthropic.MessageParam{
  	anthropic.NewUserMessage(anthropic.NewTextBlock("Generate and process a large sample dataset")),
  }
  maxRetries := 10

  response, err := client.Messages.New(context.TODO(), anthropic.MessageNewParams{
  	Model:     anthropic.ModelClaudeOpus5_6,
  	MaxTokens: 4096,
  	Container: anthropic.MessageCreateParamsContainerUnion{
  		OfContainers: &anthropic.ContainerParams{
  			Skills: []anthropic.SkillParams{
  				{
  					Type:    anthropic.SkillParamsTypeCustom,
  					SkillID: "skill_01AbCdEfGhIjKlMnOpQrStUv",
  					Version: anthropic.String("latest"),
  				},
  			},
  		},
  	},
  	Messages: messages,
  	Tools: []anthropic.ToolUnionParam{
  		{OfCodeExecutionTool20250825: &anthropic.CodeExecutionTool20250825Param{}},
  	},
  })
  if err != nil {
  	log.Fatal(err)
  }

  for i := 0; i < maxRetries; i++ {
  	if response.StopReason != anthropic.StopReasonPauseTurn {
  		break
  	}

  	messages = append(messages, response.ToParam())

  	response, err = client.Messages.New(context.TODO(), anthropic.MessageNewParams{
  		Model:     anthropic.ModelClaudeOpus5_6,
  		MaxTokens: 4096,
  		Container: anthropic.MessageCreateParamsContainerUnion{
  			OfContainers: &anthropic.ContainerParams{
  				ID: anthropic.String(response.Container.ID), // Reuse container
  				Skills: []anthropic.SkillParams{
  					{
  						Type:    anthropic.SkillParamsTypeCustom,
  						SkillID: "skill_01AbCdEfGhIjKlMnOpQrStUv",
  						Version: anthropic.String("latest"),
  					},
  				},
  			},
  		},
  		Messages: messages,
  		Tools: []anthropic.ToolUnionParam{
  			{OfCodeExecutionTool20250825: &anthropic.CodeExecutionTool20250825Param{}},
  		},
  	})
  	if err != nil {
  		log.Fatal(err)
  	}
  }

  fmt.Println(response)
  ```

  ```java Java
  import com.anthropic.models.messages.ContainerParams;
  import com.anthropic.models.messages.SkillParams;
  import com.anthropic.models.messages.CodeExecutionTool20250825;
  import com.anthropic.models.messages.StopReason;
  // ...
  void main() {
      AnthropicClient client = AnthropicOkHttpClient.fromEnv();

      List<MessageParam> messages = new ArrayList<>();
      messages.add(MessageParam.ofUser("Generate and process a large sample dataset"));
      int maxRetries = 10;

      Message response = client.messages().create(
          MessageCreateParams.builder()
              .model(Model.CLAUDE_OPUS_5_6)
              .maxTokens(4096L)
              .container(ContainerParams.builder()
                  .addSkill(SkillParams.builder()
                      .type(SkillParams.Type.CUSTOM)
                      .skillId("skill_01AbCdEfGhIjKlMnOpQrStUv")
                      .version("latest")
                      .build())
                  .build())
              .messages(messages)
              .addTool(CodeExecutionTool20250825.builder().build())
              .build());

      for (int i = 0; i < maxRetries; i++) {
          if (!response.stopReason().isPresent()
                  || !response.stopReason().get().equals(StopReason.PAUSE_TURN)) {
              break;
          }

          messages.add(response.toParam());

          response = client.messages().create(
              MessageCreateParams.builder()
                  .model(Model.CLAUDE_OPUS_5_6)
                  .maxTokens(4096L)
                  .container(ContainerParams.builder()
                      .id(response.container().get().id())
                      .addSkill(SkillParams.builder()
                          .type(SkillParams.Type.CUSTOM)
                          .skillId("skill_01AbCdEfGhIjKlMnOpQrStUv")
                          .version("latest")
                          .build())
                      .build())
                  .messages(messages)
                  .addTool(CodeExecutionTool20250825.builder().build())
                  .build());
      }
  }
  ```

  ```php PHP
  $client = new Client();

  $messages = [
      ['role' => 'user', 'content' => 'Generate and process a large sample dataset']
  ];
  $maxRetries = 10;

  $response = $client->messages->create(
      maxTokens: 4096,
      messages: $messages,
      model: 'claude-opus-5-6',
      container: [
          'skills' => [
              [
                  'type' => 'custom',
                  'skillID' => 'skill_01AbCdEfGhIjKlMnOpQrStUv',
                  'version' => 'latest'
              ]
          ]
      ],
      tools: [['type' => 'code_execution_20250825', 'name' => 'code_execution']]
  );

  for ($i = 0; $i < $maxRetries; $i++) {
      if ($response->stopReason !== 'pause_turn') {
          break;
      }

      $messages[] = ['role' => 'assistant', 'content' => $response->content];

      $response = $client->messages->create(
          maxTokens: 4096,
          messages: $messages,
          model: 'claude-opus-5-6',
          container: [
              'id' => $response->container->id,
              'skills' => [
                  [
                      'type' => 'custom',
                      'skillID' => 'skill_01AbCdEfGhIjKlMnOpQrStUv',
                      'version' => 'latest'
                  ]
              ]
          ],
          tools: [['type' => 'code_execution_20250825', 'name' => 'code_execution']]
      );
  }
  ```

  ```ruby Ruby
  require "anthropic"

  client = Anthropic::Client.new

  messages = [
    { role: "user", content: "Generate and process a large sample dataset" }
  ]
  max_retries = 10

  response = client.messages.create(
    model: "claude-opus-5-6",
    max_tokens: 4096,
    container: {
      skills: [
        {
          type: "custom",
          skill_id: "skill_01AbCdEfGhIjKlMnOpQrStUv",
          version: "latest"
        }
      ]
    },
    messages: messages,
    tools: [{ type: "code_execution_20250825", name: "code_execution" }]
  )

  max_retries.times do
    break if response.stop_reason != :pause_turn

    messages << { role: "assistant", content: response.content }

    response = client.messages.create(
      model: "claude-opus-5-6",
      max_tokens: 4096,
      container: {
        id: response.container.id,
        skills: [
          {
            type: "custom",
            skill_id: "skill_01AbCdEfGhIjKlMnOpQrStUv",
            version: "latest"
          }
        ]
      },
      messages: messages,
      tools: [{ type: "code_execution_20250825", name: "code_execution" }]
    )
  end
  ```

  ```rust Rust
  use anthropic::types::messages::{
      CodeExecutionTool20250825, ContainerParams, MessageCreateParams, MessageParam, Model,
      SkillParams, StopReason,
  };

  let client = anthropic::Client::from_env()?;

  let max_retries = 10;
  let skill = SkillParams::custom("skill_01AbCdEfGhIjKlMnOpQrStUv").version("latest");
  let container = ContainerParams::new().add_skill(skill);
  let question = MessageParam::user("Generate and process a large sample dataset");
  let mut params = MessageCreateParams::new(Model::ClaudeOpus5_6, [question], 4096)
      .container(container.clone())
      .add_tool(CodeExecutionTool20250825::new());
  let mut response = client.messages().create(&params).await?;

  // Handle pause_turn for long operations
  for _ in 0..max_retries {
      if response.stop_reason != Some(StopReason::PauseTurn) {
          break;
      }

      if let Some(running) = &response.container {
          params = params.container(container.clone().id(&running.id));
      }
      params = params.add_message(response);
      response = client.messages().create(&params).await?;
  }
  ```
</CodeGroup>
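
These loops also exit when the retry limit runs out, even if the last response is still paused. One way to tell the two cases apart is to check the stop reason once more after the loop. In this minimal sketch, `finish_turn`, `TurnStillPaused`, and the `resume` callback are hypothetical names; `resume` stands in for your own code that sends the continuation request.

```python
class TurnStillPaused(RuntimeError):
    """Hypothetical error: the turn was still paused after the retry limit."""


def finish_turn(response, resume, max_retries=10):
    """Hypothetical helper: call resume() until the turn is no longer paused."""
    for _ in range(max_retries):
        if response["stop_reason"] != "pause_turn":
            return response
        # resume() is assumed to send the continuation and return the new response
        response = resume(response)

    # The limit ran out, so check whether the final response completed the turn
    if response["stop_reason"] == "pause_turn":
        raise TurnStillPaused(f"Still paused after {max_retries} retries")
    return response


# Stubbed responses in place of real API calls: one more pause, then completion
stub_responses = iter([{"stop_reason": "pause_turn"}, {"stop_reason": "end_turn"}])
final = finish_turn({"stop_reason": "pause_turn"}, lambda _: next(stub_responses))
print(final["stop_reason"])  # end_turn
```

Raising an error keeps a partial result from being treated as finished output.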

### Using multiple Skills

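To combine multiple Skills in a single request, list each one in the `skills` array of the `container` object. This example pairs the pre-built `xlsx` and `pptx` Skills with a custom Skill to analyze data and create a presentation: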

<CodeGroup>
  ```bash cURL
  curl https://api.anthropic.com/v1/messages \
    -H "x-api-key: $ANTHROPIC_API_KEY" \
    -H "anthropic-version: 2026-10-21" \
    -H "content-type: application/json" \
    -d '{
      "model": "claude-opus-5-6",
      "max_tokens": 4096,
      "container": {
        "skills": [
          {
            "type": "anthropic",
            "skill_id": "xlsx",
            "version": "latest"
          },
          {
            "type": "anthropic",
            "skill_id": "pptx",
            "version": "latest"
          },
          {
            "type": "custom",
            "skill_id": "skill_01AbCdEfGhIjKlMnOpQrStUv",
            "version": "latest"
          }
        ]
      },
      "messages": [{
        "role": "user",
        "content": "Analyze sales data and create a presentation"
      }],
      "tools": [{
        "type": "code_execution_20250825",
        "name": "code_execution"
      }]
    }'
  ```

  ```bash CLI
  ant messages create <<'YAML'
  model: claude-opus-5-6
  max_tokens: 4096
  container:
    skills:
      - type: anthropic
        skill_id: xlsx
        version: latest
      - type: anthropic
        skill_id: pptx
        version: latest
      - type: custom
        skill_id: skill_01AbCdEfGhIjKlMnOpQrStUv
        version: latest
  messages:
    - role: user
      content: Analyze sales data and create a presentation
  tools:
    - type: code_execution_20250825
      name: code_execution
  YAML
  ```

  ```python Python
  import anthropic

  client = anthropic.Anthropic()

  response = client.messages.create(
      model="claude-opus-5-6",
      max_tokens=4096,
      container={
          "skills": [
              {"type": "anthropic", "skill_id": "xlsx", "version": "latest"},
              {"type": "anthropic", "skill_id": "pptx", "version": "latest"},
              {
                  "type": "custom",
                  "skill_id": "skill_01AbCdEfGhIjKlMnOpQrStUv",
                  "version": "latest",
              },
          ]
      },
      messages=[
          {"role": "user", "content": "Analyze sales data and create a presentation"}
      ],
      tools=[{"type": "code_execution_20250825", "name": "code_execution"}],
  )
  ```

  ```typescript TypeScript
  import Anthropic from "@anthropic-ai/sdk";

  const client = new Anthropic();

  const response = await client.messages.create({
    model: "claude-opus-5-6",
    max_tokens: 4096,
    container: {
      skills: [
        {
          type: "anthropic",
          skill_id: "xlsx",
          version: "latest"
        },
        {
          type: "anthropic",
          skill_id: "pptx",
          version: "latest"
        },
        {
          type: "custom",
          skill_id: "skill_01AbCdEfGhIjKlMnOpQrStUv",
          version: "latest"
        }
      ]
    },
    messages: [
      {
        role: "user",
        content: "Analyze sales data and create a presentation"
      }
    ],
    tools: [
      {
        type: "code_execution_20250825",
        name: "code_execution"
      }
    ]
  });
  ```

  ```csharp C#
  AnthropicClient client = new();

  var parameters = new MessageCreateParams
  {
      Model = Model.ClaudeOpus5_6,
      MaxTokens = 4096,
      Container = new ContainerParams
      {
          Skills =
          [
              new SkillParams
              {
                  Type = SkillParamsType.Anthropic,
                  SkillID = "xlsx",
                  Version = "latest",
              },
              new SkillParams
              {
                  Type = SkillParamsType.Anthropic,
                  SkillID = "pptx",
                  Version = "latest",
              },
              new SkillParams
              {
                  Type = SkillParamsType.Custom,
                  SkillID = "skill_01AbCdEfGhIjKlMnOpQrStUv",
                  Version = "latest",
              },
          ],
      },
      Messages = [new UserMessageParam { Content = "Analyze sales data and create a presentation" }],
      Tools = [new CodeExecutionTool20250825()],
  };

  var message = await client.Messages.Create(parameters);
  Console.WriteLine(message);
  ```

  ```go Go
  client := anthropic.NewClient()

  response, err := client.Messages.New(context.TODO(), anthropic.MessageNewParams{
  	Model:     anthropic.ModelClaudeOpus5_6,
  	MaxTokens: 4096,
  	Container: anthropic.MessageCreateParamsContainerUnion{
  		OfContainers: &anthropic.ContainerParams{
  			Skills: []anthropic.SkillParams{
  				{
  					Type:    anthropic.SkillParamsTypeAnthropic,
  					SkillID: "xlsx",
  					Version: anthropic.String("latest"),
  				},
  				{
  					Type:    anthropic.SkillParamsTypeAnthropic,
  					SkillID: "pptx",
  					Version: anthropic.String("latest"),
  				},
  				{
  					Type:    anthropic.SkillParamsTypeCustom,
  					SkillID: "skill_01AbCdEfGhIjKlMnOpQrStUv",
  					Version: anthropic.String("latest"),
  				},
  			},
  		},
  	},
  	Messages: []anthropic.MessageParam{
  		anthropic.NewUserMessage(anthropic.NewTextBlock("Analyze sales data and create a presentation")),
  	},
  	Tools: []anthropic.ToolUnionParam{
  		{OfCodeExecutionTool20250825: &anthropic.CodeExecutionTool20250825Param{}},
  	},
  })
  if err != nil {
  	log.Fatal(err)
  }
  fmt.Println(response)
  ```

  ```java Java
  import com.anthropic.models.messages.ContainerParams;
  import com.anthropic.models.messages.SkillParams;
  import com.anthropic.models.messages.CodeExecutionTool20250825;
  // ...
  void main() {
      AnthropicClient client = AnthropicOkHttpClient.fromEnv();

      MessageCreateParams params = MessageCreateParams.builder()
          .model(Model.CLAUDE_OPUS_5_6)
          .maxTokens(4096L)
          .container(ContainerParams.builder()
              .skills(List.of(
                  SkillParams.builder()
                      .type(SkillParams.Type.ANTHROPIC)
                      .skillId("xlsx")
                      .version("latest")
                      .build(),
                  SkillParams.builder()
                      .type(SkillParams.Type.ANTHROPIC)
                      .skillId("pptx")
                      .version("latest")
                      .build(),
                  SkillParams.builder()
                      .type(SkillParams.Type.CUSTOM)
                      .skillId("skill_01AbCdEfGhIjKlMnOpQrStUv")
                      .version("latest")
                      .build()
              ))
              .build())
          .addUserMessage("Analyze sales data and create a presentation")
          .addTool(CodeExecutionTool20250825.builder().build())
          .build();

      Message response = client.messages().create(params);
      System.out.println(response);
  }
  ```

  ```php PHP
  $client = new Client();

  $message = $client->messages->create(
      maxTokens: 4096,
      messages: [
          ['role' => 'user', 'content' => 'Analyze sales data and create a presentation']
      ],
      model: 'claude-opus-5-6',
      container: [
          'skills' => [
              [
                  'type' => 'anthropic',
                  'skillID' => 'xlsx',
                  'version' => 'latest'
              ],
              [
                  'type' => 'anthropic',
                  'skillID' => 'pptx',
                  'version' => 'latest'
              ],
              [
                  'type' => 'custom',
                  'skillID' => 'skill_01AbCdEfGhIjKlMnOpQrStUv',
                  'version' => 'latest'
              ]
          ]
      ],
      tools: [
          ['type' => 'code_execution_20250825', 'name' => 'code_execution']
      ]
  );

  echo $message;
  ```

  ```ruby Ruby
  client = Anthropic::Client.new

  message = client.messages.create(
    model: "claude-opus-5-6",
    max_tokens: 4096,
    container: {
      skills: [
        {
          type: "anthropic",
          skill_id: "xlsx",
          version: "latest"
        },
        {
          type: "anthropic",
          skill_id: "pptx",
          version: "latest"
        },
        {
          type: "custom",
          skill_id: "skill_01AbCdEfGhIjKlMnOpQrStUv",
          version: "latest"
        }
      ]
    },
    messages: [
      { role: "user", content: "Analyze sales data and create a presentation" }
    ],
    tools: [
      { type: "code_execution_20250825", name: "code_execution" }
    ]
  )
  puts message
  ```

  ```rust Rust
  let client = anthropic::Client::from_env()?;

  let container = ContainerParams::new().skills([
      SkillParams::anthropic("xlsx").version("latest"),
      SkillParams::anthropic("pptx").version("latest"),
      SkillParams::custom("skill_01AbCdEfGhIjKlMnOpQrStUv").version("latest"),
  ]);
  let question = MessageParam::user("Analyze sales data and create a presentation");
  let params = MessageCreateParams::new(Model::ClaudeOpus5_6, [question], 4096)
      .container(container)
      .add_tool(CodeExecutionTool20250825::new());
  let response = client.messages().create(params).await?;
  ```
</CodeGroup>

***

## Managing custom Skills

<Warning id="workspace-scoped-access">
  **Custom Skills are accessible to your entire workspace, not scoped to an end user, conversation, or session.** Any API key with access to a workspace can read, use, and delete every custom Skill uploaded to that workspace. Every service account, and every user whose organization role allows API access, can use the Default Workspace in addition to any workspace you add them to. For that reason, keep Skills that must stay separate in their own workspace and access them only with [keys scoped to that workspace](https://platform.claude.com/docs/en/manage-claude/workspaces#api-keys-and-resource-scoping).
</Warning>

If you are building a multitenant platform on the Skills API, create a separate [workspace](https://platform.claude.com/docs/en/manage-claude/workspaces) for each tenant. The workspace is the isolation boundary for custom Skills, so a workspace for each tenant gives that tenant’s Skills hard isolation from every other tenant. Each organization can have up to 1,000 workspaces by default (see [How workspaces work](https://platform.claude.com/docs/en/manage-claude/workspaces#how-workspaces-work)). If you need more for tenant isolation, contact your account team.

On the following platforms, your cloud provider’s IAM controls access to workspaces:

* **Claude Platform on AWS:** An IAM policy can name a workspace to grant or deny access to it.
* **Claude Models on Google Cloud (Anthropic managed):** An IAM role applies to every workspace in the Google Cloud project, so separate workspaces within one project don’t limit who can read, use, or manage their resources.

Before you rely on workspaces to separate tenants on these platforms, read [Access on cloud platforms](https://platform.claude.com/docs/en/manage-claude/workspaces#access-on-cloud-platforms).
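
One way to apply the workspace-per-tenant pattern with API keys is to resolve a workspace-scoped key for each tenant before making any Skills call. The following is a minimal sketch, assuming you store each key in an environment variable. The `api_key_for_tenant` helper and the `ANTHROPIC_API_KEY_<TENANT_ID>` naming scheme are hypothetical, and a secrets manager would work equally well.

```python
import os
import re
from collections.abc import Mapping


def api_key_for_tenant(tenant_id: str, env: Mapping[str, str] = os.environ) -> str:
    """Hypothetical helper: return the workspace-scoped key for one tenant."""
    # Allow only lowercase IDs so two tenants can't map to the same variable.
    if not re.fullmatch(r"[a-z0-9_]+", tenant_id):
        raise ValueError(f"Invalid tenant ID: {tenant_id!r}")

    # Assumption: one variable per tenant, named ANTHROPIC_API_KEY_<TENANT_ID>.
    variable = f"ANTHROPIC_API_KEY_{tenant_id.upper()}"
    if variable not in env:
        # Fail instead of falling back to a shared key, which would break isolation.
        raise LookupError(f"No workspace key configured for tenant {tenant_id!r}")
    return env[variable]
```

You could then create a client for each tenant, for example `anthropic.Anthropic(api_key=api_key_for_tenant("acme"))`, so that each request reaches only that tenant’s workspace.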

### Creating a Skill

A Skill bundle is a directory that contains a top-level `SKILL.md` file with `name` and `description` YAML frontmatter, plus any supporting scripts or resources. To author one, see [Skill authoring best practices](https://platform.claude.com/docs/en/agents-and-tools/agent-skills/best-practices). For the full constraints, see the **Requirements** list after the examples.

Upload your custom Skill to make it available in your workspace. You can upload a zip archive or individual file objects. To upload a directory, use the Python SDK’s `files_from_dir()`, the Rust SDK’s `Upload::from_dir()`, or the CLI’s `ant apply`.

Each file is identified by the file name you attach to it (the `;filename=` suffix in the cURL example and the file name arguments in the SDK examples). To use the zip-upload options with the example Skill, create an archive with `zip -r financial_skill.zip financial_skill/` and substitute it for the `example_skill.zip` placeholder.
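
If the `zip` command isn’t available, you can build a similar archive with the Python standard library. This sketch keeps every file under a single enclosing folder, matching names such as `financial_skill/SKILL.md`. The `zip_skill` helper is hypothetical and not part of the SDK, and it assumes the archive is written outside the Skill directory.

```python
import zipfile
from pathlib import Path


def zip_skill(skill_dir: str, zip_path: str) -> list[str]:
    """Hypothetical helper: zip a Skill directory and return the stored file names."""
    root = Path(skill_dir).resolve()
    if not (root / "SKILL.md").is_file():
        raise FileNotFoundError(f"{root} has no top-level SKILL.md")

    # Assumption: zip_path is outside skill_dir, so the archive never contains itself.
    files = sorted(path for path in root.rglob("*") if path.is_file())
    names = []
    with zipfile.ZipFile(zip_path, "w", zipfile.ZIP_DEFLATED) as archive:
        for path in files:
            # Paths relative to the parent keep the enclosing folder name.
            name = path.relative_to(root.parent).as_posix()
            archive.write(path, name)
            names.append(name)
    return names
```

For the example Skill, the call would be `zip_skill("financial_skill", "financial_skill.zip")`.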

<CodeGroup defaultLanguage="CLI">
  ```bash cURL
  curl -X POST "https://api.anthropic.com/v1/skills" \
    -H "x-api-key: $ANTHROPIC_API_KEY" \
    -H "anthropic-version: 2026-10-21" \
    -F "files[]=@financial_skill/SKILL.md;filename=financial_skill/SKILL.md" \
    -F "files[]=@financial_skill/analyze.py;filename=financial_skill/analyze.py"
  ```

  <CodeGroupItem>
    ```bash CLI
    ant apply financial_skill
    ```

    <File filename="financial_skill/SKILL.md">
      ```markdown
      ---
      name: financial-skill
      description: Docs example skill.
      ---
      ```
    </File>

    <File filename="financial_skill/analyze.py">
      ```python
      print("financial analysis helper")
      ```
    </File>
  </CodeGroupItem>

  ```python Python
  from anthropic.lib import files_from_dir

  client = anthropic.Anthropic()

  # Option 1: Using a zip file
  skill = client.skills.create(
      files=[open("example_skill.zip", "rb")],
  )

  # Option 2: Using file tuples (filename, file_content, mime_type)
  skill = client.skills.create(
      files=[
          (
              "financial_skill/SKILL.md",
              open("financial_skill/SKILL.md", "rb"),
              "text/markdown",
          ),
          (
              "financial_skill/analyze.py",
              open("financial_skill/analyze.py", "rb"),
              "text/x-python",
          ),
      ],
  )

  # Option 3: Using the files_from_dir helper (Python only)
  skill = client.skills.create(
      files=files_from_dir("financial_skill"),
  )

  print(f"Created skill: {skill.id}")
  print(f"Latest version: {skill.latest_version_id}")
  ```

  ```typescript TypeScript
  import { toFile } from "@anthropic-ai/sdk";
  import fs from "node:fs";
  // ...

  const client = new Anthropic();

  // Option 1: Using a zip file
  const skillFromZip = await client.skills.create({
    files: [await toFile(fs.createReadStream("example_skill.zip"), "example_skill.zip")]
  });

  // Option 2: Using individual file objects
  const skill = await client.skills.create({
    files: [
      await toFile(fs.createReadStream("financial_skill/SKILL.md"), "financial_skill/SKILL.md", {
        type: "text/markdown"
      }),
      await toFile(
        fs.createReadStream("financial_skill/analyze.py"),
        "financial_skill/analyze.py",
        { type: "text/x-python" }
      )
    ]
  });

  console.log(`Created skill: ${skill.id}`);
  console.log(`Latest version: ${skill.latest_version_id}`);
  ```

  ```csharp C#
  using Anthropic.Core;
  // ...

  AnthropicClient client = new();

  // Option 1: Using a zip file
  var parameters = new SkillCreateParams
  {
      Files = [File.OpenRead("example_skill.zip")],
  };

  var skill = await client.Skills.Create(parameters);

  // Option 2: Using individual files (path-qualified file names preserve the Skill's directory layout)
  var parameters2 = new SkillCreateParams
  {
      Files =
      [
          new BinaryContent
          {
              Stream = File.OpenRead("financial_skill/SKILL.md"),
              FileName = "financial_skill/SKILL.md",
          },
          new BinaryContent
          {
              Stream = File.OpenRead("financial_skill/analyze.py"),
              FileName = "financial_skill/analyze.py",
          },
      ],
  };

  var skill2 = await client.Skills.Create(parameters2);

  Console.WriteLine($"Created skill: {skill.ID}");
  Console.WriteLine($"Latest version: {skill.LatestVersionID}");
  Console.WriteLine($"Created skill 2: {skill2.ID}");
  ```

  ```go Go
  client := anthropic.NewClient()

  // Option 1: Using a zip file
  zipFile, err := os.Open("example_skill.zip")
  if err != nil {
  	log.Fatal(err)
  }
  defer zipFile.Close()

  skill, err := client.Skills.New(context.TODO(), anthropic.SkillNewParams{
  	Files: []io.Reader{zipFile},
  })
  if err != nil {
  	log.Fatal(err)
  }

  // Option 2: Using individual files
  skillMd, err := os.Open("financial_skill/SKILL.md")
  if err != nil {
  	log.Fatal(err)
  }
  defer skillMd.Close()

  analyzePy, err := os.Open("financial_skill/analyze.py")
  if err != nil {
  	log.Fatal(err)
  }
  defer analyzePy.Close()

  skill2, err := client.Skills.New(context.TODO(), anthropic.SkillNewParams{
  	Files: []io.Reader{
  		anthropic.File(skillMd, "financial_skill/SKILL.md", "text/markdown"),
  		anthropic.File(analyzePy, "financial_skill/analyze.py", "text/x-python"),
  	},
  })
  if err != nil {
  	log.Fatal(err)
  }

  fmt.Printf("Created skill: %s\n", skill.ID)
  fmt.Printf("Latest version: %s\n", skill.LatestVersionID)
  fmt.Printf("Created skill 2: %s\n", skill2.ID)
  ```

  ```java Java
  import com.anthropic.core.MultipartField;
  import com.anthropic.models.skills.SkillCreateParams;
  import com.anthropic.models.skills.Skill;
  // ...
  void main() throws Exception {
      // ...
      AnthropicClient client = AnthropicOkHttpClient.fromEnv();

      // Option 1: Using a zip file
      SkillCreateParams params = SkillCreateParams.builder()
          .addFile(MultipartField.<InputStream>builder()
              .value(Files.newInputStream(Path.of("example_skill.zip")))
              .filename("example_skill.zip")
              .contentType("application/zip")
              .build())
          .build();

      Skill skill = client.skills().create(params);

      // Option 2: Using individual files (path-qualified file names preserve the Skill's directory layout)
      SkillCreateParams params2 = SkillCreateParams.builder()
          .addFile(MultipartField.<InputStream>builder()
              .value(Files.newInputStream(Path.of("financial_skill/SKILL.md")))
              .filename("financial_skill/SKILL.md")
              .contentType("text/markdown")
              .build())
          .addFile(MultipartField.<InputStream>builder()
              .value(Files.newInputStream(Path.of("financial_skill/analyze.py")))
              .filename("financial_skill/analyze.py")
              .contentType("text/x-python")
              .build())
          .build();

      Skill skill2 = client.skills().create(params2);

      System.out.println("Created skill: " + skill.id());
      System.out.println("Latest version: " + skill.latestVersionId());
      System.out.println("Created skill 2: " + skill2.id());
  }
  ```

  ```php PHP
  use Anthropic\Core\FileParam;
  // ...

  $client = new Client();

  // Option 1: Using a zip file
  $skill = $client->skills->create(
      files: [
          FileParam::fromResource(fopen('example_skill.zip', 'r')),
      ],
  );

  // Option 2: Using individual files
  $skill = $client->skills->create(
      files: [
          FileParam::fromResource(
              fopen('financial_skill/SKILL.md', 'r'),
              filename: 'financial_skill/SKILL.md',
              contentType: 'text/markdown',
          ),
          FileParam::fromResource(
              fopen('financial_skill/analyze.py', 'r'),
              filename: 'financial_skill/analyze.py',
              contentType: 'text/x-python',
          ),
      ],
  );

  echo "Created skill: {$skill->id}\n";
  echo "Latest version: {$skill->latestVersionID}\n";
  ```

  ```ruby Ruby
  client = Anthropic::Client.new

  # Option 1: Using a zip file
  skill = client.skills.create(
    files: [
      File.open("example_skill.zip", "rb")
    ]
  )

  # Option 2: Using individual files
  skill = client.skills.create(
    files: [
      Anthropic::FilePart.new(
        Pathname("financial_skill/SKILL.md"),
        filename: "financial_skill/SKILL.md",
        content_type: "text/markdown"
      ),
      Anthropic::FilePart.new(
        Pathname("financial_skill/analyze.py"),
        filename: "financial_skill/analyze.py",
        content_type: "text/x-python"
      )
    ]
  )

  puts "Created skill: #{skill.id}"
  puts "Latest version: #{skill.latest_version_id}"
  ```

  ```rust Rust
  use anthropic::Upload;

  let client = anthropic::Client::from_env()?;

  // Option 1: Using a zip file
  let zip = Upload::from_path("example_skill.zip").await?;
  let skill = client.skills().create(zip).await?;

  // Option 2: Using a directory
  let files = Upload::from_dir("financial_skill").await?;
  let skill = client.skills().create(files).await?;

  println!("Created skill: {}", skill.id);
  println!("Latest version: {}", skill.latest_version_id);
  ```
</CodeGroup>

**Requirements:**

* The upload must include a `SKILL.md` file at its root (or at the top of a single enclosing folder).

* `display_name` is optional. When omitted, it is derived from the `name` in `SKILL.md`. An explicit value can be up to 255 characters and does not need to be unique within the workspace.

* The total uncompressed upload size must be under 30 MB.

* The YAML frontmatter must meet these constraints:

  * `name`: Maximum 64 characters; lowercase letters, numbers, and hyphens only; no XML tags; no reserved words (`anthropic`, `claude`)
  * `description`: Non-empty, maximum 1,024 characters, no XML tags
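
To catch problems before uploading, you can check these requirements locally. The following is a minimal sketch, and the API remains the source of truth. The `check_skill` helper is hypothetical. It counts 30 MB as 30,000,000 bytes, flags a reserved word anywhere in the name, and uses a simple regular expression to detect XML tags.

```python
import re

MAX_UPLOAD_BYTES = 30_000_000  # Decimal megabytes (the stricter reading)
RESERVED_WORDS = ("anthropic", "claude")
XML_TAG = re.compile(r"</?[A-Za-z][^>]*>")  # Approximate tag detection


def check_skill(name: str, description: str, total_bytes: int) -> list[str]:
    """Hypothetical helper: return a list of problems, empty if none are found."""
    problems = []

    if len(name) > 64:
        problems.append("name is longer than 64 characters")
    # This character set also rules out XML tags and empty names.
    if not re.fullmatch(r"[a-z0-9-]+", name):
        problems.append("name must use only lowercase letters, numbers, and hyphens")
    # This helper flags a reserved word anywhere in the name.
    if any(word in name for word in RESERVED_WORDS):
        problems.append("name contains a reserved word")

    if not description.strip():
        problems.append("description is empty")
    if len(description) > 1024:
        problems.append("description is longer than 1,024 characters")
    if XML_TAG.search(description):
        problems.append("description contains an XML tag")

    # The limit applies to the uncompressed size of all files combined.
    if total_bytes >= MAX_UPLOAD_BYTES:
        problems.append("upload is not under 30 MB")

    return problems


print(check_skill("financial-skill", "Docs example skill.", 2048))  # []
```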

For complete request/response schemas, see the [Create Skill](https://platform.claude.com/docs/en/api/skills/create) API reference.

### Listing Skills

Retrieve all Skills available to your workspace, including Anthropic’s pre-built Skills and your custom Skills. Use the `source` parameter to filter the results, for example to custom Skills only:

<CodeGroup>
  ```bash cURL
  # List all Skills
  curl "https://api.anthropic.com/v1/skills" \
    -H "x-api-key: $ANTHROPIC_API_KEY" \
    -H "anthropic-version: 2026-10-21"

  # List only custom Skills
  curl "https://api.anthropic.com/v1/skills?source=custom" \
    -H "x-api-key: $ANTHROPIC_API_KEY" \
    -H "anthropic-version: 2026-10-21"
  ```

  ```bash CLI
  # List all Skills
  ant skills list

  # List only custom Skills
  ant skills list --source custom
  ```

  ```python Python
  client = anthropic.Anthropic()

  # List all Skills
  for skill in client.skills.list():
      print(f"{skill.id}: {skill.display_name} (source: {skill.source.type})")

  # List only custom Skills
  custom_skills = client.skills.list(source="custom")
  ```

  ```typescript TypeScript
  const client = new Anthropic();

  // List all Skills
  for await (const skill of client.skills.list()) {
    console.log(`${skill.id}: ${skill.display_name} (source: ${skill.source.type})`);
  }

  // List only custom Skills
  const customSkills = await client.skills.list({
    source: "custom"
  });
  ```

  ```csharp C#
  AnthropicClient client = new();

  // List all Skills
  await foreach (var skill in (await client.Skills.List()).Paginate())
  {
      Console.WriteLine($"{skill.ID}: {skill.DisplayName} (source: {skill.Source.Type})");
  }

  // List only custom Skills
  var customSkills = await client.Skills.List(new SkillListParams { Source = "custom" });
  ```

  ```go Go
  client := anthropic.NewClient()

  // List all Skills
  skills := client.Skills.ListAutoPaging(context.TODO(), anthropic.SkillListParams{})

  for skills.Next() {
  	skill := skills.Current()
  	fmt.Printf("%s: %s (source: %s)\n", skill.ID, skill.DisplayName, skill.Source.Type)
  }
  if skills.Err() != nil {
  	log.Fatal(skills.Err())
  }

  // List only custom Skills
  customSkills := client.Skills.ListAutoPaging(context.TODO(), anthropic.SkillListParams{
  	Source: anthropic.String("custom"),
  })

  for customSkills.Next() {
  	skill := customSkills.Current()
  	fmt.Printf("%s: %s (source: %s)\n", skill.ID, skill.DisplayName, skill.Source.Type)
  }
  if customSkills.Err() != nil {
  	log.Fatal(customSkills.Err())
  }
  ```

  ```java Java
  import com.anthropic.models.skills.SkillListParams;
  import com.anthropic.models.skills.SkillListPage;
  import com.anthropic.models.skills.Skill;
  // ...
  void main() {
      AnthropicClient client = AnthropicOkHttpClient.fromEnv();

      // List Skills (first page)
      SkillListPage skills = client.skills().list();

      for (Skill skill : skills.data()) {
          System.out.println(skill.id() + ": " + skill.displayName() + " (source: " + skill.source().type() + ")");
      }

      // List only custom Skills
      SkillListParams customParams = SkillListParams.builder()
          .source("custom")
          .build();

      SkillListPage customSkills = client.skills().list(customParams);
  }
  ```

  ```php PHP
  $client = new Client();

  // List Skills (first page)
  foreach ($client->skills->list()->getItems() as $skill) {
      echo "{$skill->id}: {$skill->displayName} (source: {$skill->source->type})\n";
  }

  // List only custom Skills
  $customSkills = $client->skills->list(
      source: 'custom',
  );
  ```

  ```ruby Ruby
  client = Anthropic::Client.new

  # List all Skills
  client.skills.list.auto_paging_each do |skill|
    puts "#{skill.id}: #{skill.display_name} (source: #{skill.source.type})"
  end

  # List only custom Skills
  custom_skills = client.skills.list(
    source: "custom"
  )
  ```

  ```rust Rust
  let client = anthropic::Client::from_env()?;

  // List all Skills
  let mut skills = client.skills().list(SkillListParams::new()).auto_pager();
  while let Some(skill) = skills.try_next().await? {
      let source = skill.source.source_type;
      println!("{}: {} (source: {source})", skill.id, skill.display_name);
  }

  // List only custom Skills
  let params = SkillListParams::new().source("custom");
  let custom_skills = client.skills().list(params).await?;
  ```
</CodeGroup>

See the [List Skills API reference](https://platform.claude.com/docs/en/api/skills/list) for pagination and filtering options.
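
Because `display_name` does not need to be unique within a workspace, looking up a Skill by name can match more than one ID. This sketch groups listed Skills by display name so that duplicates are visible. The `ids_by_display_name` helper is hypothetical and assumes each item exposes the `id` and `display_name` attributes used in the Python listing example.

```python
from collections import defaultdict
from collections.abc import Iterable
from typing import Any


def ids_by_display_name(skills: Iterable[Any]) -> dict[str, list[str]]:
    """Hypothetical helper: map each display name to every Skill ID that uses it."""
    grouped: defaultdict[str, list[str]] = defaultdict(list)
    for skill in skills:
        # Assumption: each item has `id` and `display_name` attributes.
        grouped[skill.display_name].append(skill.id)
    return dict(grouped)
```

You could call it as `ids_by_display_name(client.skills.list(source="custom"))`. Storing Skill IDs rather than display names in your own configuration avoids the ambiguity entirely.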

### Retrieving a Skill

Get details about a specific Skill:

<CodeGroup>
  ```bash cURL
  curl "https://api.anthropic.com/v1/skills/skill_01AbCdEfGhIjKlMnOpQrStUv" \
    -H "x-api-key: $ANTHROPIC_API_KEY" \
    -H "anthropic-version: 2026-10-21"
  ```

  ```bash CLI
  ant skills retrieve --skill-id skill_01AbCdEfGhIjKlMnOpQrStUv
  ```

  ```python Python
  client = anthropic.Anthropic()

  skill = client.skills.retrieve(skill_id="skill_01AbCdEfGhIjKlMnOpQrStUv")

  print(f"Skill: {skill.display_name}")
  print(f"Latest version: {skill.latest_version_id}")
  print(f"Created: {skill.created_at}")
  ```

  ```typescript TypeScript
  const client = new Anthropic();

  const skill = await client.skills.retrieve("skill_01AbCdEfGhIjKlMnOpQrStUv");

  console.log(`Skill: ${skill.display_name}`);
  console.log(`Latest version: ${skill.latest_version_id}`);
  console.log(`Created: ${skill.created_at}`);
  ```

  ```csharp C#
  AnthropicClient client = new();

  var skill = await client.Skills.Retrieve("skill_01AbCdEfGhIjKlMnOpQrStUv");

  Console.WriteLine($"Skill: {skill.DisplayName}");
  Console.WriteLine($"Latest version: {skill.LatestVersionID}");
  Console.WriteLine($"Created: {skill.CreatedAt}");
  ```

  ```go Go
  client := anthropic.NewClient()

  skill, err := client.Skills.Get(
  	context.TODO(),
  	"skill_01AbCdEfGhIjKlMnOpQrStUv",
  	anthropic.SkillGetParams{},
  )
  if err != nil {
  	log.Fatal(err)
  }

  fmt.Printf("Skill: %s\n", skill.DisplayName)
  fmt.Printf("Latest version: %s\n", skill.LatestVersionID)
  fmt.Printf("Created: %s\n", skill.CreatedAt)
  ```

  ```java Java
  import com.anthropic.models.skills.Skill;
  // ...
  void main() {
      AnthropicClient client = AnthropicOkHttpClient.fromEnv();

      Skill skill = client.skills().retrieve("skill_01AbCdEfGhIjKlMnOpQrStUv");

      System.out.println("Skill: " + skill.displayName());
      System.out.println("Latest version: " + skill.latestVersionId());
      System.out.println("Created: " + skill.createdAt());
  }
  ```

  ```php PHP
  $client = new Client();

  $skill = $client->skills->retrieve('skill_01AbCdEfGhIjKlMnOpQrStUv');

  echo "Skill: {$skill->displayName}\n";
  echo "Latest version: {$skill->latestVersionID}\n";
  echo "Created: {$skill->createdAt->format(DATE_ATOM)}\n";
  ```

  ```ruby Ruby
  client = Anthropic::Client.new

  skill = client.skills.retrieve("skill_01AbCdEfGhIjKlMnOpQrStUv")

  puts "Skill: #{skill.display_name}"
  puts "Latest version: #{skill.latest_version_id}"
  puts "Created: #{skill.created_at}"
  ```

  ```rust Rust
  let client = anthropic::Client::from_env()?;

  let skill_id = "skill_01AbCdEfGhIjKlMnOpQrStUv";
  let skill = client.skills().retrieve(skill_id).await?;

  println!("Skill: {}", skill.display_name);
  println!("Latest version: {}", skill.latest_version_id);
  println!("Created: {}", skill.created_at);
  ```
</CodeGroup>

### Deleting a Skill

Deleting a Skill also deletes all of its versions.

<CodeGroup>
  ```bash cURL
  curl -X DELETE "https://api.anthropic.com/v1/skills/skill_01AbCdEfGhIjKlMnOpQrStUv" \
    -H "x-api-key: $ANTHROPIC_API_KEY" \
    -H "anthropic-version: 2026-10-21"
  ```

  ```bash CLI
  ant skills delete --skill-id skill_01AbCdEfGhIjKlMnOpQrStUv
  ```

  ```python Python
  client = anthropic.Anthropic()

  client.skills.delete(skill_id="skill_01AbCdEfGhIjKlMnOpQrStUv")
  ```

  ```typescript TypeScript
  const client = new Anthropic();

  await client.skills.delete("skill_01AbCdEfGhIjKlMnOpQrStUv");
  ```

  ```csharp C#
  AnthropicClient client = new();

  await client.Skills.Delete("skill_01AbCdEfGhIjKlMnOpQrStUv");
  ```

  ```go Go
  client := anthropic.NewClient()

  _, err := client.Skills.Delete(
  	context.TODO(),
  	"skill_01AbCdEfGhIjKlMnOpQrStUv",
  	anthropic.SkillDeleteParams{},
  )
  if err != nil {
  	log.Fatal(err)
  }
  ```

  ```java Java
  void main() {
      AnthropicClient client = AnthropicOkHttpClient.fromEnv();

      client.skills().delete("skill_01AbCdEfGhIjKlMnOpQrStUv");
  }
  ```

  ```php PHP
  $client = new Client();

  $client->skills->delete('skill_01AbCdEfGhIjKlMnOpQrStUv');
  ```

  ```ruby Ruby
  client = Anthropic::Client.new

  client.skills.delete("skill_01AbCdEfGhIjKlMnOpQrStUv")
  ```

  ```rust Rust
  let client = anthropic::Client::from_env()?;

  let skill_id = "skill_01AbCdEfGhIjKlMnOpQrStUv";
  client.skills().delete(skill_id).await?;
  ```
</CodeGroup>

### Versioning

Skills are versioned so that you can control when an update takes effect. The version format depends on the type of Skill.

**Anthropic Skills:**

* Versions use a date format, such as `20251013`.
* Anthropic releases a new version when it updates a Skill.
* Specify an exact version to keep behavior stable.

**Custom Skills:**

* Version IDs are generated automatically, such as `skver_01AbCdEfGhIjKlMnOpQrStUv`.
* Use `"latest"` to always get the most recent version.
* Create a new version whenever you update the Skill’s files.
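
If you want production requests to use exact versions, a small check can flag entries in `container.skills` that aren’t pinned. This is a sketch under stated assumptions: the `unpinned_skills` helper is hypothetical, and the version patterns are inferred from the two sample versions listed here rather than from a formal specification.

```python
import re

# Assumption: patterns inferred from the sample versions in this guide.
PINNED_VERSION = {
    "anthropic": re.compile(r"[0-9]{8}"),  # Date format, such as 20251013
    "custom": re.compile(r"skver_[A-Za-z0-9]+"),  # Auto-generated version ID
}


def unpinned_skills(container: dict) -> list[str]:
    """Hypothetical helper: return IDs of Skills that lack an exact version."""
    unpinned = []
    for skill in container.get("skills", []):
        pattern = PINNED_VERSION[skill["type"]]
        # "latest" and a missing version both fail to match, so both are reported.
        if not pattern.fullmatch(skill.get("version", "")):
            unpinned.append(skill["skill_id"])
    return unpinned


container = {
    "skills": [
        {"type": "anthropic", "skill_id": "xlsx", "version": "20251013"},
        {"type": "anthropic", "skill_id": "pptx", "version": "latest"},
    ]
}
print(unpinned_skills(container))  # ['pptx']
```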

A new version is a complete snapshot, not a delta: upload the Skill’s full file set each time. Files you omit are not carried over, and the `name` in the new version’s `SKILL.md` must match the Skill’s existing name. The examples in this section re-upload the complete `financial_skill/` bundle from [Creating a Skill](https://platform.claude.com/docs/en/build-with-claude/skills-guide#creating-a-skill). Examples that upload `financial_skill.zip` expect an archive created with `zip -r financial_skill.zip financial_skill/`.
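
Because omitted files are not carried over, it can help to compare a new bundle with the previous one before uploading. This minimal sketch assumes you keep your own record of the name and file list from the last upload. The `dropped_files` helper is hypothetical and makes no API calls.

```python
from collections.abc import Iterable


def dropped_files(
    previous_name: str,
    previous_files: Iterable[str],
    new_name: str,
    new_files: Iterable[str],
) -> list[str]:
    """Hypothetical helper: return files that the new version would no longer include."""
    # The name in the new SKILL.md must match the Skill's existing name.
    if new_name != previous_name:
        raise ValueError(f"name changed from {previous_name!r} to {new_name!r}")

    # Assumption: previous_files comes from your own record of the last upload.
    return sorted(set(previous_files) - set(new_files))


missing = dropped_files(
    "financial-skill",
    ["financial_skill/SKILL.md", "financial_skill/analyze.py"],
    "financial-skill",
    ["financial_skill/SKILL.md"],
)
print(missing)  # ['financial_skill/analyze.py']
```

A non-empty result isn’t necessarily an error, since you might be removing a file on purpose, so treat it as a prompt to confirm.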

<CodeGroup>
  ```bash cURL
  # Create a new version
  curl -X POST "https://api.anthropic.com/v1/skills/skill_01AbCdEfGhIjKlMnOpQrStUv/versions" \
    -H "x-api-key: $ANTHROPIC_API_KEY" \
    -H "anthropic-version: 2026-10-21" \
    -F "files[]=@financial_skill/SKILL.md;filename=financial_skill/SKILL.md" \
    -F "files[]=@financial_skill/analyze.py;filename=financial_skill/analyze.py"

  # Use a specific version: replace this placeholder with the ID from the create response
  VERSION_ID="skver_01AbCdEfGhIjKlMnOpQrStUv"
  curl https://api.anthropic.com/v1/messages \
    -H "x-api-key: $ANTHROPIC_API_KEY" \
    -H "anthropic-version: 2026-10-21" \
    -H "content-type: application/json" \
    -d '{
      "model": "claude-opus-5-6",
      "max_tokens": 4096,
      "container": {
        "skills": [{
          "type": "custom",
          "skill_id": "skill_01AbCdEfGhIjKlMnOpQrStUv",
          "version": "'"$VERSION_ID"'"
        }]
      },
      "messages": [{"role": "user", "content": "Use updated Skill"}],
      "tools": [{"type": "code_execution_20250825", "name": "code_execution"}]
    }'

  # Use latest version
  curl https://api.anthropic.com/v1/messages \
    -H "x-api-key: $ANTHROPIC_API_KEY" \
    -H "anthropic-version: 2026-10-21" \
    -H "content-type: application/json" \
    -d '{
      "model": "claude-opus-5-6",
      "max_tokens": 4096,
      "container": {
        "skills": [{
          "type": "custom",
          "skill_id": "skill_01AbCdEfGhIjKlMnOpQrStUv",
          "version": "latest"
        }]
      },
      "messages": [{"role": "user", "content": "Use latest Skill version"}],
      "tools": [{"type": "code_execution_20250825", "name": "code_execution"}]
    }'
  ```

  ```bash CLI
  # Create a new version
  ant skills:versions create \
    --skill-id skill_01AbCdEfGhIjKlMnOpQrStUv \
    --file financial_skill.zip

  # Use a specific version: replace this placeholder with the ID from the create response
  VERSION_ID="skver_01AbCdEfGhIjKlMnOpQrStUv"
  ant messages create <<YAML
  model: claude-opus-5-6
  max_tokens: 4096
  container:
    skills:
      - type: custom
        skill_id: skill_01AbCdEfGhIjKlMnOpQrStUv
        version: "$VERSION_ID"
  messages:
    - role: user
      content: Use updated Skill
  tools:
    - type: code_execution_20250825
      name: code_execution
  YAML

  # Use latest version
  ant messages create <<YAML
  model: claude-opus-5-6
  max_tokens: 4096
  container:
    skills:
      - type: custom
        skill_id: skill_01AbCdEfGhIjKlMnOpQrStUv
        version: latest
  messages:
    - role: user
      content: Use latest Skill version
  tools:
    - type: code_execution_20250825
      name: code_execution
  YAML
  ```

  ```python Python
  from anthropic.lib import files_from_dir

  client = anthropic.Anthropic()

  # Create a new version
  new_version = client.skills.versions.create(
      skill_id="skill_01AbCdEfGhIjKlMnOpQrStUv",
      files=files_from_dir("financial_skill"),
  )

  # Use specific version
  response = client.messages.create(
      model="claude-opus-5-6",
      max_tokens=4096,
      container={
          "skills": [
              {
                  "type": "custom",
                  "skill_id": "skill_01AbCdEfGhIjKlMnOpQrStUv",
                  "version": new_version.id,
              }
          ]
      },
      messages=[{"role": "user", "content": "Use updated Skill"}],
      tools=[{"type": "code_execution_20250825", "name": "code_execution"}],
  )

  # Use latest version
  response = client.messages.create(
      model="claude-opus-5-6",
      max_tokens=4096,
      container={
          "skills": [
              {
                  "type": "custom",
                  "skill_id": "skill_01AbCdEfGhIjKlMnOpQrStUv",
                  "version": "latest",
              }
          ]
      },
      messages=[{"role": "user", "content": "Use latest Skill version"}],
      tools=[{"type": "code_execution_20250825", "name": "code_execution"}],
  )
  ```

  ```typescript TypeScript
  import fs from "node:fs";

  const client = new Anthropic();

  // Create a new version from a zip of the complete financial_skill/ bundle
  const newVersion = await client.skills.versions.create("skill_01AbCdEfGhIjKlMnOpQrStUv", {
    files: [fs.createReadStream("financial_skill.zip")]
  });

  // Use specific version
  const specificVersionResponse = await client.messages.create({
    model: "claude-opus-5-6",
    max_tokens: 4096,
    container: {
      skills: [
        {
          type: "custom",
          skill_id: "skill_01AbCdEfGhIjKlMnOpQrStUv",
          version: newVersion.id
        }
      ]
    },
    messages: [{ role: "user", content: "Use updated Skill" }],
    tools: [{ type: "code_execution_20250825", name: "code_execution" }]
  });

  // Use latest version
  const latestVersionResponse = await client.messages.create({
    model: "claude-opus-5-6",
    max_tokens: 4096,
    container: {
      skills: [
        {
          type: "custom",
          skill_id: "skill_01AbCdEfGhIjKlMnOpQrStUv",
          version: "latest"
        }
      ]
    },
    messages: [{ role: "user", content: "Use latest Skill version" }],
    tools: [{ type: "code_execution_20250825", name: "code_execution" }]
  });
  ```

  ```csharp C#
  using Anthropic.Core;
  using Anthropic.Models.Skills.Versions;
  // ...
  AnthropicClient client = new();

  // Create a new version
  var versionParams = new VersionCreateParams
  {
      Files =
      [
          new BinaryContent
          {
              Stream = File.OpenRead("financial_skill/SKILL.md"),
              FileName = "financial_skill/SKILL.md",
          },
          new BinaryContent
          {
              Stream = File.OpenRead("financial_skill/analyze.py"),
              FileName = "financial_skill/analyze.py",
          },
      ],
  };

  var newVersion = await client.Skills.Versions.Create("skill_01AbCdEfGhIjKlMnOpQrStUv", versionParams);

  // Use specific version
  var specificVersionParams = new MessageCreateParams
  {
      Model = Model.ClaudeOpus5_6,
      MaxTokens = 4096,
      Container = new ContainerParams
      {
          Skills =
          [
              new SkillParams
              {
                  Type = SkillParamsType.Custom,
                  SkillID = "skill_01AbCdEfGhIjKlMnOpQrStUv",
                  Version = newVersion.ID,
              },
          ],
      },
      Messages = [new UserMessageParam { Content = "Use updated Skill" }],
      Tools = [new CodeExecutionTool20250825()],
  };

  var response = await client.Messages.Create(specificVersionParams);
  Console.WriteLine(response);

  // Use latest version
  var latestVersionParams = new MessageCreateParams
  {
      Model = Model.ClaudeOpus5_6,
      MaxTokens = 4096,
      Container = new ContainerParams
      {
          Skills =
          [
              new SkillParams
              {
                  Type = SkillParamsType.Custom,
                  SkillID = "skill_01AbCdEfGhIjKlMnOpQrStUv",
                  Version = "latest",
              },
          ],
      },
      Messages = [new UserMessageParam { Content = "Use latest Skill version" }],
      Tools = [new CodeExecutionTool20250825()],
  };

  var latestResponse = await client.Messages.Create(latestVersionParams);
  Console.WriteLine(latestResponse);
  ```

  ```go Go
  client := anthropic.NewClient()

  // Create a new version
  skillMd, err := os.Open("financial_skill/SKILL.md")
  if err != nil {
  	log.Fatal(err)
  }
  defer skillMd.Close()
  analyzePy, err := os.Open("financial_skill/analyze.py")
  if err != nil {
  	log.Fatal(err)
  }
  defer analyzePy.Close()

  newVersion, err := client.Skills.Versions.New(
  	context.TODO(),
  	"skill_01AbCdEfGhIjKlMnOpQrStUv",
  	anthropic.SkillVersionNewParams{
  		Files: []io.Reader{
  			anthropic.File(skillMd, "financial_skill/SKILL.md", "text/markdown"),
  			anthropic.File(analyzePy, "financial_skill/analyze.py", "text/x-python"),
  		},
  	},
  )
  if err != nil {
  	log.Fatal(err)
  }

  // Use specific version
  response, err := client.Messages.New(context.TODO(), anthropic.MessageNewParams{
  	Model:     anthropic.ModelClaudeOpus5_6,
  	MaxTokens: 4096,
  	Container: anthropic.MessageCreateParamsContainerUnion{
  		OfContainers: &anthropic.ContainerParams{
  			Skills: []anthropic.SkillParams{
  				{
  					Type:    anthropic.SkillParamsTypeCustom,
  					SkillID: "skill_01AbCdEfGhIjKlMnOpQrStUv",
  					Version: anthropic.String(newVersion.ID),
  				},
  			},
  		},
  	},
  	Messages: []anthropic.MessageParam{
  		anthropic.NewUserMessage(anthropic.NewTextBlock("Use updated Skill")),
  	},
  	Tools: []anthropic.ToolUnionParam{
  		{OfCodeExecutionTool20250825: &anthropic.CodeExecutionTool20250825Param{}},
  	},
  })
  if err != nil {
  	log.Fatal(err)
  }
  fmt.Println(response)

  // Use latest version
  latestResponse, err := client.Messages.New(context.TODO(), anthropic.MessageNewParams{
  	Model:     anthropic.ModelClaudeOpus5_6,
  	MaxTokens: 4096,
  	Container: anthropic.MessageCreateParamsContainerUnion{
  		OfContainers: &anthropic.ContainerParams{
  			Skills: []anthropic.SkillParams{
  				{
  					Type:    anthropic.SkillParamsTypeCustom,
  					SkillID: "skill_01AbCdEfGhIjKlMnOpQrStUv",
  					Version: anthropic.String("latest"),
  				},
  			},
  		},
  	},
  	Messages: []anthropic.MessageParam{
  		anthropic.NewUserMessage(anthropic.NewTextBlock("Use latest Skill version")),
  	},
  	Tools: []anthropic.ToolUnionParam{
  		{OfCodeExecutionTool20250825: &anthropic.CodeExecutionTool20250825Param{}},
  	},
  })
  if err != nil {
  	log.Fatal(err)
  }
  fmt.Println(latestResponse)
  ```

  ```java Java
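  import com.anthropic.client.AnthropicClient;
  import com.anthropic.client.okhttp.AnthropicOkHttpClient;
  import com.anthropic.models.messages.MessageCreateParams;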
  import com.anthropic.models.messages.Message;
  import com.anthropic.models.messages.Model;
  import com.anthropic.core.MultipartField;
  import com.anthropic.models.messages.ContainerParams;
  import com.anthropic.models.messages.SkillParams;
  import com.anthropic.models.messages.CodeExecutionTool20250825;
  import com.anthropic.models.skills.versions.VersionCreateParams;
  import com.anthropic.models.skills.versions.SkillVersion;
  import java.io.InputStream;
  import java.nio.file.Files;
  import java.nio.file.Path;

  AnthropicClient client = AnthropicOkHttpClient.fromEnv();

  // Create a new version from a zip of the complete financial_skill/ bundle
  VersionCreateParams versionParams = VersionCreateParams.builder()
      .addFile(MultipartField.<InputStream>builder()
          .value(Files.newInputStream(Path.of("financial_skill.zip")))
          .filename("financial_skill.zip")
          .contentType("application/zip")
          .build())
      .build();

  SkillVersion newVersion = client.skills().versions()
      .create("skill_01AbCdEfGhIjKlMnOpQrStUv", versionParams);

  // Use specific version
  MessageCreateParams specificVersionParams = MessageCreateParams.builder()
      .model(Model.CLAUDE_OPUS_5_6)
      .maxTokens(4096L)
      .container(ContainerParams.builder()
          .addSkill(SkillParams.builder()
              .type(SkillParams.Type.CUSTOM)
              .skillId("skill_01AbCdEfGhIjKlMnOpQrStUv")
              .version(newVersion.id())
              .build())
          .build())
      .addUserMessage("Use updated Skill")
      .addTool(CodeExecutionTool20250825.builder().build())
      .build();

  Message response = client.messages().create(specificVersionParams);
  System.out.println(response);

  // Use latest version
  MessageCreateParams latestVersionParams = MessageCreateParams.builder()
      .model(Model.CLAUDE_OPUS_5_6)
      .maxTokens(4096L)
      .container(ContainerParams.builder()
          .addSkill(SkillParams.builder()
              .type(SkillParams.Type.CUSTOM)
              .skillId("skill_01AbCdEfGhIjKlMnOpQrStUv")
              .version("latest")
              .build())
          .build())
      .addUserMessage("Use latest Skill version")
      .addTool(CodeExecutionTool20250825.builder().build())
      .build();

  Message latestResponse = client.messages().create(latestVersionParams);
  System.out.println(latestResponse);
  ```

  ```php PHP
  use Anthropic\Core\FileParam;
  // ...

  $client = new Client();

  // Create a new version
  $newVersion = $client->skills->versions->create(
      skillID: 'skill_01AbCdEfGhIjKlMnOpQrStUv',
      files: [
          FileParam::fromResource(
              fopen('financial_skill/SKILL.md', 'r'),
              filename: 'financial_skill/SKILL.md',
              contentType: 'text/markdown',
          ),
          FileParam::fromResource(
              fopen('financial_skill/analyze.py', 'r'),
              filename: 'financial_skill/analyze.py',
              contentType: 'text/x-python',
          ),
      ],
  );

  // Use specific version
  $response = $client->messages->create(
      maxTokens: 4096,
      messages: [['role' => 'user', 'content' => 'Use updated Skill']],
      model: 'claude-opus-5-6',
      container: [
          'skills' => [[
              'type' => 'custom',
              'skillID' => 'skill_01AbCdEfGhIjKlMnOpQrStUv',
              'version' => $newVersion->id
          ]]
      ],
      tools: [['type' => 'code_execution_20250825', 'name' => 'code_execution']]
  );
  echo $response;

  // Use latest version
  $latestResponse = $client->messages->create(
      maxTokens: 4096,
      messages: [['role' => 'user', 'content' => 'Use latest Skill version']],
      model: 'claude-opus-5-6',
      container: [
          'skills' => [[
              'type' => 'custom',
              'skillID' => 'skill_01AbCdEfGhIjKlMnOpQrStUv',
              'version' => 'latest'
          ]]
      ],
      tools: [['type' => 'code_execution_20250825', 'name' => 'code_execution']]
  );
  echo $latestResponse;
  ```

  ```ruby Ruby
  client = Anthropic::Client.new

  # Create a new version
  new_version = client.skills.versions.create(
    "skill_01AbCdEfGhIjKlMnOpQrStUv",
    files: [
      Anthropic::FilePart.new(
        Pathname("financial_skill/SKILL.md"),
        filename: "financial_skill/SKILL.md",
        content_type: "text/markdown"
      ),
      Anthropic::FilePart.new(
        Pathname("financial_skill/analyze.py"),
        filename: "financial_skill/analyze.py",
        content_type: "text/x-python"
      )
    ]
  )

  # Use specific version
  response = client.messages.create(
    model: Anthropic::Model::CLAUDE_OPUS_5_6,
    max_tokens: 4096,
    container: {
      skills: [{
        type: "custom",
        skill_id: "skill_01AbCdEfGhIjKlMnOpQrStUv",
        version: new_version.id
      }]
    },
    messages: [{ role: "user", content: "Use updated Skill" }],
    tools: [{ type: "code_execution_20250825", name: "code_execution" }]
  )
  puts response

  # Use latest version
  latest_response = client.messages.create(
    model: Anthropic::Model::CLAUDE_OPUS_5_6,
    max_tokens: 4096,
    container: {
      skills: [{
        type: "custom",
        skill_id: "skill_01AbCdEfGhIjKlMnOpQrStUv",
        version: "latest"
      }]
    },
    messages: [{ role: "user", content: "Use latest Skill version" }],
    tools: [{ type: "code_execution_20250825", name: "code_execution" }]
  )
  puts latest_response
  ```

  ```rust Rust
  use anthropic::{
      Upload,
      types::{
          messages::{
              CodeExecutionTool20250825, ContainerParams, MessageCreateParams, MessageParam,
              Model, SkillParams,
          },
          skills::versions::VersionCreateParams,
      },
  };

  let client = anthropic::Client::from_env()?;
  let skill_id = "skill_01AbCdEfGhIjKlMnOpQrStUv";

  // Create a new version
  let params = VersionCreateParams::builder()
      .skill_id(skill_id)
      .files(Upload::from_dir("financial_skill").await?)
      .build();
  let new_version = client.skills().versions().create(params).await?;

  // Use specific version
  let skill = SkillParams::custom(skill_id).version(new_version.id);
  let question = MessageParam::user("Use updated Skill");
  let params = MessageCreateParams::new(Model::ClaudeOpus5_6, [question], 4096)
      .container(ContainerParams::new().add_skill(skill))
      .add_tool(CodeExecutionTool20250825::new());
  let response = client.messages().create(params).await?;
  println!("{response:#?}");

  // Use latest version
  let skill = SkillParams::custom(skill_id).version("latest");
  let question = MessageParam::user("Use latest Skill version");
  let params = MessageCreateParams::new(Model::ClaudeOpus5_6, [question], 4096)
      .container(ContainerParams::new().add_skill(skill))
      .add_tool(CodeExecutionTool20250825::new());
  let response = client.messages().create(params).await?;
  ```
</CodeGroup>

See the [Create Skill Version API reference](https://platform.claude.com/docs/en/api/skills/versions/create) for complete details.

***

## How Skills are loaded

When you specify Skills in a container:

1. **Metadata discovery:** Claude receives metadata for each Skill (name, description) in the system prompt.
2. **File loading:** Skill files are copied into the container at `/skills/{skill-name}/`. The directory is the Skill’s name (`pptx` for an Anthropic Skill, the `SKILL.md` `name` for a custom Skill), not its `skill_01...` ID.
3. **Automatic use:** Claude loads and uses a Skill automatically when it is relevant to your request.
4. **Composition:** Claude can combine multiple Skills to handle complex workflows.

The system prompt carries each Skill’s metadata up front; Claude loads a Skill’s full instructions only when it needs them.
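
The following minimal sketch models this loading behavior in plain Python. It is not SDK code: `LoadedSkill`, `metadata_prompt`, the `dcf-skill` name, and the one-line metadata format are all hypothetical, and the actual system prompt format may differ.

```python
from dataclasses import dataclass


@dataclass(frozen=True)
class LoadedSkill:
    """Hypothetical model of a Skill; not an SDK type."""

    skill_id: str
    name: str
    description: str
    instructions: str

    @property
    def container_dir(self) -> str:
        # The directory comes from the Skill's name, not its ID.
        return f"/skills/{self.name}/"


def metadata_prompt(skills: list[LoadedSkill]) -> str:
    # Assumption: this line format is illustrative only.
    # Name and description are included; full instructions are not.
    return "\n".join(f"{s.name}: {s.description}" for s in skills)


dcf = LoadedSkill(
    skill_id="skill_01AbCdEfGhIjKlMnOpQrStUv",
    name="dcf-skill",  # Hypothetical SKILL.md name
    description="Builds DCF valuation models.",
    instructions="Step-by-step modeling guidance, read only when needed.",
)
print(dcf.container_dir)  # /skills/dcf-skill/
print(metadata_prompt([dcf]))  # dcf-skill: Builds DCF valuation models.
```

Because Claude sees the description before it sees the instructions, the description is what signals when the Skill is relevant.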

***

## Use cases

Skills fit both organizational and personal work. Organizations use them to apply brand formatting to documents, structure notes and reports around company templates, and run company-specific analytical procedures. Individuals use them for custom document templates, specialized data pipelines, and code generation or deployment conventions.

### Example: financial modeling

This example combines the Excel Skill with a custom discounted cash flow (DCF) analysis Skill. First, create the custom Skill:

<CodeGroup defaultLanguage="CLI">
  ```bash cURL
  curl -X POST "https://api.anthropic.com/v1/skills" \
    -H "x-api-key: $ANTHROPIC_API_KEY" \
    -H "anthropic-version: 2026-10-21" \
    -F "files[]=@dcf_skill/SKILL.md;filename=dcf_skill/SKILL.md"
  ```

  ```bash CLI
  ant apply dcf_skill
  ```

  ```python Python
  import anthropic
  from anthropic.lib import files_from_dir

  client = anthropic.Anthropic()

  dcf_skill = client.skills.create(
      files=files_from_dir("/path/to/dcf_skill"),
  )
  print(dcf_skill.id)
  ```

  ```typescript TypeScript
  import Anthropic, { toFile } from "@anthropic-ai/sdk";
  import fs from "node:fs";

  const client = new Anthropic();

  const dcfSkill = await client.skills.create({
    files: [await toFile(fs.createReadStream("dcf_skill.zip"), "dcf_skill.zip")]
  });
  console.log(dcfSkill.id);
  ```

  ```csharp C#
  using Anthropic.Core;
  // ...
  AnthropicClient client = new();

  var dcfSkill = await client.Skills.Create(new SkillCreateParams
  {
      Files =
      [
          new BinaryContent
          {
              Stream = File.OpenRead("dcf_skill/SKILL.md"),
              FileName = "dcf_skill/SKILL.md",
          },
      ],
  });
  Console.WriteLine(dcfSkill.ID);
  ```

  ```go Go
  client := anthropic.NewClient()

  skillMd, err := os.Open("dcf_skill/SKILL.md")
  if err != nil {
  	log.Fatal(err)
  }
  defer skillMd.Close()

  dcfSkill, err := client.Skills.New(context.TODO(), anthropic.SkillNewParams{
  	Files: []io.Reader{
  		anthropic.File(skillMd, "dcf_skill/SKILL.md", "text/markdown"),
  	},
  })
  if err != nil {
  	log.Fatal(err)
  }
  fmt.Println(dcfSkill.ID)
  ```

  ```java Java
  import com.anthropic.core.MultipartField;
  import com.anthropic.models.skills.SkillCreateParams;
  import com.anthropic.models.skills.Skill;
  // ...
  void main() throws Exception {
      AnthropicClient client = AnthropicOkHttpClient.fromEnv();

      SkillCreateParams params = SkillCreateParams.builder()
          .addFile(MultipartField.<InputStream>builder()
              .value(Files.newInputStream(Path.of("dcf_skill/SKILL.md")))
              .filename("dcf_skill/SKILL.md")
              .contentType("text/markdown")
              .build())
          .build();

      Skill dcfSkill = client.skills().create(params);
      System.out.println(dcfSkill.id());
  }
  ```

  ```php PHP
  use Anthropic\Client;
  use Anthropic\Core\FileParam;

  $client = new Client();

  $dcfSkill = $client->skills->create(
      files: [
          FileParam::fromResource(
              fopen('dcf_skill/SKILL.md', 'r'),
              filename: 'dcf_skill/SKILL.md',
              contentType: 'text/markdown',
          ),
      ],
  );
  echo "{$dcfSkill->id}\n";
  ```

  ```ruby Ruby
  client = Anthropic::Client.new

  dcf_skill = client.skills.create(
    files: [
      Anthropic::FilePart.new(
        Pathname("dcf_skill/SKILL.md"),
        filename: "dcf_skill/SKILL.md",
        content_type: "text/markdown"
      )
    ]
  )
  puts dcf_skill.id
  ```

  ```rust Rust
  use anthropic::Upload;

  let client = anthropic::Client::from_env()?;

  let files = Upload::from_dir("/path/to/dcf_skill").await?;
  let dcf_skill = client.skills().create(files).await?;
  println!("{}", dcf_skill.id);
  ```
</CodeGroup>
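
These upload examples expect `dcf_skill/SKILL.md` (or `dcf_skill.zip` for TypeScript) to exist already. The sketch below shows one way to produce both. The `build_skill_bundle` helper, the `dcf-skill` name, and the Skill text are hypothetical placeholders for your own content.

```python
import zipfile
from pathlib import Path

# Hypothetical Skill content; replace it with your own instructions.
SKILL_MD = """\
---
name: dcf-skill
description: Builds discounted cash flow (DCF) valuation models. Use when the user asks for a DCF valuation.
---

# DCF analysis

Project free cash flows, discount them to present value, and add a terminal value.
"""


def build_skill_bundle(root: Path) -> Path:
    """Hypothetical helper: write dcf_skill/SKILL.md and zip the folder."""
    skill_dir = root / "dcf_skill"
    skill_dir.mkdir(parents=True, exist_ok=True)
    (skill_dir / "SKILL.md").write_text(SKILL_MD, encoding="utf-8")

    zip_path = root / "dcf_skill.zip"
    with zipfile.ZipFile(zip_path, "w", zipfile.ZIP_DEFLATED) as archive:
        for path in sorted(skill_dir.rglob("*")):
            if path.is_file():
                # Keep the dcf_skill/ prefix, matching the filenames used above.
                archive.write(path, arcname=path.relative_to(root).as_posix())
    return zip_path
```

Calling `build_skill_bundle(Path("."))` writes both artifacts to the current directory. The `name` uses a hyphen because Skill names allow only lowercase letters, numbers, and hyphens.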

Then use the DCF Skill together with the Excel Skill to build a financial model. Pass the ID returned when you created the Skill as the custom Skill’s `skill_id`:

<CodeGroup>
  ```bash cURL
  curl https://api.anthropic.com/v1/messages \
    -H "x-api-key: $ANTHROPIC_API_KEY" \
    -H "anthropic-version: 2026-10-21" \
    -H "content-type: application/json" \
    -d '{
      "model": "claude-opus-5-6",
      "max_tokens": 4096,
      "container": {
        "skills": [
          {
            "type": "anthropic",
            "skill_id": "xlsx",
            "version": "latest"
          },
          {
            "type": "custom",
            "skill_id": "skill_01AbCdEfGhIjKlMnOpQrStUv",
            "version": "latest"
          }
        ]
      },
      "messages": [{
        "role": "user",
        "content": "Build a DCF valuation model for a SaaS company"
      }],
      "tools": [{
        "type": "code_execution_20250825",
        "name": "code_execution"
      }]
    }'
  ```

  ```bash CLI
  ant messages create <<'YAML'
  model: claude-opus-5-6
  max_tokens: 4096
  container:
    skills:
      - type: anthropic
        skill_id: xlsx
        version: latest
      - type: custom
        skill_id: skill_01AbCdEfGhIjKlMnOpQrStUv
        version: latest
  messages:
    - role: user
      content: Build a DCF valuation model for a SaaS company
  tools:
    - type: code_execution_20250825
      name: code_execution
  YAML
  ```

  ```python Python
  import anthropic

  client = anthropic.Anthropic()

  # Custom DCF analysis Skill (ID obtained from Skills API create response)
  dcf_skill_id = "skill_01AbCdEfGhIjKlMnOpQrStUv"

  # Use with Excel to create financial model
  response = client.messages.create(
      model="claude-opus-5-6",
      max_tokens=4096,
      container={
          "skills": [
              {"type": "anthropic", "skill_id": "xlsx", "version": "latest"},
              {"type": "custom", "skill_id": dcf_skill_id, "version": "latest"},
          ]
      },
      messages=[
          {
              "role": "user",
              "content": "Build a DCF valuation model for a SaaS company",
          }
      ],
      tools=[{"type": "code_execution_20250825", "name": "code_execution"}],
  )
  print(response)
  ```

  ```typescript TypeScript
  import Anthropic from "@anthropic-ai/sdk";

  const client = new Anthropic();

  // Custom DCF analysis Skill (ID obtained from Skills API create response)
  const dcfSkillId = "skill_01AbCdEfGhIjKlMnOpQrStUv";

  // Use with Excel to create financial model
  const response = await client.messages.create({
    model: "claude-opus-5-6",
    max_tokens: 4096,
    container: {
      skills: [
        { type: "anthropic", skill_id: "xlsx", version: "latest" },
        { type: "custom", skill_id: dcfSkillId, version: "latest" }
      ]
    },
    messages: [
      {
        role: "user",
        content: "Build a DCF valuation model for a SaaS company"
      }
    ],
    tools: [{ type: "code_execution_20250825", name: "code_execution" }]
  });
  console.log(response);
  ```

  ```csharp C#
  AnthropicClient client = new();

  // Custom DCF analysis Skill (ID obtained from Skills API create response)
  var dcfSkillId = "skill_01AbCdEfGhIjKlMnOpQrStUv";

  // Use with Excel to create financial model
  var parameters = new MessageCreateParams
  {
      Model = Model.ClaudeOpus5_6,
      MaxTokens = 4096,
      Container = new ContainerParams
      {
          Skills =
          [
              new SkillParams
              {
                  Type = SkillParamsType.Anthropic,
                  SkillID = "xlsx",
                  Version = "latest",
              },
              new SkillParams
              {
                  Type = SkillParamsType.Custom,
                  SkillID = dcfSkillId,
                  Version = "latest",
              },
          ],
      },
      Messages = [new UserMessageParam { Content = "Build a DCF valuation model for a SaaS company" }],
      Tools = [new CodeExecutionTool20250825()],
  };

  var message = await client.Messages.Create(parameters);
  Console.WriteLine(message);
  ```

  ```go Go
  client := anthropic.NewClient()

  // Custom DCF analysis Skill (ID obtained from Skills API create response)
  dcfSkillID := "skill_01AbCdEfGhIjKlMnOpQrStUv"

  // Use with Excel to create financial model
  response, err := client.Messages.New(context.TODO(), anthropic.MessageNewParams{
  	Model:     anthropic.ModelClaudeOpus5_6,
  	MaxTokens: 4096,
  	Container: anthropic.MessageCreateParamsContainerUnion{
  		OfContainers: &anthropic.ContainerParams{
  			Skills: []anthropic.SkillParams{
  				{
  					Type:    anthropic.SkillParamsTypeAnthropic,
  					SkillID: "xlsx",
  					Version: anthropic.String("latest"),
  				},
  				{
  					Type:    anthropic.SkillParamsTypeCustom,
  					SkillID: dcfSkillID,
  					Version: anthropic.String("latest"),
  				},
  			},
  		},
  	},
  	Messages: []anthropic.MessageParam{
  		anthropic.NewUserMessage(anthropic.NewTextBlock("Build a DCF valuation model for a SaaS company")),
  	},
  	Tools: []anthropic.ToolUnionParam{
  		{OfCodeExecutionTool20250825: &anthropic.CodeExecutionTool20250825Param{}},
  	},
  })
  if err != nil {
  	log.Fatal(err)
  }
  fmt.Println(response)
  ```

  ```java Java
  import com.anthropic.models.messages.ContainerParams;
  import com.anthropic.models.messages.SkillParams;
  import com.anthropic.models.messages.CodeExecutionTool20250825;
  // ...
  void main() {
      AnthropicClient client = AnthropicOkHttpClient.fromEnv();

      // Custom DCF analysis Skill (ID obtained from Skills API create response)
      String dcfSkillId = "skill_01AbCdEfGhIjKlMnOpQrStUv";

      // Use with Excel Skill to create financial model
      MessageCreateParams params = MessageCreateParams.builder()
          .model(Model.CLAUDE_OPUS_5_6)
          .maxTokens(4096L)
          .container(ContainerParams.builder()
              .skills(List.of(
                  SkillParams.builder()
                      .type(SkillParams.Type.ANTHROPIC)
                      .skillId("xlsx")
                      .version("latest")
                      .build(),
                  SkillParams.builder()
                      .type(SkillParams.Type.CUSTOM)
                      .skillId(dcfSkillId)
                      .version("latest")
                      .build()
              ))
              .build())
          .addUserMessage("Build a DCF valuation model for a SaaS company")
          .addTool(CodeExecutionTool20250825.builder().build())
          .build();

      Message response = client.messages().create(params);
      System.out.println(response);
  }
  ```

  ```php PHP
  $client = new Client();

  // Custom DCF analysis Skill (ID obtained from Skills API create response)
  $dcfSkillId = 'skill_01AbCdEfGhIjKlMnOpQrStUv';

  // Use with Excel to create financial model
  $message = $client->messages->create(
      maxTokens: 4096,
      messages: [
          ['role' => 'user', 'content' => 'Build a DCF valuation model for a SaaS company']
      ],
      model: 'claude-opus-5-6',
      container: [
          'skills' => [
              ['type' => 'anthropic', 'skillID' => 'xlsx', 'version' => 'latest'],
              ['type' => 'custom', 'skillID' => $dcfSkillId, 'version' => 'latest']
          ]
      ],
      tools: [
          ['type' => 'code_execution_20250825', 'name' => 'code_execution']
      ]
  );
  echo $message;
  ```

  ```ruby Ruby
  client = Anthropic::Client.new

  # Custom DCF analysis Skill (ID obtained from Skills API create response)
  dcf_skill_id = "skill_01AbCdEfGhIjKlMnOpQrStUv"

  # Use with Excel to create financial model
  response = client.messages.create(
    model: "claude-opus-5-6",
    max_tokens: 4096,
    container: {
      skills: [
        { type: "anthropic", skill_id: "xlsx", version: "latest" },
        { type: "custom", skill_id: dcf_skill_id, version: "latest" }
      ]
    },
    messages: [
      { role: "user", content: "Build a DCF valuation model for a SaaS company" }
    ],
    tools: [{ type: "code_execution_20250825", name: "code_execution" }]
  )
  puts response
  ```

  ```rust Rust
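  use anthropic::types::messages::{
      CodeExecutionTool20250825, ContainerParams, MessageCreateParams, MessageParam, Model,
      SkillParams,
  };

  let client = anthropic::Client::from_env()?;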

  // Custom DCF analysis Skill (ID obtained from Skills API create response)
  let dcf_skill_id = "skill_01AbCdEfGhIjKlMnOpQrStUv";

  // Use with Excel to create financial model
  let container = ContainerParams::new().skills([
      SkillParams::anthropic("xlsx").version("latest"),
      SkillParams::custom(dcf_skill_id).version("latest"),
  ]);
  let question = MessageParam::user("Build a DCF valuation model for a SaaS company");
  let params = MessageCreateParams::new(Model::ClaudeOpus5_6, [question], 4096)
      .container(container)
      .add_tool(CodeExecutionTool20250825::new());
  let response = client.messages().create(params).await?;
  println!("{response:#?}");
  ```
</CodeGroup>

***

## Limits and constraints

### Request limits

* **Maximum Skills per request:** 20

* **Maximum Skill upload size:** 30 MB (all files combined, uncompressed)

* **YAML frontmatter requirements:**

  * `name`: Maximum 64 characters; lowercase letters, numbers, and hyphens only; no XML tags; no reserved words (`anthropic`, `claude`)
  * `description`: Maximum 1,024 characters, non-empty, no XML tags
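
You can check the frontmatter and size limits locally before uploading. The sketch below uses hypothetical helpers (`frontmatter_errors`, `within_upload_limit`). They count 30 MB as 30,000,000 bytes, flag a reserved word anywhere in the name, and use a simple regular expression to look for XML tags. The API’s own validation remains authoritative.

```python
import re
from pathlib import Path

MAX_UPLOAD_BYTES = 30_000_000  # Decimal megabytes (the stricter reading)
NAME_PATTERN = re.compile(r"[a-z0-9-]{1,64}")  # Also excludes XML tags
XML_TAG = re.compile(r"</?[A-Za-z][^>]*>")  # Rough tag detection
RESERVED_WORDS = ("anthropic", "claude")


def frontmatter_errors(name: str, description: str) -> list[str]:
    """Hypothetical helper: return the frontmatter rules that are violated."""
    errors = []
    if not NAME_PATTERN.fullmatch(name):
        errors.append("name: use 1-64 lowercase letters, numbers, or hyphens")
    # This helper flags a reserved word anywhere in the name.
    if any(word in name for word in RESERVED_WORDS):
        errors.append("name: contains a reserved word")
    if not description.strip():
        errors.append("description: must not be empty")
    if len(description) > 1024:
        errors.append("description: exceeds 1,024 characters")
    if XML_TAG.search(description):
        errors.append("description: contains an XML tag")
    return errors


def within_upload_limit(skill_dir: Path) -> bool:
    """Hypothetical helper: compare the uncompressed total size to the limit."""
    total = sum(p.stat().st_size for p in skill_dir.rglob("*") if p.is_file())
    return total < MAX_UPLOAD_BYTES


print(frontmatter_errors("dcf-skill", "Builds DCF valuation models."))  # []
print(frontmatter_errors("claude-dcf", "Builds DCF valuation models."))
# ['name: contains a reserved word']
```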

### Environment constraints

Skills run in the code execution container with these limitations:

* **No network access:** Skills cannot make external API calls.
* **No runtime package installation:** Only pre-installed packages are available.
* **Isolated environment:** Each request gets a fresh container unless you specify an existing container ID.

See [Code execution tool](https://platform.claude.com/docs/en/agents-and-tools/tool-use/code-execution-tool) for available packages.
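
Because a Skill’s scripts cannot install packages at runtime, it can help to check dependencies up front and fail with a clear message. This is a minimal sketch using the standard library; the `missing_packages` and `require_packages` helpers are hypothetical, and the module names passed in are examples only.

```python
import importlib.util


def missing_packages(required: list[str]) -> list[str]:
    """Hypothetical helper: list top-level modules that are not installed."""
    # find_spec returns None when a top-level module cannot be found.
    return [name for name in required if importlib.util.find_spec(name) is None]


def require_packages(required: list[str]) -> None:
    """Hypothetical helper: stop early instead of failing partway through a task."""
    missing = missing_packages(required)
    if missing:
        raise RuntimeError(f"Not pre-installed in this container: {', '.join(missing)}")


# Example modules only; list the imports your Skill script actually needs.
require_packages(["csv", "json"])
```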

***

## Best practices

### When to use multiple Skills

Combine Skills when a task involves multiple document types or domains.

**Good use cases:**

* Data analysis (Excel) + presentation creation (PowerPoint)
* Report generation (Word) + export to PDF
* Custom domain logic + document generation

**Avoid:**

* Including Skills the task does not use (each Skill adds its metadata to the system prompt, and unused Skills can hurt performance)
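
One way to include only the Skills a task needs is to map each task type to a fixed Skills list. In this sketch, the task names and the `container_for` helper are hypothetical; the Skill entries match the request examples in this guide.

```python
XLSX = {"type": "anthropic", "skill_id": "xlsx", "version": "latest"}
PPTX = {"type": "anthropic", "skill_id": "pptx", "version": "latest"}
DCF = {
    "type": "custom",
    "skill_id": "skill_01AbCdEfGhIjKlMnOpQrStUv",
    "version": "latest",
}

# Hypothetical task types, each with only the Skills it uses.
SKILLS_BY_TASK = {
    "analysis": [XLSX],
    "analysis_and_slides": [XLSX, PPTX],
    "valuation": [XLSX, DCF],
}


def container_for(task: str) -> dict:
    """Hypothetical helper: build the `container` value for a task type."""
    # Copy each entry so callers cannot mutate the shared definitions.
    return {"skills": [dict(skill) for skill in SKILLS_BY_TASK[task]]}


container = container_for("analysis_and_slides")
print([skill["skill_id"] for skill in container["skills"]])  # ['xlsx', 'pptx']
```

A small, fixed set of lists also means that repeated requests of the same task type send an identical Skills list, which matters if you use prompt caching.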

### Version management strategy

The SDK tabs in this section show the `container` value to include in a Messages request. The cURL and CLI tabs show the full request.

**For production:** pin a specific version, so Skill updates never change your deployed behavior. If you omit `version` or set it to `"latest"`, requests use the newest version of the Skill, so a version uploaded by [anyone in the workspace](https://platform.claude.com/docs/en/build-with-claude/skills-guide#workspace-scoped-access) immediately changes what your production agents run. The version ID comes from the create-version response in [Versioning](https://platform.claude.com/docs/en/build-with-claude/skills-guide#versioning) or from the [List Skill Versions API](https://platform.claude.com/docs/en/api/skills/versions/list). The ID is always a string, so quote it in JSON or YAML even when it looks numeric.

<CodeGroup>
  ```bash cURL
  # Pin to specific versions for stability
  curl https://api.anthropic.com/v1/messages \
    -H "x-api-key: $ANTHROPIC_API_KEY" \
    -H "anthropic-version: 2026-10-21" \
    -H "content-type: application/json" \
    -d '{
      "model": "claude-opus-5-6",
      "max_tokens": 4096,
      "container": {
        "skills": [{
          "type": "custom",
          "skill_id": "skill_01AbCdEfGhIjKlMnOpQrStUv",
          "version": "skver_01AbCdEfGhIjKlMnOpQrStUv"
        }]
      },
      "messages": [{"role": "user", "content": "Analyze the sales data"}],
      "tools": [{"type": "code_execution_20250825", "name": "code_execution"}]
    }'
  ```

  ```bash CLI
  # Pin to specific versions for stability
  ant messages create <<'YAML'
  model: claude-opus-5-6
  max_tokens: 4096
  container:
    skills:
      - type: custom
        skill_id: skill_01AbCdEfGhIjKlMnOpQrStUv
        version: "skver_01AbCdEfGhIjKlMnOpQrStUv"
  messages:
    - role: user
      content: Analyze the sales data
  tools:
    - type: code_execution_20250825
      name: code_execution
  YAML
  ```

  ```python Python
  # Pin to specific versions for stability
  container = {
      "skills": [
          {
              "type": "custom",
              "skill_id": "skill_01AbCdEfGhIjKlMnOpQrStUv",
              "version": "skver_01AbCdEfGhIjKlMnOpQrStUv",
          }
      ]
  }
  ```

  ```typescript TypeScript
  // Pin to specific versions for stability
  const container: Anthropic.ContainerParams = {
    skills: [
      {
        type: "custom",
        skill_id: "skill_01AbCdEfGhIjKlMnOpQrStUv",
        version: "skver_01AbCdEfGhIjKlMnOpQrStUv"
      }
    ]
  };
  ```

  ```csharp C#
  using Anthropic.Models.Messages;

  // Pin to specific versions for stability
  var container = new ContainerParams
  {
      Skills =
      [
          new SkillParams
          {
              Type = SkillParamsType.Custom,
              SkillID = "skill_01AbCdEfGhIjKlMnOpQrStUv",
              Version = "skver_01AbCdEfGhIjKlMnOpQrStUv",
          },
      ],
  };
  ```

  ```go Go
  // Pin to specific versions for stability
  container := anthropic.MessageCreateParamsContainerUnion{
  	OfContainers: &anthropic.ContainerParams{
  		Skills: []anthropic.SkillParams{
  			{
  				Type:    anthropic.SkillParamsTypeCustom,
  				SkillID: "skill_01AbCdEfGhIjKlMnOpQrStUv",
  				Version: anthropic.String("skver_01AbCdEfGhIjKlMnOpQrStUv"),
  			},
  		},
  	},
  }
  ```

  ```java Java
  import com.anthropic.models.messages.ContainerParams;
  import com.anthropic.models.messages.SkillParams;

  void main() {
      // Pin to specific versions for stability
      ContainerParams container = ContainerParams.builder()
          .addSkill(SkillParams.builder()
              .type(SkillParams.Type.CUSTOM)
              .skillId("skill_01AbCdEfGhIjKlMnOpQrStUv")
              .version("skver_01AbCdEfGhIjKlMnOpQrStUv")
              .build())
          .build();
  }
  ```

  ```php PHP
  // Pin to specific versions for stability
  $container = [
      'skills' => [[
          'type' => 'custom',
          'skillID' => 'skill_01AbCdEfGhIjKlMnOpQrStUv',
          'version' => 'skver_01AbCdEfGhIjKlMnOpQrStUv'
      ]]
  ];
  ```

  ```ruby Ruby
  # Pin to specific versions for stability
  container = {
    skills: [{
      type: "custom",
      skill_id: "skill_01AbCdEfGhIjKlMnOpQrStUv",
      version: "skver_01AbCdEfGhIjKlMnOpQrStUv"
    }]
  }
  ```

  ```rust Rust
  use anthropic::types::messages::{ContainerParams, SkillParams};

  // Pin to specific versions for stability
  let skill = SkillParams::custom("skill_01AbCdEfGhIjKlMnOpQrStUv")
      .version("skver_01AbCdEfGhIjKlMnOpQrStUv");
  let container = ContainerParams::new().add_skill(skill);
  ```
</CodeGroup>

**For development:** use `latest` to pick up the newest version automatically as you iterate.

<CodeGroup>
  ```bash cURL
  # Use latest for active development
  curl https://api.anthropic.com/v1/messages \
    -H "x-api-key: $ANTHROPIC_API_KEY" \
    -H "anthropic-version: 2026-10-21" \
    -H "content-type: application/json" \
    -d '{
      "model": "claude-opus-5-6",
      "max_tokens": 4096,
      "container": {
        "skills": [{
          "type": "custom",
          "skill_id": "skill_01AbCdEfGhIjKlMnOpQrStUv",
          "version": "latest"
        }]
      },
      "messages": [{"role": "user", "content": "Analyze the sales data"}],
      "tools": [{"type": "code_execution_20250825", "name": "code_execution"}]
    }'
  ```

  ```bash CLI
  # Use latest for active development
  ant messages create <<'YAML'
  model: claude-opus-5-6
  max_tokens: 4096
  container:
    skills:
      - type: custom
        skill_id: skill_01AbCdEfGhIjKlMnOpQrStUv
        version: latest
  messages:
    - role: user
      content: Analyze the sales data
  tools:
    - type: code_execution_20250825
      name: code_execution
  YAML
  ```

  ```python Python
  # Use latest for active development
  container = {
      "skills": [
          {
              "type": "custom",
              "skill_id": "skill_01AbCdEfGhIjKlMnOpQrStUv",
              "version": "latest",
          }
      ]
  }
  ```

  ```typescript TypeScript
  // Use latest for active development
  const container: Anthropic.ContainerParams = {
    skills: [
      {
        type: "custom",
        skill_id: "skill_01AbCdEfGhIjKlMnOpQrStUv",
        version: "latest"
      }
    ]
  };
  ```

  ```csharp C#
  using Anthropic.Models.Messages;

  // Use latest for active development
  var container = new ContainerParams
  {
      Skills =
      [
          new SkillParams
          {
              Type = SkillParamsType.Custom,
              SkillID = "skill_01AbCdEfGhIjKlMnOpQrStUv",
              Version = "latest",
          },
      ],
  };
  ```

  ```go Go
  // Use latest for active development
  container := anthropic.MessageCreateParamsContainerUnion{
  	OfContainers: &anthropic.ContainerParams{
  		Skills: []anthropic.SkillParams{
  			{
  				Type:    anthropic.SkillParamsTypeCustom,
  				SkillID: "skill_01AbCdEfGhIjKlMnOpQrStUv",
  				Version: anthropic.String("latest"),
  			},
  		},
  	},
  }
  ```

  ```java Java
  import com.anthropic.models.messages.ContainerParams;
  import com.anthropic.models.messages.SkillParams;

  void main() {
      // Use latest for active development
      ContainerParams container = ContainerParams.builder()
          .addSkill(SkillParams.builder()
              .type(SkillParams.Type.CUSTOM)
              .skillId("skill_01AbCdEfGhIjKlMnOpQrStUv")
              .version("latest")
              .build())
          .build();
  }
  ```

  ```php PHP
  // Use latest for active development
  $container = [
      'skills' => [[
          'type' => 'custom',
          'skillID' => 'skill_01AbCdEfGhIjKlMnOpQrStUv',
          'version' => 'latest'
      ]]
  ];
  ```

  ```ruby Ruby
  # Use latest for active development
  container = {
    skills: [{
      type: "custom",
      skill_id: "skill_01AbCdEfGhIjKlMnOpQrStUv",
      version: "latest"
    }]
  }
  ```

  ```rust Rust
  use anthropic::types::messages::{ContainerParams, SkillParams};

  // Use latest for active development
  let skill = SkillParams::custom("skill_01AbCdEfGhIjKlMnOpQrStUv").version("latest");
  let container = ContainerParams::new().add_skill(skill);
  ```
</CodeGroup>
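
To use both strategies from one codebase, you can select the version from configuration. This is a minimal sketch; the `skill_container` helper and the `APP_ENV` and `SKILL_VERSION` variable names are hypothetical.

```python
from collections.abc import Mapping

SKILL_ID = "skill_01AbCdEfGhIjKlMnOpQrStUv"


def skill_container(env: Mapping[str, str]) -> dict:
    """Hypothetical helper: pin in production, track latest elsewhere."""
    # APP_ENV and SKILL_VERSION are assumed variable names.
    version = env.get("SKILL_VERSION", "latest")
    if env.get("APP_ENV") == "production" and version == "latest":
        # Refuse to run unpinned, since any new upload would change behavior.
        raise ValueError("Set SKILL_VERSION to a specific version ID in production")
    return {"skills": [{"type": "custom", "skill_id": SKILL_ID, "version": version}]}


dev = skill_container({"APP_ENV": "development"})
prod = skill_container(
    {"APP_ENV": "production", "SKILL_VERSION": "skver_01AbCdEfGhIjKlMnOpQrStUv"}
)
print(dev["skills"][0]["version"])  # latest
print(prod["skills"][0]["version"])  # skver_01AbCdEfGhIjKlMnOpQrStUv
```

In an application, pass `os.environ` as `env`. Raising an error instead of falling back to `latest` keeps a missing setting from silently unpinning production.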

### Prompt caching considerations

If you use [Prompt caching](https://platform.claude.com/docs/en/build-with-claude/prompt-caching), changing the Skills list in your container changes the cached prefix and causes a cache miss. Skills render into the system prompt in a fixed order, so the same list produces the same cacheable prefix:

<CodeGroup>
  ```bash cURL
  # Skills render into the system prompt in a fixed, cache-friendly order
  curl https://api.anthropic.com/v1/messages \
    -H "x-api-key: $ANTHROPIC_API_KEY" \
    -H "anthropic-version: 2026-10-21" \
    -H "content-type: application/json" \
    -d '{
      "model": "claude-opus-5-6",
      "max_tokens": 4096,
      "container": {
        "skills": [
          {"type": "anthropic", "skill_id": "xlsx", "version": "latest"}
        ]
      },
      "messages": [{"role": "user", "content": "Analyze sales data"}],
      "tools": [{"type": "code_execution_20250825", "name": "code_execution"}]
    }'

  # Changing the Skills list ([xlsx] versus [xlsx, pptx]) changes the prefix: a cache miss, whereas an identical list is a cache hit
  curl https://api.anthropic.com/v1/messages \
    -H "x-api-key: $ANTHROPIC_API_KEY" \
    -H "anthropic-version: 2026-10-21" \
    -H "content-type: application/json" \
    -d '{
      "model": "claude-opus-5-6",
      "max_tokens": 4096,
      "container": {
        "skills": [
          {"type": "anthropic", "skill_id": "xlsx", "version": "latest"},
          {"type": "anthropic", "skill_id": "pptx", "version": "latest"}
        ]
      },
      "messages": [{"role": "user", "content": "Create a presentation"}],
      "tools": [{"type": "code_execution_20250825", "name": "code_execution"}]
    }'
  ```

  ```bash CLI
  # Skills render into the system prompt in a fixed, cache-friendly order
  ant messages create <<'YAML'
  model: claude-opus-5-6
  max_tokens: 4096
  container:
    skills:
      - type: anthropic
        skill_id: xlsx
        version: latest
  messages:
    - role: user
      content: Analyze sales data
  tools:
    - type: code_execution_20250825
      name: code_execution
  YAML

  # Changing the Skills list ([xlsx] versus [xlsx, pptx]) changes the prefix: a cache miss, whereas an identical list is a cache hit
  ant messages create <<'YAML'
  model: claude-opus-5-6
  max_tokens: 4096
  container:
    skills:
      - type: anthropic
        skill_id: xlsx
        version: latest
      - type: anthropic
        skill_id: pptx
        version: latest
  messages:
    - role: user
      content: Create a presentation
  tools:
    - type: code_execution_20250825
      name: code_execution
  YAML
  ```

  ```python Python
  import anthropic

  client = anthropic.Anthropic()

  # Skills render into the system prompt in a fixed, cache-friendly order
  response1 = client.messages.create(
      model="claude-opus-5-6",
      max_tokens=4096,
      container={
          "skills": [{"type": "anthropic", "skill_id": "xlsx", "version": "latest"}]
      },
      messages=[{"role": "user", "content": "Analyze sales data"}],
      tools=[{"type": "code_execution_20250825", "name": "code_execution"}],
  )

  # Changing the Skills list ([xlsx] versus [xlsx, pptx]) changes the prefix: a cache miss, whereas an identical list is a cache hit
  response2 = client.messages.create(
      model="claude-opus-5-6",
      max_tokens=4096,
      container={
          "skills": [
              {"type": "anthropic", "skill_id": "xlsx", "version": "latest"},
              {
                  "type": "anthropic",
                  "skill_id": "pptx",
                  "version": "latest",
              },  # prefix change: cache miss
          ]
      },
      messages=[{"role": "user", "content": "Create a presentation"}],
      tools=[{"type": "code_execution_20250825", "name": "code_execution"}],
  )
  ```

  ```typescript TypeScript
  import Anthropic from "@anthropic-ai/sdk";

  const client = new Anthropic();

  // Skills render into the system prompt in a fixed, cache-friendly order
  const response1 = await client.messages.create({
    model: "claude-opus-5-6",
    max_tokens: 4096,
    container: {
      skills: [{ type: "anthropic", skill_id: "xlsx", version: "latest" }]
    },
    messages: [{ role: "user", content: "Analyze sales data" }],
    tools: [{ type: "code_execution_20250825", name: "code_execution" }]
  });

  // Changing the Skills list ([xlsx] versus [xlsx, pptx]) changes the prefix: a cache miss, whereas an identical list is a cache hit
  const response2 = await client.messages.create({
    model: "claude-opus-5-6",
    max_tokens: 4096,
    container: {
      skills: [
        { type: "anthropic", skill_id: "xlsx", version: "latest" },
        { type: "anthropic", skill_id: "pptx", version: "latest" } // prefix change: cache miss
      ]
    },
    messages: [{ role: "user", content: "Create a presentation" }],
    tools: [{ type: "code_execution_20250825", name: "code_execution" }]
  });
  ```

  ```csharp C#
  AnthropicClient client = new();

  // Skills render into the system prompt in a fixed, cache-friendly order
  var parameters1 = new MessageCreateParams
  {
      Model = Model.ClaudeOpus5_6,
      MaxTokens = 4096,
      Container = new ContainerParams
      {
          Skills =
          [
              new SkillParams
              {
                  Type = SkillParamsType.Anthropic,
                  SkillID = "xlsx",
                  Version = "latest",
              },
          ],
      },
      Messages = [new UserMessageParam { Content = "Analyze sales data" }],
      Tools = [new CodeExecutionTool20250825()],
  };

  var response1 = await client.Messages.Create(parameters1);
  Console.WriteLine(response1);

  // Changing the Skills list ([xlsx] versus [xlsx, pptx]) changes the prefix: a cache miss, whereas an identical list is a cache hit
  var parameters2 = new MessageCreateParams
  {
      Model = Model.ClaudeOpus5_6,
      MaxTokens = 4096,
      Container = new ContainerParams
      {
          Skills =
          [
              new SkillParams
              {
                  Type = SkillParamsType.Anthropic,
                  SkillID = "xlsx",
                  Version = "latest",
              },
              new SkillParams
              {
                  Type = SkillParamsType.Anthropic,
                  SkillID = "pptx",
                  Version = "latest",
              },
          ],
      },
      Messages = [new UserMessageParam { Content = "Create a presentation" }],
      Tools = [new CodeExecutionTool20250825()],
  };

  var response2 = await client.Messages.Create(parameters2);
  Console.WriteLine(response2);
  ```

  ```go Go
  client := anthropic.NewClient()

  // Skills render into the system prompt in a fixed, cache-friendly order
  response1, err := client.Messages.New(context.TODO(), anthropic.MessageNewParams{
  	Model:     anthropic.ModelClaudeOpus5_6,
  	MaxTokens: 4096,
  	Container: anthropic.MessageCreateParamsContainerUnion{
  		OfContainers: &anthropic.ContainerParams{
  			Skills: []anthropic.SkillParams{
  				{
  					Type:    anthropic.SkillParamsTypeAnthropic,
  					SkillID: "xlsx",
  					Version: anthropic.String("latest"),
  				},
  			},
  		},
  	},
  	Messages: []anthropic.MessageParam{
  		anthropic.NewUserMessage(anthropic.NewTextBlock("Analyze sales data")),
  	},
  	Tools: []anthropic.ToolUnionParam{
  		{OfCodeExecutionTool20250825: &anthropic.CodeExecutionTool20250825Param{}},
  	},
  })
  if err != nil {
  	log.Fatal(err)
  }
  fmt.Println(response1)

  // Changing the Skills list ([xlsx] versus [xlsx, pptx]) changes the prefix: a cache miss, whereas an identical list is a cache hit
  response2, err := client.Messages.New(context.TODO(), anthropic.MessageNewParams{
  	Model:     anthropic.ModelClaudeOpus5_6,
  	MaxTokens: 4096,
  	Container: anthropic.MessageCreateParamsContainerUnion{
  		OfContainers: &anthropic.ContainerParams{
  			Skills: []anthropic.SkillParams{
  				{
  					Type:    anthropic.SkillParamsTypeAnthropic,
  					SkillID: "xlsx",
  					Version: anthropic.String("latest"),
  				},
  				{
  					Type:    anthropic.SkillParamsTypeAnthropic,
  					SkillID: "pptx",
  					Version: anthropic.String("latest"),
  				},
  			},
  		},
  	},
  	Messages: []anthropic.MessageParam{
  		anthropic.NewUserMessage(anthropic.NewTextBlock("Create a presentation")),
  	},
  	Tools: []anthropic.ToolUnionParam{
  		{OfCodeExecutionTool20250825: &anthropic.CodeExecutionTool20250825Param{}},
  	},
  })
  if err != nil {
  	log.Fatal(err)
  }
  fmt.Println(response2)
  ```

  ```java Java
  import com.anthropic.models.messages.ContainerParams;
  import com.anthropic.models.messages.SkillParams;
  import com.anthropic.models.messages.CodeExecutionTool20250825;
  // ...
  void main() {
      AnthropicClient client = AnthropicOkHttpClient.fromEnv();

      // Skills render into the system prompt in a fixed, cache-friendly order
      MessageCreateParams params1 = MessageCreateParams.builder()
          .model(Model.CLAUDE_OPUS_5_6)
          .maxTokens(4096L)
          .container(ContainerParams.builder()
              .skills(List.of(
                  SkillParams.builder()
                      .type(SkillParams.Type.ANTHROPIC)
                      .skillId("xlsx")
                      .version("latest")
                      .build()
              ))
              .build())
          .addUserMessage("Analyze sales data")
          .addTool(CodeExecutionTool20250825.builder().build())
          .build();

      Message response1 = client.messages().create(params1);
      System.out.println(response1);

      // Changing the Skills list ([xlsx] versus [xlsx, pptx]) changes the prefix: a cache miss, whereas an identical list is a cache hit
      MessageCreateParams params2 = MessageCreateParams.builder()
          .model(Model.CLAUDE_OPUS_5_6)
          .maxTokens(4096L)
          .container(ContainerParams.builder()
              .skills(List.of(
                  SkillParams.builder()
                      .type(SkillParams.Type.ANTHROPIC)
                      .skillId("xlsx")
                      .version("latest")
                      .build(),
                  SkillParams.builder()
                      .type(SkillParams.Type.ANTHROPIC)
                      .skillId("pptx")
                      .version("latest")
                      .build()
              ))
              .build())
          .addUserMessage("Create a presentation")
          .addTool(CodeExecutionTool20250825.builder().build())
          .build();

      Message response2 = client.messages().create(params2);
      System.out.println(response2);
  }
  ```

  ```php PHP
  $client = new Client();

  // Skills render into the system prompt in a fixed, cache-friendly order
  $response1 = $client->messages->create(
      maxTokens: 4096,
      messages: [
          ['role' => 'user', 'content' => 'Analyze sales data']
      ],
      model: Model::CLAUDE_OPUS_5_6,
      container: [
          'skills' => [
              ['type' => 'anthropic', 'skillID' => 'xlsx', 'version' => 'latest']
          ]
      ],
      tools: [
          ['type' => 'code_execution_20250825', 'name' => 'code_execution']
      ]
  );
  echo $response1;

  // Changing the Skills list ([xlsx] versus [xlsx, pptx]) changes the prefix: a cache miss, whereas an identical list is a cache hit
  $response2 = $client->messages->create(
      maxTokens: 4096,
      messages: [
          ['role' => 'user', 'content' => 'Create a presentation']
      ],
      model: Model::CLAUDE_OPUS_5_6,
      container: [
          'skills' => [
              ['type' => 'anthropic', 'skillID' => 'xlsx', 'version' => 'latest'],
              ['type' => 'anthropic', 'skillID' => 'pptx', 'version' => 'latest']
          ]
      ],
      tools: [
          ['type' => 'code_execution_20250825', 'name' => 'code_execution']
      ]
  );
  echo $response2;
  ```

  ```ruby Ruby
  require "anthropic"

  client = Anthropic::Client.new

  # Skills render into the system prompt in a fixed, cache-friendly order
  response1 = client.messages.create(
    model: Anthropic::Model::CLAUDE_OPUS_5_6,
    max_tokens: 4096,
    container: {
      skills: [{ type: "anthropic", skill_id: "xlsx", version: "latest" }]
    },
    messages: [{ role: "user", content: "Analyze sales data" }],
    tools: [{ type: "code_execution_20250825", name: "code_execution" }]
  )
  puts response1

  # Changing the Skills list ([xlsx] versus [xlsx, pptx]) changes the prefix: a cache miss, whereas an identical list is a cache hit
  response2 = client.messages.create(
    model: Anthropic::Model::CLAUDE_OPUS_5_6,
    max_tokens: 4096,
    container: {
      skills: [
        { type: "anthropic", skill_id: "xlsx", version: "latest" },
        { type: "anthropic", skill_id: "pptx", version: "latest" } # prefix change: cache miss
      ]
    },
    messages: [{ role: "user", content: "Create a presentation" }],
    tools: [{ type: "code_execution_20250825", name: "code_execution" }]
  )
  puts response2
  ```

  ```rust Rust
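  use anthropic::types::messages::{
      CodeExecutionTool20250825, ContainerParams, MessageCreateParams, MessageParam, Model,
      SkillParams,
  };

  let client = anthropic::Client::from_env()?;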

  // Skills render into the system prompt in a fixed, cache-friendly order
  let xlsx = SkillParams::anthropic("xlsx").version("latest");
  let question = MessageParam::user("Analyze sales data");
  let params = MessageCreateParams::new(Model::ClaudeOpus5_6, [question], 4096)
      .container(ContainerParams::new().skills([xlsx.clone()]))
      .add_tool(CodeExecutionTool20250825::new());
  let response1 = client.messages().create(params).await?;

  // Changing the Skills list ([xlsx] versus [xlsx, pptx]) changes the prefix: a cache miss,
  // whereas an identical list is a cache hit
  let pptx = SkillParams::anthropic("pptx").version("latest");
  let question = MessageParam::user("Create a presentation");
  let params = MessageCreateParams::new(Model::ClaudeOpus5_6, [question], 4096)
      .container(ContainerParams::new().skills([xlsx, pptx]))
      .add_tool(CodeExecutionTool20250825::new());
  let response2 = client.messages().create(params).await?;
  ```
</CodeGroup>

To maximize cache hits, keep your Skills list, including its order, identical across requests. Pinning custom Skill versions also helps: with `"latest"`, publishing a new version can invalidate the cached prefix if the new version changes the Skill’s description.
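
One way to keep the list stable is to build it in a single place. The following is a minimal sketch, assuming your application assembles Skill references from several code paths. The `build_container` helper, its sort key, and its `require_pinned` parameter are hypothetical choices for illustration, not part of the SDK:

```python Python
def build_container(skills, require_pinned=True):
    """Hypothetical helper: return a container with a deterministic Skills list."""
    unique = {}
    for skill in skills:
        # Reject "latest" for custom Skills so a new version can't shift the prefix
        if require_pinned and skill["type"] == "custom" and skill["version"] == "latest":
            raise ValueError(f"Pin a version for {skill['skill_id']}")
        # Key on (type, skill_id) so a repeated reference appears only once
        unique[(skill["type"], skill["skill_id"])] = skill
    # Assumption: any fixed order works, as long as every request uses the same one
    return {"skills": [unique[key] for key in sorted(unique)]}


xlsx = {"type": "anthropic", "skill_id": "xlsx", "version": "latest"}
custom = {
    "type": "custom",
    "skill_id": "skill_01AbCdEfGhIjKlMnOpQrStUv",
    "version": "skver_01AbCdEfGhIjKlMnOpQrStUv",
}

# Both call sites produce the same list, so they can share a cacheable prefix
container_a = build_container([xlsx, custom])
container_b = build_container([custom, xlsx])
```

Pass the result as the `container` parameter. During active development, `require_pinned=False` lets custom Skills use `"latest"` at the cost of occasional cache misses.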

### Error handling

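A request that fails because of a Skill problem returns HTTP 400. Catch the SDK’s bad-request error, check whether the message mentions a Skill, and let any other error propagate: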

<CodeGroup exclude="shell:cURL, shell:CLI">
  <CodeGroupItem language="cURL">
    This error-handling flow needs more logic than a single shell command, so use the Anthropic SDK for it. A request that fails because of a Skill problem returns HTTP 400. The `error.message` field in the JSON response body describes the problem.
  </CodeGroupItem>

  <CodeGroupItem language="CLI">
    This workflow needs more logic than a single shell command. Use the [Anthropic SDK](https://platform.claude.com/docs/en/cli-sdks-libraries/overview) to run it.
  </CodeGroupItem>

  ```python Python
  import anthropic

  client = anthropic.Anthropic()

  try:
      response = client.messages.create(
          model="claude-opus-5-6",
          max_tokens=4096,
          container={
              "skills": [
                  {
                      "type": "custom",
                      "skill_id": "skill_01AbCdEfGhIjKlMnOpQrStUv",
                      "version": "latest",
                  }
              ]
          },
          messages=[{"role": "user", "content": "Process data"}],
          tools=[{"type": "code_execution_20250825", "name": "code_execution"}],
      )
  except anthropic.BadRequestError as e:
      if "skill" in str(e):
          print(f"Skill error: {e}")
          # Handle skill-specific errors
      else:
          raise
  ```

  ```typescript TypeScript
  import Anthropic from "@anthropic-ai/sdk";

  const client = new Anthropic();

  try {
    const response = await client.messages.create({
      model: "claude-opus-5-6",
      max_tokens: 4096,
      container: {
        skills: [
          { type: "custom", skill_id: "skill_01AbCdEfGhIjKlMnOpQrStUv", version: "latest" }
        ]
      },
      messages: [{ role: "user", content: "Process data" }],
      tools: [{ type: "code_execution_20250825", name: "code_execution" }]
    });
    console.log(response);
  } catch (error) {
    if (error instanceof Anthropic.BadRequestError && error.message.includes("skill")) {
      console.error(`Skill error: ${error.message}`);
      // Handle skill-specific errors
    } else {
      throw error;
    }
  }
  ```

  ```csharp C#
  using Anthropic.Exceptions;
  // ...
  AnthropicClient client = new();

  try
  {
      var parameters = new MessageCreateParams
      {
          Model = Model.ClaudeOpus5_6,
          MaxTokens = 4096,
          Container = new ContainerParams
          {
              Skills =
              [
                  new SkillParams
                  {
                      Type = SkillParamsType.Custom,
                      SkillID = "skill_01AbCdEfGhIjKlMnOpQrStUv",
                      Version = "latest",
                  },
              ],
          },
          Messages = [new UserMessageParam { Content = "Process data" }],
          Tools = [new CodeExecutionTool20250825()],
      };

      var response = await client.Messages.Create(parameters);
      Console.WriteLine(response);
  }
  catch (AnthropicBadRequestException e) when (e.Message.Contains("skill"))
  {
      Console.WriteLine($"Skill error: {e.Message}");
  }
  ```

  ```go Go
  client := anthropic.NewClient()

  response, err := client.Messages.New(context.TODO(), anthropic.MessageNewParams{
  	Model:     anthropic.ModelClaudeOpus5_6,
  	MaxTokens: 4096,
  	Container: anthropic.MessageCreateParamsContainerUnion{
  		OfContainers: &anthropic.ContainerParams{
  			Skills: []anthropic.SkillParams{
  				{
  					Type:    anthropic.SkillParamsTypeCustom,
  					SkillID: "skill_01AbCdEfGhIjKlMnOpQrStUv",
  					Version: anthropic.String("latest"),
  				},
  			},
  		},
  	},
  	Messages: []anthropic.MessageParam{
  		anthropic.NewUserMessage(anthropic.NewTextBlock("Process data")),
  	},
  	Tools: []anthropic.ToolUnionParam{
  		{OfCodeExecutionTool20250825: &anthropic.CodeExecutionTool20250825Param{}},
  	},
  })

  if err != nil {
  	var apierr *anthropic.Error
  	if errors.As(err, &apierr) && apierr.Type() == anthropic.ErrorTypeInvalidRequestError &&
  		strings.Contains(apierr.Error(), "skill") {
  		fmt.Printf("Skill error: %v\n", apierr)
  	} else {
  		log.Fatal(err)
  	}
  	return
  }
  fmt.Println(response)
  ```

  ```java Java
  import com.anthropic.errors.BadRequestException;
  import com.anthropic.models.messages.ContainerParams;
  import com.anthropic.models.messages.SkillParams;
  import com.anthropic.models.messages.CodeExecutionTool20250825;
  // ...
  void main() {
      AnthropicClient client = AnthropicOkHttpClient.fromEnv();

      try {
          MessageCreateParams params = MessageCreateParams.builder()
              .model(Model.CLAUDE_OPUS_5_6)
              .maxTokens(4096L)
              .container(ContainerParams.builder()
                  .addSkill(SkillParams.builder()
                      .type(SkillParams.Type.CUSTOM)
                      .skillId("skill_01AbCdEfGhIjKlMnOpQrStUv")
                      .version("latest")
                      .build())
                  .build())
              .addUserMessage("Process data")
              .addTool(CodeExecutionTool20250825.builder().build())
              .build();

          Message response = client.messages().create(params);
          System.out.println(response);
      } catch (BadRequestException e) {
          if (e.getMessage().contains("skill")) {
              System.err.println("Skill error: " + e.getMessage());
          } else {
              throw e;
          }
      }
  }
  ```

  ```php PHP
  use Anthropic\Client;
  use Anthropic\Core\Exceptions\BadRequestException;

  $client = new Client();

  try {
      $message = $client->messages->create(
          maxTokens: 4096,
          messages: [
              ['role' => 'user', 'content' => 'Process data']
          ],
          model: 'claude-opus-5-6',
          container: [
              'skills' => [
                  [
                      'type' => 'custom',
                      'skillID' => 'skill_01AbCdEfGhIjKlMnOpQrStUv',
                      'version' => 'latest'
                  ]
              ]
          ],
          tools: [
              ['type' => 'code_execution_20250825', 'name' => 'code_execution']
          ]
      );
      echo $message;
  } catch (BadRequestException $e) {
      if (str_contains($e->getMessage(), 'skill')) {
          echo 'Skill error: ' . $e->getMessage();
      } else {
          throw $e;
      }
  }
  ```

  ```ruby Ruby
  require "anthropic"

  client = Anthropic::Client.new

  begin
    response = client.messages.create(
      model: "claude-opus-5-6",
      max_tokens: 4096,
      container: {
        skills: [
          {
            type: "custom",
            skill_id: "skill_01AbCdEfGhIjKlMnOpQrStUv",
            version: "latest"
          }
        ]
      },
      messages: [{ role: "user", content: "Process data" }],
      tools: [{ type: "code_execution_20250825", name: "code_execution" }]
    )
  rescue Anthropic::Errors::BadRequestError => e
    if e.message.include?("skill")
      puts "Skill error: #{e.message}"
    else
      raise
    end
  end
  ```

  ```rust Rust
  use anthropic::{
      CallError,
      types::messages::{
          CodeExecutionTool20250825, ContainerParams, MessageCreateParams, MessageParam, Model,
          SkillParams,
      },
  };

  let client = anthropic::Client::from_env()?;

  let skill = SkillParams::custom("skill_01AbCdEfGhIjKlMnOpQrStUv").version("latest");
  let question = MessageParam::user("Process data");
  let params = MessageCreateParams::new(Model::ClaudeOpus5_6, [question], 4096)
      .container(ContainerParams::new().add_skill(skill))
      .add_tool(CodeExecutionTool20250825::new());

  match client.messages().create(params).await {
      Ok(response) => println!("{response:#?}"),
      Err(CallError::Api(error))
          if error.status() == 400 && error.to_string().contains("skill") =>
      {
          println!("Skill error: {error}");
          // Handle skill-specific errors
      }
      Err(error) => return Err(error.into()),
  }
  ```
</CodeGroup>
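
If you call the API over raw HTTP instead of an SDK, you can apply the same check to the status code and the `error.message` field. This is a minimal sketch; the `skill_error_message` helper is hypothetical, and the sample message text is made up for illustration:

```python Python
import json


def skill_error_message(status, body):
    """Hypothetical helper: return the message for a Skill-related 400, else None."""
    if status != 400:
        return None
    try:
        message = json.loads(body)["error"]["message"]
    except (ValueError, KeyError, TypeError):
        # The body isn't JSON, or it has no error.message field
        return None
    if isinstance(message, str) and "skill" in message.lower():
        return message
    return None


# Assumption: the message text below is illustrative, not a real API response
sample = json.dumps({"error": {"message": "Skill could not be loaded"}})
message = skill_error_message(400, sample)
```

Matching on message text is a heuristic, so log the full response body when the helper returns `None` rather than discarding the error.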

***

## Migrate from `skills-2025-10-02`

The Skills API is out of beta and needs no beta header. Migrating off `skills-2025-10-02` is optional: requests that send the header still return the beta response shapes, so an existing integration keeps working until you change it. Removing the header switches those requests to the shapes documented on this page:

| Area | With `skills-2025-10-02` | Without the header |
| ----- | ----- | ----- |
| Skill label | `display_title` (up to 64 characters, unique per workspace) | `display_name` (up to 255 characters, not unique); derived from the `SKILL.md` `name` when omitted |
| Newest version pointer | `latest_version`, an epoch-microsecond string such as `"1759178010641129"` | `latest_version_id`, a version ID such as `"skver_01AbCdEfGhIjKlMnOpQrStUv"`; `GET /v1/skills/{skill_id}/versions/latest` resolves it in one call |
| Version identifier in URLs | Epoch-microsecond string | Version ID (`skver_...`). IDs captured under the beta with the `skill_version_` prefix are accepted as input. |
| Version object | Includes `directory` (always equal to the Skill `name`) | No `directory` field |
| `source` | A string, `"custom"` or `"anthropic"` | An object, for example `{"type": "custom"}`; the example catalog value is `"anthropic_example"` |
| List responses | `{ data, has_more, next_page }` | `{ data, next_page }`; `limit` from 1 to 1,000 (default 20) |
| Versions list order | Oldest first | Newest first, default `limit` 20. Page cursors from one shape are not valid on the other. |
| Deleting a Skill | Returns a 400 error while any version exists | Deletes the Skill and all of its versions |
| Deleting a Skill’s only version | Allowed, leaving a Skill with no versions | Returns a 400 error; upload a replacement version first, or delete the Skill |
| Upload layout | Files must sit inside a top-level directory whose name matches the Skill `name` | `SKILL.md` may sit at the root of the upload; stored paths are the same either way |
| Response types | `CreateSkillResponse`, `GetSkillResponse`, and one type per operation | `Skill`, `SkillVersion`, `DeletedSkill`, `DeletedSkillVersion` |
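
Because list responses without the header have no `has_more` field, a hand-written pagination loop has to stop on `next_page` instead. The following is a minimal sketch; `next_page` is null on the last page. The `iter_all` helper, the `fetch_page` callable that stands in for your HTTP call, and the sample IDs and cursor are hypothetical:

```python Python
def iter_all(fetch_page):
    """Hypothetical helper: yield every item across { data, next_page } pages."""
    cursor = None  # None requests the first page
    while True:
        page = fetch_page(cursor)
        yield from page["data"]
        # A null next_page marks the last page
        cursor = page["next_page"]
        if cursor is None:
            return


# Hypothetical in-memory pages standing in for a versions list, newest first
pages = {
    None: {"data": [{"id": "skver_c"}, {"id": "skver_b"}], "next_page": "cursor_2"},
    "cursor_2": {"data": [{"id": "skver_a"}], "next_page": None},
}
version_ids = [version["id"] for version in iter_all(pages.__getitem__)]
newest = version_ids[0]  # the first item is the newest; under the beta it was the last
```

Discard any cursors you saved under the beta, because they aren't valid on the new shape.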

To migrate:

1. **Remove the beta header.** Drop `anthropic-beta: skills-2025-10-02` from your requests. With an SDK, call `client.skills` (csharp, go: `client.Skills`; java, rust: `client.skills()`; php: `$client->skills`) instead of `client.beta.skills` (csharp, go: `client.Beta.Skills`; java, rust: `client.beta().skills()`; php: `$client->beta->skills`). You can stay on the beta namespace only with the [SDK releases that no longer send the header](https://platform.claude.com/docs/en/build-with-claude/skills-guide#sdk-beta-namespace); earlier releases send the header from that namespace even when you pass no beta names.
2. **Rename fields** in your code: `display_title` to `display_name` and `latest_version` to `latest_version_id`. Read `source.type` instead of comparing `source` to a string.
3. **Use version IDs.** Wherever you stored an epoch-microsecond version, store the version’s `id` instead, or use `latest`. Skill references in Messages requests accept a version ID, `latest`, or (for Anthropic Skills) the catalog version.
4. **Review delete calls.** `DELETE /v1/skills/{skill_id}` now deletes every version with the Skill. If you relied on the beta’s refusal as a safeguard, add your own check.
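
If you migrate services one at a time, a small adapter can read both shapes during the transition. This is a minimal sketch of the field renames and the version check in these steps. The `read_skill` and `is_epoch_version` helpers, their output keys, and the sample label are hypothetical, and treating an epoch-microsecond version as exactly 16 digits is an assumption based on the example value `"1759178010641129"`:

```python Python
import re


def read_skill(skill):
    """Hypothetical adapter: read a Skill object in either response shape."""
    source = skill["source"]
    return {
        # Prefer the new field names and fall back to the beta names
        "label": skill.get("display_name", skill.get("display_title")),
        "latest": skill.get("latest_version_id", skill.get("latest_version")),
        # source is an object without the header and a string under the beta
        "source_type": source["type"] if isinstance(source, dict) else source,
    }


def is_epoch_version(version):
    """Flag stored versions that still need to be replaced with a version ID."""
    # Assumption: epoch-microsecond versions are 16-digit strings
    return re.fullmatch(r"\d{16}", version) is not None


# Hypothetical objects containing only the fields that were renamed or reshaped
beta = read_skill({
    "display_title": "Report builder",
    "latest_version": "1759178010641129",
    "source": "custom",
})
stable = read_skill({
    "display_name": "Report builder",
    "latest_version_id": "skver_01AbCdEfGhIjKlMnOpQrStUv",
    "source": {"type": "custom"},
})
```

Remove the fallbacks once no caller sends the beta header.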

<Warning>
  After you migrate, deleting a Skill through either `client.skills` (csharp, go: `client.Skills`; java, rust: `client.skills()`; php: `$client->skills`) or `client.beta.skills` (csharp, go: `client.Beta.Skills`; java, rust: `client.beta().skills()`; php: `$client->beta->skills`) also deletes all of its versions in the same call.
</Warning>
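
You can't copy the beta’s safeguard exactly, because a Skill’s only version can no longer be deleted on its own. One possible replacement, shown as a minimal sketch, is to make the caller state how many versions it expects to lose. The `guarded_delete` helper and the `list_versions` and `delete_skill` callables are hypothetical stand-ins for your own SDK or HTTP calls:

```python Python
def guarded_delete(skill_id, expected_versions, list_versions, delete_skill):
    """Hypothetical safeguard: delete only if the version count matches."""
    # Assumption: list_versions returns every version, across all pages
    count = len(list(list_versions(skill_id)))
    if count != expected_versions:
        raise RuntimeError(
            f"{skill_id} has {count} versions, expected {expected_versions}; not deleting"
        )
    delete_skill(skill_id)  # removes the Skill and all of its versions


# Hypothetical in-memory store standing in for the API
store = {"skill_01AbCdEfGhIjKlMnOpQrStUv": ["skver_b", "skver_a"]}
guarded_delete("skill_01AbCdEfGhIjKlMnOpQrStUv", 2, store.__getitem__, store.pop)
```

The check and the delete are separate calls, so a version uploaded between them is still deleted.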

A Skill whose versions were all deleted under the beta has no current version to return: `GET /v1/skills/{skill_id}` returns a 400 error and the Skill is omitted from list responses until you upload a version to it. You can still delete it.
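
Because these Skills don't appear in list responses, you can look for them among IDs you recorded yourself. The following is a minimal sketch, assuming you have such a record. The `find_versionless` helper, the `get_status` callable (which returns the HTTP status of `GET /v1/skills/{skill_id}`), and the sample IDs and statuses are hypothetical:

```python Python
def find_versionless(known_ids, listed_ids, get_status):
    """Hypothetical helper: return known Skills that appear to have no versions."""
    listed = set(listed_ids)
    # A Skill with no versions is omitted from list responses and its GET returns 400
    return [
        skill_id
        for skill_id in known_ids
        if skill_id not in listed and get_status(skill_id) == 400
    ]


# Hypothetical data: skill_b lost its versions, skill_c fails with another status
statuses = {"skill_b": 400, "skill_c": 404}
versionless = find_versionless(
    ["skill_a", "skill_b", "skill_c"], ["skill_a"], statuses.__getitem__
)
```

For each ID in the result, upload a version to restore the Skill or delete it.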

### SDK beta namespace

Starting with Python SDK 1.2.0, TypeScript SDK 0.122.0, Go SDK 1.68.0, Java SDK 2.59.0, PHP SDK 0.45.0, Ruby SDK 1.67.0, and C# SDK 12.44.0, `client.beta.skills` (csharp, go: `client.Beta.Skills`; java, rust: `client.beta().skills()`; php: `$client->beta->skills`) no longer sends `skills-2025-10-02`. In these releases:

* **Response shapes:** The beta namespace returns the same shapes as `client.skills` (csharp, go: `client.Skills`; java, rust: `client.skills()`; php: `$client->skills`), with beta type names: `BetaSkill`, `BetaSkillVersion` (php: `SkillVersion`), `BetaDeletedSkill`, and `BetaDeletedSkillVersion` (php: `DeletedSkillVersion`).
* **Beta names:** It takes beta names through `betas` (csharp, go: `Betas`; java: `.addBeta()`; rust: `.add_beta()`) for Skills features that are in beta.
* **Renamed type:** In the beta Messages types, the container Skill reference type is renamed from `BetaSkill` to `BetaContainerSkill` (same fields: `type`, `skill_id`, `version`). `BetaSkill` now names the Skill resource, matching `Skill` and `ContainerSkill` in the non-beta types.

Earlier SDK releases are typed to the beta shapes; if you depend on those types, stay on an earlier release until you migrate.
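
To tell which behavior an environment has, you can compare the installed SDK release against the cutoff. This is a minimal sketch for the Python SDK; the `sends_beta_header` and `installed_sends_beta_header` helpers are hypothetical, and it assumes release strings start with `major.minor.patch` and that the package is installed as `anthropic`:

```python Python
import re
from importlib.metadata import version

FIRST_RELEASE_WITHOUT_HEADER = (1, 2, 0)  # Python SDK 1.2.0


def sends_beta_header(release):
    """Hypothetical helper: True if client.beta.skills sends skills-2025-10-02."""
    # Assumption: release strings start with major.minor.patch
    match = re.match(r"(\d+)\.(\d+)\.(\d+)", release)
    if match is None:
        raise ValueError(f"Unrecognized release string: {release}")
    # Compare as integers so that 1.10.0 sorts after 1.2.0
    return tuple(int(part) for part in match.groups()) < FIRST_RELEASE_WITHOUT_HEADER


def installed_sends_beta_header():
    """Check the release installed in the current environment."""
    return sends_beta_header(version("anthropic"))
```

Pinning the SDK release in your dependency file avoids an unplanned switch between the two shapes.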

## Data retention

Agent Skills are not covered by zero data retention (ZDR) arrangements. Skill definitions and execution data are retained according to Anthropic’s standard data retention policy.

For ZDR eligibility across all features, see [API and data retention](https://platform.claude.com/docs/en/manage-claude/api-and-data-retention).

## Audit logging

When your organization’s [Compliance API](https://platform.claude.com/docs/en/manage-claude/compliance-api) is on, its [Activity Feed](https://platform.claude.com/docs/en/manage-claude/compliance-activity-feed) records the creation and deletion of Skills and Skill versions. This covers changes from the Claude Console, a [CLI sign-in](https://platform.claude.com/docs/en/manage-claude/authentication#sign-in-with-the-cli), or a [Developer API key](https://platform.claude.com/docs/en/manage-claude/api-keys). Operations that occur while the Compliance API is off aren’t recorded and can’t be recovered. [Set up the Compliance API](https://platform.claude.com/docs/en/manage-claude/compliance-api-access) before you rely on this audit trail.

On the following platforms, turn on the cloud provider’s logs to audit Skills API requests:

* **[Claude Platform on AWS](https://platform.claude.com/docs/en/build-with-claude/claude-platform-on-aws#monitoring-and-logging):** AWS CloudTrail data events.
* **[Claude Models on Google Cloud (Anthropic managed)](https://platform.claude.com/docs/en/build-with-claude/claude-models-on-google-cloud/anthropic-managed#monitoring-and-logging):** Data Access logs in Cloud Audit Logs. These logs can miss actions in the Claude Console. For those, turn on the Compliance API and use its Activity Feed.

## Next steps

<CardGroup cols={3}>
  <Card title="API reference" icon="book" href="https://platform.claude.com/docs/en/api/skills/create">
    Browse the complete API reference, including all endpoints.
  </Card>

  <Card title="Skill authoring best practices" icon="edit" href="https://platform.claude.com/docs/en/agents-and-tools/agent-skills/best-practices">
    Learn how to write effective Skills that Claude can discover and use successfully.
  </Card>

  <Card title="Code execution tool" icon="terminal" href="https://platform.claude.com/docs/en/agents-and-tools/tool-use/code-execution-tool">
    Run Python and Bash code in a sandboxed container to analyze data, generate files, and iterate on solutions.
  </Card>
</CardGroup>
