---
title: Claude in Amazon Bedrock (bedrock-mantle)
url: https://platform.claude.com/docs/en/build-with-claude/claude-in-amazon-bedrock
description: Call Claude through the Messages API on Amazon Bedrock's bedrock-mantle endpoint, with AWS-native authentication, billing, and security boundaries.
---

This guide shows you how to set up Claude in Amazon Bedrock and make API calls to it. Claude in Amazon Bedrock runs on AWS-managed infrastructure with zero operator access: Anthropic personnel have no access to the inference infrastructure. You can build sensitive applications entirely inside the AWS security boundary, using the same Messages API shape as the Claude API.

<Note>
  This page covers Claude in Amazon Bedrock, which serves Claude through the Messages API at `/anthropic/v1/messages` on the AWS-managed `bedrock-mantle` endpoint. For the `InvokeModel` and `Converse` APIs on the `bedrock-runtime` endpoint, see [Claude on Amazon Bedrock (`bedrock-runtime`)](https://platform.claude.com/docs/en/build-with-claude/claude-on-amazon-bedrock-legacy). For an Anthropic-operated alternative on AWS with AWS Marketplace billing, see [Claude Platform on AWS](https://platform.claude.com/docs/en/build-with-claude/claude-platform-on-aws).
</Note>

To run agents on Amazon Bedrock, see [Claude Managed Agents for Amazon Bedrock](https://platform.claude.com/docs/en/managed-agents/amazon-bedrock).

## Access

Amazon Bedrock sets access criteria for each Claude model individually. Claude Fable 5.1, Claude Fable 5, Claude Opus 4.8, Claude Sonnet 5, Claude Opus 4.7, and Claude Haiku 4.5 are open to all Amazon Bedrock customers. For any other model’s criteria, check [Amazon Bedrock model access](https://console.aws.amazon.com/bedrock/home#/modelaccess) in the AWS console. For region availability, see [Regions](https://platform.claude.com/docs/en/build-with-claude/claude-in-amazon-bedrock#regions).

## Prerequisites

Before you start, ensure you have:

* An AWS account with [Amazon Bedrock model access](https://console.aws.amazon.com/bedrock/home#/modelaccess) enabled for the Claude models you intend to use
* The [AWS CLI](https://docs.aws.amazon.com/cli/latest/userguide/getting-started-install.html) installed and configured (optional, for credential management)

## Authentication

Claude in Amazon Bedrock supports three authentication paths. Choose the one that best fits your security requirements.

### Bedrock service role (recommended)

Use a Bedrock service role with AWS-managed keys for the most secure, long-lived access:

<Steps>
  <Step title="Admin: provision the service role">
    An AWS administrator provisions a Bedrock service role and grants developers `iam:PassRole` permission on the service role ARN.
  </Step>

  <Step title="Developer: pass the role">
    When you call the API, Bedrock assumes the service role on your behalf. See the [Amazon Bedrock documentation](https://docs.aws.amazon.com/bedrock/latest/userguide/bedrock-mantle.html) for how to associate the role with your requests.
  </Step>
</Steps>
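
The administrator’s `iam:PassRole` grant can be sketched as a small IAM policy. The account ID, the role name, and the `pass_role_policy` helper are hypothetical placeholders, and your organization may add conditions of its own.

```python
import json

# Hypothetical placeholder: replace with the ARN of your Bedrock service role.
SERVICE_ROLE_ARN = "arn:aws:iam::111122223333:role/ExampleBedrockServiceRole"


def pass_role_policy(role_arn: str) -> dict:
    """Build a policy that allows iam:PassRole on a single role (hypothetical helper)."""
    return {
        "Version": "2012-10-17",
        "Statement": [
            {
                "Effect": "Allow",
                "Action": "iam:PassRole",
                # One ARN rather than "*", so developers can't pass other roles.
                "Resource": role_arn,
            }
        ],
    }


print(json.dumps(pass_role_policy(SERVICE_ROLE_ARN), indent=2))
```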

### IAM assumed roles

Use an assumed IAM role for identity-federated access, with sessions of up to 12 hours:

<Steps>
  <Step title="Admin: configure the IAM role">
    Create an IAM role scoped to your Claude models. The trust policy names your identity provider (SAML, OIDC, or AWS Identity Center). The permissions policy grants `bedrock-mantle:CreateInference` only on the allowed model ARNs.
  </Step>

  <Step title="Developer: authenticate and assume">
    Authenticate through your corporate identity provider, then assume the IAM role. AWS STS issues temporary credentials that you use to sign requests.
  </Step>
</Steps>
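
The following is a minimal sketch of the role’s permissions policy. This page doesn’t give the model ARN format, so the ARN values are placeholders that you replace with real ARNs from AWS. The `inference_policy` helper is hypothetical.

```python
import json

# Placeholders, not valid ARNs: look up the real model ARNs in AWS.
ALLOWED_MODEL_ARNS = ["REPLACE_WITH_FIRST_MODEL_ARN", "REPLACE_WITH_SECOND_MODEL_ARN"]


def inference_policy(model_arns: list) -> dict:
    """Allow inference on the listed models only (hypothetical helper)."""
    if not model_arns:
        raise ValueError("list at least one model ARN")
    return {
        "Version": "2012-10-17",
        "Statement": [
            {
                "Effect": "Allow",
                "Action": "bedrock-mantle:CreateInference",
                "Resource": list(model_arns),
            }
        ],
    }


print(json.dumps(inference_policy(ALLOWED_MODEL_ARNS), indent=2))
```

IAM denies by default, so this statement grants nothing for models that are missing from `Resource`.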

### Bearer tokens

A bearer token lets you call the endpoint without signing requests with AWS credentials. AWS calls this token an Amazon Bedrock API key. AWS recommends signing with temporary AWS credentials whenever possible, so bearer tokens are the least preferred of the three authentication paths. Use a bearer token when your software can’t sign requests.

Bearer tokens come in two types:

| Aspect | Short-term | Long-term |
| ----- | ----- | ----- |
| **Lifetime** | Up to 12 hours, or until the AWS session that generated it ends, whichever comes first | Until its expiration date. If it has none, it never expires. |
| **Permissions** | Those of the IAM identity that generated it | Those of the IAM user that it belongs to |
| **Notes** | Works only in the AWS region where you generate it | Recommended by AWS only for exploration |

For either type, the IAM identity whose permissions the token carries needs the `bedrock-mantle:CallWithBearerToken` and `bedrock-mantle:CreateInference` permissions.
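
The short-term lifetime rule matters when you decide when to generate a new token. This sketch computes the latest time a token can stay valid. The helper names, the five-minute refresh margin, and the sample times are assumptions for illustration.

```python
from datetime import datetime, timedelta, timezone

MAX_LIFETIME = timedelta(hours=12)
REFRESH_MARGIN = timedelta(minutes=5)  # Assumption: choose a margin that suits your workload.


def latest_expiry(issued_at: datetime, session_ends_at: datetime) -> datetime:
    """Return 12 hours after issue or the session's end, whichever comes first."""
    return min(issued_at + MAX_LIFETIME, session_ends_at)


def needs_refresh(now: datetime, issued_at: datetime, session_ends_at: datetime) -> bool:
    """Report whether the token is within the refresh margin of its latest expiry."""
    return now >= latest_expiry(issued_at, session_ends_at) - REFRESH_MARGIN


# Hypothetical times: the AWS session ends one hour after the token is issued.
issued = datetime(2026, 1, 1, 9, 0, tzinfo=timezone.utc)
session_end = issued + timedelta(hours=1)
print(latest_expiry(issued, session_end).isoformat())  # 2026-01-01T10:00:00+00:00
```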

To use a bearer token:

<Steps>
  <Step title="Generate the token">
    Generate either type in the Amazon Bedrock console. You can also generate a short-term token with one of AWS’s token generator libraries. For instructions, see [API keys](https://docs.aws.amazon.com/bedrock/latest/userguide/api-keys.html) in the Amazon Bedrock User Guide.
  </Step>

  <Step title="Send the token">
    How you send the token depends on how you call the endpoint:

    * **With the SDK:** Set the `AWS_BEARER_TOKEN_BEDROCK` environment variable. For how the client finds credentials, see [Making your first request](https://platform.claude.com/docs/en/build-with-claude/claude-in-amazon-bedrock#making-your-first-request).
    * **With direct HTTP requests:** Instead of signing each request, pass the token in the `x-api-key` header or as `Authorization: Bearer <token>`. Leave out the request-signing parts, such as the `x-amz-security-token` header and cURL’s `--aws-sigv4` and `-u` options.
  </Step>
</Steps>
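
As a sketch of the direct HTTP path, this example sends the token in `x-api-key` with no request signing, using only the Python standard library. The URL, model ID, and `anthropic-version` value come from the cURL example on this page. The `build_request` helper and the 60-second timeout are assumptions.

```python
import json
import os
import urllib.request


def build_request(region: str, token: str, prompt: str) -> urllib.request.Request:
    """Build an unsigned Messages API request (hypothetical helper)."""
    body = {
        "model": "anthropic.claude-opus-5-5",
        "max_tokens": 1024,
        "messages": [{"role": "user", "content": prompt}],
    }
    return urllib.request.Request(
        f"https://bedrock-mantle.{region}.api.aws/anthropic/v1/messages",
        data=json.dumps(body).encode("utf-8"),
        headers={
            # The token replaces SigV4 signing, so there is no x-amz-security-token header.
            "x-api-key": token,
            "content-type": "application/json",
            "anthropic-version": "2026-10-21",
        },
        method="POST",
    )


# Send the request only when a token is present in the environment.
token = os.environ.get("AWS_BEARER_TOKEN_BEDROCK")
if token:
    request = build_request("us-east-1", token, "Hello, Claude")
    with urllib.request.urlopen(request, timeout=60) as response:  # Assumed timeout.
        message = json.load(response)
    print(next(b["text"] for b in message["content"] if b["type"] == "text"))
```

A short-term token works only in the region where you generated it, so pass that same region to `build_request`.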

#### Block long-term bearer tokens

An administrator can stop IAM users from calling Amazon Bedrock with long-term tokens. A token works on both Amazon Bedrock endpoints, and each endpoint has its own IAM action and condition key:

| Endpoint | Action to deny | Condition key |
| ----- | ----- | ----- |
| `bedrock-mantle` | `bedrock-mantle:CallWithBearerToken` | `bedrock-mantle:bearerTokenType` |
| `bedrock-runtime` | `bedrock:CallWithBearerToken` | `bedrock:bearerTokenType` |

Write a policy with one `Deny` statement for each endpoint. In each statement, set `Resource` to `*`, and add a `StringEquals` condition that matches when the endpoint’s condition key equals `LONG_TERM`.
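
A minimal sketch that generates such a policy from the actions and condition keys in the table. The variable names are illustrative. Compare the output with the AWS sample policy before you attach it.

```python
import json

# (action to deny, condition key) for each endpoint, copied from the table.
ENDPOINT_RULES = [
    ("bedrock-mantle:CallWithBearerToken", "bedrock-mantle:bearerTokenType"),
    ("bedrock:CallWithBearerToken", "bedrock:bearerTokenType"),
]

deny_long_term_policy = {
    "Version": "2012-10-17",
    "Statement": [
        {
            "Effect": "Deny",
            "Action": action,
            "Resource": "*",
            # The statement applies only when the token type is LONG_TERM.
            "Condition": {"StringEquals": {condition_key: "LONG_TERM"}},
        }
        for action, condition_key in ENDPOINT_RULES
    ],
}

print(json.dumps(deny_long_term_policy, indent=2))
```

Separate statements matter here: IAM requires every key in one condition block to match, so a single statement that listed both keys would apply only if both were present on the request.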

Where you attach the policy determines which tokens it blocks:

* **One IAM user:** It blocks that user’s tokens only. The Amazon Bedrock console creates a new IAM user for each long-term token, so the policy doesn’t cover tokens generated in the console later.
* **A member account in AWS Organizations:** As a service control policy (SCP), it blocks the tokens of every IAM user in the account, including new users.

The policy blocks the use of long-term tokens, not their generation. For a sample of this policy and for policies that control generation, see [Control permissions for generating and using Amazon Bedrock API keys](https://docs.aws.amazon.com/bedrock/latest/userguide/api-keys-permissions.html) in the Amazon Bedrock User Guide.

## Install an SDK

Each [client SDK](https://platform.claude.com/docs/en/cli-sdks-libraries/overview) below supports Claude in Amazon Bedrock through a Bedrock-specific package or module.

<Tabs>
  <Tab title="Python">
    ```bash
    pip install -U "anthropic[bedrock]"
    ```
  </Tab>

  <Tab title="TypeScript">
    ```bash
    npm install @anthropic-ai/bedrock-sdk
    ```
  </Tab>

  <Tab title="C#">
    ```bash
    dotnet add package Anthropic.Bedrock
    ```
  </Tab>

  <Tab title="Go">
    ```bash
    go get github.com/anthropics/anthropic-sdk-go/v2/bedrock
    ```
  </Tab>

  <Tab title="Java">
    <Tabs>
      <Tab title="Gradle">
        ```kotlin
        implementation("com.anthropic:anthropic-java:3.27.0")
        implementation("com.anthropic:anthropic-java-bedrock:3.27.0")
        ```
      </Tab>

      <Tab title="Maven">
        ```xml
        <dependency>
            <groupId>com.anthropic</groupId>
            <artifactId>anthropic-java</artifactId>
            <version>3.27.0</version>
        </dependency>
        <dependency>
            <groupId>com.anthropic</groupId>
            <artifactId>anthropic-java-bedrock</artifactId>
            <version>3.27.0</version>
        </dependency>
        ```
      </Tab>
    </Tabs>
  </Tab>

  <Tab title="PHP">
    ```bash
    composer require anthropic-ai/sdk aws/aws-sdk-php
    ```
  </Tab>

  <Tab title="Ruby">
    ```bash
    bundle add anthropic
    bundle add aws-sdk-core
    ```
  </Tab>

  <Tab title="Rust">
    ```bash
    cargo add anthropic --features bedrock
    cargo add tokio --features macros,rt-multi-thread
    ```
  </Tab>
</Tabs>

## Making your first request

The endpoint follows the pattern `https://bedrock-mantle.{region}.api.aws/anthropic/v1/messages`. It uses standard server-sent events (SSE) for streaming and the same request body shape as the Claude API.
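
If you stream over raw HTTP with `"stream": true` in the request body, you can read text out of the event stream line by line. This sketch assumes the Claude API’s `content_block_delta` and `text_delta` event shapes and one `data:` line per event. The `text_deltas` helper and the sample lines are hypothetical.

```python
import json
from collections.abc import Iterable, Iterator


def text_deltas(lines: Iterable[str]) -> Iterator[str]:
    """Yield text fragments from decoded SSE lines (hypothetical helper)."""
    for line in lines:
        # Skip "event:" lines and the blank lines that separate events.
        if not line.startswith("data:"):
            continue
        # Assumption: each event's JSON fits on a single data line.
        event = json.loads(line[len("data:"):])
        if event.get("type") != "content_block_delta":
            continue
        delta = event["delta"]
        if delta.get("type") == "text_delta":
            yield delta["text"]


# Made-up sample lines, not a captured response.
sample = [
    "event: content_block_delta",
    'data: {"type": "content_block_delta", "index": 0, "delta": {"type": "text_delta", "text": "Hello"}}',
    "",
    "event: content_block_delta",
    'data: {"type": "content_block_delta", "index": 0, "delta": {"type": "text_delta", "text": ", world"}}',
    "",
    "event: message_stop",
    'data: {"type": "message_stop"}',
]
print("".join(text_deltas(sample)))  # Hello, world
```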

Pass the region when you create the client, or set the `AWS_REGION` environment variable. If you do neither, every SDK except Java tries `AWS_DEFAULT_REGION`. The Java SDK reads the environment only when you call `BedrockMantleBackend.fromEnv()`, which uses the [default AWS Region provider chain](https://docs.aws.amazon.com/sdk-for-java/latest/developer-guide/region-selection.html). That chain also checks your AWS config file and EC2 instance metadata.

For credentials, the client uses what you pass when you create it. Otherwise, the `AWS_BEARER_TOKEN_BEDROCK` environment variable takes priority over the client’s AWS credential chain, which includes the `AWS_ACCESS_KEY_ID`, `AWS_SECRET_ACCESS_KEY`, and `AWS_SESSION_TOKEN` environment variables.
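
The lookup order for every SDK except Java can be modeled as follows. This is a sketch of the described behavior, not SDK source code. It assumes that a region passed to the client wins over `AWS_REGION`, and both helper names are hypothetical.

```python
from collections.abc import Mapping
from typing import Optional


def resolve_region(explicit: Optional[str], env: Mapping) -> str:
    """Model the region lookup (hypothetical helper)."""
    # Assumption: an explicit region takes priority over both variables.
    region = explicit or env.get("AWS_REGION") or env.get("AWS_DEFAULT_REGION")
    if not region:
        raise ValueError("no region configured")
    return region


def credential_source(has_explicit: bool, env: Mapping) -> str:
    """Name the credential source the client would use (hypothetical helper)."""
    if has_explicit:
        return "explicit"
    if env.get("AWS_BEARER_TOKEN_BEDROCK"):
        return "bearer token"
    return "AWS credential chain"


env = {
    "AWS_DEFAULT_REGION": "us-west-2",
    "AWS_BEARER_TOKEN_BEDROCK": "example-token",
    "AWS_ACCESS_KEY_ID": "example-key-id",
}
print(resolve_region(None, env))      # us-west-2
print(credential_source(False, env))  # bearer token
```

In this example, the bearer token wins even though an access key is set. Unset `AWS_BEARER_TOKEN_BEDROCK` if you want the client to use the AWS credential chain.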

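The following examples send one message to Claude Opus 5.5 in `us-east-1`. The Java example reads its region from the environment instead.

<Tabs>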
  <Tab title="cURL">
    ```bash
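    # --aws-sigv4 requires cURL 7.75.0 or later.
    # The x-amz-security-token header applies only to temporary credentials.
    curl https://bedrock-mantle.us-east-1.api.aws/anthropic/v1/messages \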
      --aws-sigv4 "aws:amz:us-east-1:bedrock-mantle" \
      -u "$AWS_ACCESS_KEY_ID:$AWS_SECRET_ACCESS_KEY" \
      -H "x-amz-security-token: $AWS_SESSION_TOKEN" \
      -H "content-type: application/json" \
      -H "anthropic-version: 2026-10-21" \
      -d '{
        "model": "anthropic.claude-opus-5-5",
        "max_tokens": 1024,
        "messages": [
          {"role": "user", "content": "Hello, Claude"}
        ]
      }'
    ```
  </Tab>

  <Tab title="CLI">
    The `ant` CLI doesn’t sign requests for the `bedrock-mantle` endpoint. Use cURL or the SDK. To call the `bedrock-runtime` endpoint from the CLI, see [Making requests](https://platform.claude.com/docs/en/build-with-claude/claude-on-amazon-bedrock-legacy#making-requests) on that endpoint’s page.
  </Tab>

  <Tab title="Python">
    ```python
    from anthropic import AnthropicBedrockMantle

    client = AnthropicBedrockMantle(aws_region="us-east-1")

    message = client.messages.create(
        model="anthropic.claude-opus-5-5",
        max_tokens=1024,
        messages=[{"role": "user", "content": "Hello, Claude"}],
    )

    print(next(block.text for block in message.content if block.type == "text"))
    ```
  </Tab>

  <Tab title="TypeScript">
    ```typescript
    import { AnthropicBedrockMantle } from "@anthropic-ai/bedrock-sdk";

    const client = new AnthropicBedrockMantle({
      awsRegion: "us-east-1"
    });

    const message = await client.messages.create({
      model: "anthropic.claude-opus-5-5",
      max_tokens: 1024,
      messages: [{ role: "user", content: "Hello, Claude" }]
    });

    const textBlock = message.content.find((block) => block.type === "text");
    if (textBlock) {
      console.log(textBlock.text);
    }
    ```
  </Tab>

  <Tab title="C#">
    ```csharp
    using Anthropic.Bedrock;
    using Anthropic.Models.Messages;

    var client = new AnthropicBedrockMantleClient(new() { AwsRegion = "us-east-1" });

    var message = await client.Messages.Create(new()
    {
        Model = "anthropic.claude-opus-5-5",
        MaxTokens = 1024,
        Messages = [new UserMessageParam { Content = "Hello, Claude" }],
    });

    foreach (var item in message.Content)
    {
        if (item.Value is TextBlock block)
        {
            Console.WriteLine(block.Text);
            break;
        }
    }
    ```
  </Tab>

  <Tab title="Go">
    ```go
    package main

    import (
    	"context"
    	"fmt"

    	"github.com/anthropics/anthropic-sdk-go/v2"
    	"github.com/anthropics/anthropic-sdk-go/v2/bedrock"
    )

    func main() {
    	client, err := bedrock.NewMantleClient(
    		context.Background(),
    		bedrock.MantleClientConfig{AWSRegion: "us-east-1"},
    	)
    	if err != nil {
    		panic(err)
    	}

    	message, err := client.Messages.New(context.Background(), anthropic.MessageNewParams{
    		Model:     "anthropic.claude-opus-5-5",
    		MaxTokens: 1024,
    		Messages: []anthropic.MessageParam{
    			anthropic.NewUserMessage(anthropic.NewTextBlock("Hello, Claude")),
    		},
    	})
    	if err != nil {
    		panic(err)
    	}

    	for _, block := range message.Content {
    		if textBlock, ok := block.AsAny().(anthropic.TextBlock); ok {
    			fmt.Println(textBlock.Text)
    			break
    		}
    	}
    }
    ```
  </Tab>

  <Tab title="Java">
    ```java
    import com.anthropic.bedrock.backends.BedrockMantleBackend;
    import com.anthropic.client.AnthropicClient;
    import com.anthropic.client.okhttp.AnthropicOkHttpClient;
    import com.anthropic.models.messages.ContentBlock;
    import com.anthropic.models.messages.Message;
    import com.anthropic.models.messages.MessageCreateParams;

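    // The instance main method and IO.println require Java 25 or later.
    void main() {
        // fromEnv() finds the region through the default AWS Region provider chain.
        AnthropicClient client = AnthropicOkHttpClient.builder()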
            .backend(BedrockMantleBackend.fromEnv())
            .build();

        Message message = client.messages().create(
            MessageCreateParams.builder()
                .model("anthropic.claude-opus-5-5")
                .maxTokens(1024)
                .addUserMessage("Hello, Claude")
                .build()
        );

        message.content().stream()
            .filter(ContentBlock::isText)
            .findFirst()
            .ifPresent(block -> IO.println(block.asText().text()));
    }
    ```
  </Tab>

  <Tab title="PHP">
    ```php
    <?php

    require __DIR__ . '/vendor/autoload.php';

    use Anthropic\Bedrock\MantleClient;

    $client = new MantleClient(awsRegion: 'us-east-1');

    $message = $client->messages->create(
        model: 'anthropic.claude-opus-5-5',
        maxTokens: 1024,
        messages: [
            ['role' => 'user', 'content' => 'Hello, Claude'],
        ],
    );

    // array_find() requires PHP 8.4 or later.
    echo array_find($message->content, fn ($block) => $block->type === 'text')->text;
    ```
  </Tab>

  <Tab title="Ruby">
    ```ruby
    require "anthropic"

    client = Anthropic::BedrockMantleClient.new(aws_region: "us-east-1")

    message = client.messages.create(
      model: "anthropic.claude-opus-5-5",
      max_tokens: 1024,
      messages: [{role: "user", content: "Hello, Claude"}]
    )

    text_block = message.content.grep(Anthropic::Models::TextBlock).first
    puts text_block.text if text_block
    ```
  </Tab>

  <Tab title="Rust">
    ```rust
    use anthropic::{
        platforms::bedrock_mantle,
        types::messages::{MessageCreateParams, MessageParam},
    };

    #[tokio::main]
    async fn main() -> Result<(), Box<dyn std::error::Error>> {
        let client = bedrock_mantle::ClientBuilder::from_env()
            .region("us-east-1")
            .build()?;

        let question = MessageParam::user("Hello, Claude");
        let params = MessageCreateParams::new("anthropic.claude-opus-5-5", [question], 1024);
        let message = client.messages().create(params).await?;
        println!("{}", message.text());
        Ok(())
    }
    ```
  </Tab>
</Tabs>

<Tip>
  With the SDK, you can also create the standard client: set its base URL to `https://bedrock-mantle.{region}.api.aws/anthropic` and pass your bearer token as the API key. This path supports bearer-token authentication only. To sign with SigV4, the SDK requires the Bedrock Mantle client.

  | SDK | Standard client | Base URL option | API key option | Bedrock Mantle client (SigV4) |
  | ----- | ----- | ----- | ----- | ----- |
  | Python | `Anthropic` | `base_url` | `api_key` | `AnthropicBedrockMantle` |
  | TypeScript | `Anthropic` | `baseURL` | `apiKey` | `AnthropicBedrockMantle` |
  | C# | `AnthropicClient` | `BaseUrl` | `ApiKey` | `AnthropicBedrockMantleClient` |
  | Go | `anthropic.NewClient()` | `option.WithBaseURL()` | `option.WithAPIKey()` | `bedrock.NewMantleClient()` |
  | Java | `AnthropicOkHttpClient.builder()` | `.baseUrl()` | `.apiKey()` | `BedrockMantleBackend` |
  | PHP | `Anthropic\Client` | `baseUrl` | `apiKey` | `MantleClient` |
  | Ruby | `Anthropic::Client` | `base_url` | `api_key` | `Anthropic::BedrockMantleClient` |
  | Rust | `Client::builder()` | `.base_url()` | `.api_key()` | `bedrock_mantle::Client` |
</Tip>
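
In Python, the standard-client path might look like this sketch. It assumes the `anthropic` package is installed and reads the token from `AWS_BEARER_TOKEN_BEDROCK`. The `standard_client_options` helper is hypothetical.

```python
import os


def standard_client_options(region: str, token: str) -> dict:
    """Build keyword arguments for the standard client (hypothetical helper)."""
    return {
        # The base URL ends at /anthropic; the SDK appends /v1/messages.
        "base_url": f"https://bedrock-mantle.{region}.api.aws/anthropic",
        "api_key": token,
    }


# Call the endpoint only when a token is present in the environment.
token = os.environ.get("AWS_BEARER_TOKEN_BEDROCK")
if token:
    from anthropic import Anthropic  # Assumes the anthropic package is installed.

    client = Anthropic(**standard_client_options("us-east-1", token))
    message = client.messages.create(
        model="anthropic.claude-opus-5-5",
        max_tokens=1024,
        messages=[{"role": "user", "content": "Hello, Claude"}],
    )
    print(next(block.text for block in message.content if block.type == "text"))
```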

## Supported models

Model IDs in Claude in Amazon Bedrock carry an `anthropic.` provider prefix. For model capabilities and behaviors, see [Models overview](https://platform.claude.com/docs/en/models/overview).

| Model | Model ID | Access |
| :---- | :---- | :---- |
| Claude Fable 5.1 | `anthropic.claude-fable-5-1` | Open |
| Claude Mythos 5.1 ([limited availability](https://support.claude.com/articles/14604842)) | `anthropic.claude-mythos-5-1` | Active (verification required) |
| Claude Fable 5 | `anthropic.claude-fable-5` | Open |
| Claude Mythos 5 ([limited availability](https://support.claude.com/articles/14604842)) | `anthropic.claude-mythos-5` | Active (verification required) |
| Claude Opus 5.5 | `anthropic.claude-opus-5-5` | [See Access](https://platform.claude.com/docs/en/build-with-claude/claude-in-amazon-bedrock#access) |
| Claude Opus 5 | `anthropic.claude-opus-5` | [See Access](https://platform.claude.com/docs/en/build-with-claude/claude-in-amazon-bedrock#access) |
| Claude Opus 4.8 | `anthropic.claude-opus-4-8` | Open |
| Claude Opus 4.7 | `anthropic.claude-opus-4-7` | Open |
| Claude Sonnet 5.5 | `anthropic.claude-sonnet-5-5` | [See Access](https://platform.claude.com/docs/en/build-with-claude/claude-in-amazon-bedrock#access) |
| Claude Sonnet 5 | `anthropic.claude-sonnet-5` | Open |
| Claude Haiku 5.5 | `anthropic.claude-haiku-5-5` | [See Access](https://platform.claude.com/docs/en/build-with-claude/claude-in-amazon-bedrock#access) |
| Claude Haiku 4.5 | `anthropic.claude-haiku-4-5` | Open |

If the table doesn’t list your model, check the [models on the `bedrock-runtime` endpoint](https://platform.claude.com/docs/en/build-with-claude/claude-on-amazon-bedrock-legacy#api-model-ids). For example, Amazon Bedrock serves Claude Fable 5.2 and Claude Mythos 5.2 on that endpoint only. To see which endpoint serves each model, see [Endpoint availability by models](https://docs.aws.amazon.com/bedrock/latest/userguide/models-endpoint-availability.html) in the AWS documentation.
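
If your code stores model names without the provider prefix, a small helper can add it. This sketch assumes that your stored name matches the part of the table’s model ID after `anthropic.`, and it doesn’t check that the endpoint serves the model. The `mantle_model_id` helper is hypothetical.

```python
PREFIX = "anthropic."


def mantle_model_id(name: str) -> str:
    """Add the provider prefix unless it's already there (hypothetical helper)."""
    # Assumption: name matches the table's model ID apart from the prefix.
    return name if name.startswith(PREFIX) else PREFIX + name


print(mantle_model_id("claude-haiku-4-5"))  # anthropic.claude-haiku-4-5
```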

Use the latest version of Claude Code with Claude in Amazon Bedrock. To upgrade, run `claude update`.

To have Claude Code migrate your code to a newer model, enter this prompt:

```text
/claude-api migrate this project to the latest Claude Opus model
```

## Feature support

To check a feature that isn’t listed here, find it in [Features overview](https://platform.claude.com/docs/en/build-with-claude/overview) and read the Availability section on its page. That section refers to this endpoint as **Amazon Bedrock**.

### Supported feature highlights

* [Messages API](https://platform.claude.com/docs/en/api/messages/create) (`/anthropic/v1/messages`)
* [Prompt caching](https://platform.claude.com/docs/en/build-with-claude/prompt-caching)
* [Thinking](https://platform.claude.com/docs/en/build-with-claude/thinking)
* [Tool use](https://platform.claude.com/docs/en/agents-and-tools/tool-use/overview), including the [Bash tool](https://platform.claude.com/docs/en/agents-and-tools/tool-use/bash-tool), [Browser use tool](https://platform.claude.com/docs/en/agents-and-tools/tool-use/browser-use-tool), [Computer use tool](https://platform.claude.com/docs/en/agents-and-tools/tool-use/computer-use-tool), [Memory tool](https://platform.claude.com/docs/en/agents-and-tools/tool-use/memory-tool), and [Text editor tool](https://platform.claude.com/docs/en/agents-and-tools/tool-use/text-editor-tool)
* [Citations](https://platform.claude.com/docs/en/build-with-claude/citations)
* [Structured outputs](https://platform.claude.com/docs/en/build-with-claude/structured-outputs)
* [Resumable Messages](https://platform.claude.com/docs/en/build-with-claude/resumption), in beta

### Claude Managed Agents

Claude Managed Agents is available on Amazon Bedrock, with its own client and setup. For the client, the setup, and the permission policy defaults, see [Claude Managed Agents for Amazon Bedrock](https://platform.claude.com/docs/en/managed-agents/amazon-bedrock).

The table under [Regions](https://platform.claude.com/docs/en/build-with-claude/claude-in-amazon-bedrock#regions) covers the Messages API. The same section lists the AWS regions where Claude Managed Agents is available.

### Features not supported

On `bedrock-mantle`, these features are not available:

* Input sources (URL sources for images and documents, Files API)
* Server-side tools (code execution, web search, web fetch, advisor)
* Agent infrastructure ([Agent Skills](https://platform.claude.com/docs/en/agents-and-tools/agent-skills/overview), [MCP connector](https://platform.claude.com/docs/en/agents-and-tools/mcp-connector), programmatic tool calling)
* API endpoints (Message Batches, Models, Admin, Compliance, Usage and Cost)
* Server-side fallback (the [`fallbacks` parameter](https://platform.claude.com/docs/en/build-with-claude/refusals-and-fallback/server-side-fallback); use the [client-side fallback](https://platform.claude.com/docs/en/build-with-claude/refusals-and-fallback/client-side-fallback) pattern instead)

This list doesn’t cover Claude Managed Agents, which has its own endpoint. For what is not available there, see [what differs for Claude Managed Agents on Amazon Bedrock](https://platform.claude.com/docs/en/managed-agents/amazon-bedrock#what-differs-from-the-other-guides).
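
Because URL sources and the Files API aren’t available, one workaround is to send image bytes inline. This sketch builds the Messages API’s base64 image block and assumes that `bedrock-mantle` accepts base64 sources. The `inline_image_block` helper and the sample bytes are hypothetical.

```python
import base64


def inline_image_block(data: bytes, media_type: str) -> dict:
    """Wrap image bytes in a base64 content block (hypothetical helper)."""
    return {
        "type": "image",
        "source": {
            # Assumption: bedrock-mantle accepts base64 sources.
            "type": "base64",
            "media_type": media_type,
            "data": base64.standard_b64encode(data).decode("ascii"),
        },
    }


# Placeholder bytes, not a real image: read your own file in binary mode.
image_bytes = b"example"
user_message = {
    "role": "user",
    "content": [
        inline_image_block(image_bytes, "image/png"),
        {"type": "text", "text": "Describe this image."},
    ],
}
print(user_message["content"][0]["source"]["media_type"])  # image/png
```

If the image lives at a URL, download it in your own code first, then pass the bytes.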

## Regions

Claude in Amazon Bedrock is available in the AWS regions listed in this section’s table. Amazon Bedrock offers two endpoint types:

* **Global:** dynamic routing across all available regions for maximum availability. No pricing premium.
* **Regional:** the endpoint resolves to the single AWS region you specify, for data-residency requirements. Regional endpoints carry a 10 percent pricing premium over global endpoints. To route across multiple regions within a geography, use an [inference profile](https://docs.aws.amazon.com/bedrock/latest/userguide/cross-region-inference.html) (US, EU, JP, or AU). Regions marked **In-region only** in the table support direct single-region routing without an inference profile.
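
To estimate the effect of the regional premium, multiply the global cost by 1.10. In this sketch, the cost figure and the `regional_cost` helper are hypothetical and don’t reflect real prices.

```python
from decimal import Decimal

REGIONAL_MULTIPLIER = Decimal("1.10")  # 10 percent over global pricing.


def regional_cost(global_cost: Decimal) -> Decimal:
    """Apply the regional premium and round to cents (hypothetical helper)."""
    return (global_cost * REGIONAL_MULTIPLIER).quantize(Decimal("0.01"))


# Hypothetical spend on the global endpoint, not a real price.
print(regional_cost(Decimal("100.00")))  # 110.00
```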

The global endpoint is available for Claude Fable 5.1, Claude Fable 5, Claude Opus 5.5, Claude Opus 5, Claude Opus 4.8, Claude Opus 4.7, Claude Sonnet 5.5, Claude Sonnet 5, Claude Haiku 5.5, and Claude Haiku 4.5.

| AWS region | Location | Endpoint types |
| ----- | ----- | ----- |
| `af-south-1` | Africa (Cape Town) | Global |
| `ap-northeast-1` | Asia Pacific (Tokyo) | Global, JP, In-region only |
| `ap-northeast-2` | Asia Pacific (Seoul) | Global |
| `ap-northeast-3` | Asia Pacific (Osaka) | Global, JP |
| `ap-south-1` | Asia Pacific (Mumbai) | Global |
| `ap-south-2` | Asia Pacific (Hyderabad) | Global |
| `ap-southeast-1` | Asia Pacific (Singapore) | Global |
| `ap-southeast-2` | Asia Pacific (Sydney) | Global, AU |
| `ap-southeast-3` | Asia Pacific (Jakarta) | Global |
| `ap-southeast-4` | Asia Pacific (Melbourne) | Global, AU, In-region only |
| `ca-central-1` | Canada (Central) | Global, US |
| `ca-west-1` | Canada West (Calgary) | Global |
| `eu-central-1` | Europe (Frankfurt) | Global, EU |
| `eu-central-2` | Europe (Zurich) | Global, EU |
| `eu-north-1` | Europe (Stockholm) | Global, EU, In-region only |
| `eu-south-1` | Europe (Milan) | Global, EU |
| `eu-south-2` | Europe (Spain) | Global, EU |
| `eu-west-1` | Europe (Ireland) | Global, EU, In-region only |
| `eu-west-2` | Europe (London) | Global, EU |
| `eu-west-3` | Europe (Paris) | Global, EU |
| `il-central-1` | Israel (Tel Aviv) | Global |
| `me-central-1` | Middle East (UAE) | Global |
| `sa-east-1` | South America (São Paulo) | Global |
| `us-east-1` | US East (N. Virginia) | Global, US, In-region only |
| `us-east-2` | US East (Ohio) | Global, US, In-region only |
| `us-west-1` | US West (N. California) | Global, US |
| `us-west-2` | US West (Oregon) | Global, US, In-region only |

Claude Managed Agents is available in these AWS regions:

* `ap-northeast-1`
* `ap-northeast-2`
* `ap-south-1`
* `ap-southeast-1`
* `ap-southeast-2`
* `ca-central-1`
* `eu-central-1`
* `eu-north-1`
* `eu-west-1`
* `eu-west-2`
* `sa-east-1`
* `us-east-1`
* `us-east-2`
* `us-west-2`

## Quotas

The default quota is 2 million input tokens per minute (TPM). You can request up to 5 million input TPM and 500,000 output TPM without additional Anthropic approval. AWS enforces requests-per-minute (RPM) limits on the Bedrock side; contact AWS Support for RPM adjustments.
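
To see roughly how many requests fit in a token quota, divide each TPM limit by your average tokens per request and take the smaller result. In this sketch, the average request sizes and the `requests_per_minute` helper are hypothetical, and AWS’s RPM limit can cap throughput further.

```python
from typing import Optional


def requests_per_minute(
    input_tpm: int,
    avg_input: int,
    output_tpm: Optional[int] = None,
    avg_output: Optional[int] = None,
) -> int:
    """Estimate the request rate that the token quotas allow (hypothetical helper)."""
    rate = input_tpm // avg_input
    if output_tpm is not None and avg_output:
        # The tighter of the two quotas sets the rate.
        rate = min(rate, output_tpm // avg_output)
    return rate


# Hypothetical averages: 8,000 input tokens and 1,000 output tokens per request.
print(requests_per_minute(2_000_000, 8_000))                  # 250
print(requests_per_minute(5_000_000, 8_000, 500_000, 1_000))  # 500
```

In the second case, the input quota alone would allow 625 requests per minute, so the output quota is the limit.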

## Data retention

Amazon Bedrock governs data handling for Claude in Amazon Bedrock. For details, see [Data protection in Amazon Bedrock](https://docs.aws.amazon.com/bedrock/latest/userguide/data-protection.html).

## Monitoring and logging

Claude in Amazon Bedrock emits logs to both Amazon CloudWatch and AWS CloudTrail. Anthropic recommends retaining activity logs for at least a rolling 30 days to understand usage patterns and investigate potential issues.
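
One way to check the CloudWatch side is to list log groups whose retention is shorter than 30 days. This sketch assumes that your activity logs land in CloudWatch Logs log groups and that you pass in a boto3 `logs` client. The helper name and the log group prefix are hypothetical.

```python
from collections.abc import Iterator


def short_retention_groups(logs_client, prefix: str, minimum_days: int = 30) -> Iterator[tuple]:
    """Yield (name, days) for log groups kept for less than minimum_days (hypothetical helper)."""
    # Assumption: logs_client is a boto3 CloudWatch Logs client.
    paginator = logs_client.get_paginator("describe_log_groups")
    for page in paginator.paginate(logGroupNamePrefix=prefix):
        for group in page["logGroups"]:
            days = group.get("retentionInDays")
            # No retentionInDays value means the group never expires events.
            if days is not None and days < minimum_days:
                yield group["logGroupName"], days
```

For example, call `list(short_retention_groups(boto3.client("logs"), "/example/prefix"))` with your own prefix.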

## Support

For support, contact AWS Support or your AWS account team. Include your AWS account ID and the `request-id` from any failed API responses.
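
If you call the endpoint over raw HTTP, you can capture these details when a request fails. This sketch assumes that `request-id` arrives as a response header. The `support_details` helper, the account ID, and the simulated error are hypothetical.

```python
import urllib.error
from email.message import Message


def support_details(error: urllib.error.HTTPError, account_id: str) -> str:
    """Format the details to send to AWS Support (hypothetical helper)."""
    # Assumption: the endpoint returns request-id as a response header.
    request_id = error.headers.get("request-id", "not returned")
    return f"account={account_id} status={error.code} request-id={request_id}"


# Simulated failure with placeholder values.
headers = Message()
headers["request-id"] = "req_example"
error = urllib.error.HTTPError("https://example.invalid", 429, "Too Many Requests", headers, None)
print(support_details(error, "111122223333"))
# account=111122223333 status=429 request-id=req_example
```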