---
title: Claude in Microsoft Foundry
url: https://platform.claude.com/docs/en/build-with-claude/claude-in-microsoft-foundry
description: Access Claude models through Microsoft Foundry with Azure-native endpoints and authentication.
---

This guide shows you how to set up Claude in Microsoft Foundry and call it with one of Anthropic’s client SDKs or direct HTTP requests. You pay for Claude usage through the Azure Marketplace and manage costs through your Azure subscription. [API model IDs and deployments](https://platform.claude.com/docs/en/build-with-claude/claude-in-microsoft-foundry#api-model-ids-and-deployments) lists the available models. Features such as the [1M-token context window](https://platform.claude.com/docs/en/build-with-claude/context-windows) are also available.

In Foundry resources, Claude is available in the Global Standard and US Data Zone Standard deployment types. Usage is billed in Claude Consumption Units through the Azure Marketplace. For details, see [Claude in Microsoft Foundry pricing](https://platform.claude.com/docs/en/about-claude/pricing#claude-in-microsoft-foundry-pricing).

## Hosting options

Claude models in Microsoft Foundry are available in two hosting options. You choose the hosting option when you configure the deployment.

|  | Hosted on Azure | Hosted on Anthropic |
| ----- | ----- | ----- |
| Where inference runs | Anthropic-operated service running on Azure infrastructure | Anthropic-operated service running on Anthropic infrastructure |
| Model availability | [Some Opus, Sonnet, and Haiku models](https://platform.claude.com/docs/en/build-with-claude/claude-in-microsoft-foundry#api-model-ids-and-deployments) | [All Claude models available on Microsoft Foundry](https://platform.claude.com/docs/en/build-with-claude/claude-in-microsoft-foundry#api-model-ids-and-deployments) |
| Deployment types | Global Standard, US Data Zone Standard | Global Standard |
| Recommended for | Most workloads | Workloads that need [models hosted only on Anthropic](https://platform.claude.com/docs/en/build-with-claude/claude-in-microsoft-foundry#api-model-ids-and-deployments) or [features available only when hosted on Anthropic](https://platform.claude.com/docs/en/build-with-claude/claude-in-microsoft-foundry#additional-features-not-supported-when-hosted-on-azure) |

For deployments hosted on Azure, Anthropic processes prompts and completions on Azure infrastructure and stores retained content there. Retained content includes content flagged by Anthropic’s safety systems for Anthropic to review. Operational data that contains no prompts or completions is stored on Anthropic’s systems outside Azure. Examples include safety classifier scores, identifiers, and usage and billing data.

<Note>
  Anthropic acts as an independent processor for Microsoft. Customers using Claude through Microsoft Foundry are subject to Anthropic’s [data use terms](https://www.anthropic.com/legal). Anthropic provides its safety and data commitments.
</Note>

If you have data retention or HIPAA requirements, see [Data handling on Claude in Microsoft Foundry](https://platform.claude.com/docs/en/manage-claude/microsoft-foundry-data-handling) before you send data.

## Prerequisites

Before you start, ensure you have:

* An active Azure subscription
* Access to the [Foundry portal](https://ai.azure.com/)
* An Azure role-based access control (RBAC) role, such as **Foundry User** or **Cognitive Services User**, for the Foundry resource that you create in [Provisioning](https://platform.claude.com/docs/en/build-with-claude/claude-in-microsoft-foundry#provisioning)
* Optional: the [Azure CLI](https://learn.microsoft.com/en-us/cli/azure/install-azure-cli) to get [Microsoft Entra ID](https://platform.claude.com/docs/en/build-with-claude/claude-in-microsoft-foundry#microsoft-entra-authentication) tokens with `az account get-access-token`

## Install an SDK

Anthropic’s [client SDKs](https://platform.claude.com/docs/en/cli-sdks-libraries/overview) support Foundry through a platform-specific package or client class. The examples on this page also show requests with cURL and the `ant` CLI. To set up the CLI, see [CLI quickstart](https://platform.claude.com/docs/en/cli-sdks-libraries/cli/quickstart).

<Tabs>
  <Tab title="Python">
    ```bash
    pip install -U "anthropic"

    # For Entra ID authentication, also install the Azure Identity library
    pip install azure-identity
    ```
  </Tab>

  <Tab title="TypeScript">
    ```bash
    npm install @anthropic-ai/foundry-sdk

    # For Entra ID authentication, also install the Azure Identity library
    npm install @azure/identity
    ```
  </Tab>

  <Tab title="C#">
    ```bash
    dotnet add package Anthropic.Foundry
    ```
  </Tab>

  <Tab title="Go">
    ```bash
    go get github.com/anthropics/anthropic-sdk-go/v2/foundry

    # For Entra ID authentication, also install the Azure Identity library
    go get github.com/Azure/azure-sdk-for-go/sdk/azidentity
    ```
  </Tab>

  <Tab title="Java">
    <Tabs>
      <Tab title="Gradle">
        ```kotlin
        implementation("com.anthropic:anthropic-java:3.27.0")
        implementation("com.anthropic:anthropic-java-foundry:3.27.0")
        ```
      </Tab>

      <Tab title="Maven">
        ```xml
        <dependency>
            <groupId>com.anthropic</groupId>
            <artifactId>anthropic-java</artifactId>
            <version>3.27.0</version>
        </dependency>
        <dependency>
            <groupId>com.anthropic</groupId>
            <artifactId>anthropic-java-foundry</artifactId>
            <version>3.27.0</version>
        </dependency>
        ```
      </Tab>
    </Tabs>

    For Entra ID authentication, also add the Azure Identity library (`com.azure:azure-identity`) to your build, at the latest version on [Maven Central](https://central.sonatype.com/artifact/com.azure/azure-identity).
  </Tab>

  <Tab title="PHP">
    ```bash
    composer require "anthropic-ai/sdk" "guzzlehttp/guzzle:^7"
    ```
  </Tab>

  <Tab title="Ruby">
    ```bash
    bundle add anthropic
    ```

    For Entra ID authentication, you pass the client a token provider. The provider in [Microsoft Entra authentication](https://platform.claude.com/docs/en/build-with-claude/claude-in-microsoft-foundry#microsoft-entra-authentication) gets its tokens from the [Azure CLI](https://learn.microsoft.com/en-us/cli/azure/install-azure-cli), so install the Azure CLI to use that provider.
  </Tab>

  <Tab title="Rust">
    ```bash
    cargo add anthropic --features foundry
    cargo add tokio --features macros,rt-multi-thread

    # For Entra ID authentication, also install the Azure Identity library and anyhow
    cargo add anyhow azure_core azure_identity
    ```
  </Tab>
</Tabs>

## Provisioning

Foundry uses a two-level hierarchy: **resources** contain your security and billing configuration, and **deployments** are the model instances you call through the API. Create a Foundry resource first, then create one or more Claude deployments within it.

### Provisioning Foundry resources

To provision your resource:

1. Navigate to the [Foundry portal](https://ai.azure.com/).
2. Create or select a Foundry resource in an [Azure region where your model is available](https://learn.microsoft.com/en-us/azure/foundry/foundry-models/how-to/use-foundry-models-claude). You can follow Microsoft’s [instructions for creating a Foundry resource](https://learn.microsoft.com/en-us/azure/ai-services/multi-service-resource?pivots=azportal) or [create a Foundry project](https://learn.microsoft.com/en-us/azure/foundry/how-to/create-projects), which creates a resource for you.
3. Note your resource name, which is `{resource}` in API endpoints such as `https://{resource}.services.ai.azure.com/anthropic/v1/*`.
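
If you call the API over plain HTTP, the resource name is the only part of the host that changes. The following minimal sketch builds an endpoint URL from it. The `foundry_url` helper and its check for a pasted host name are hypothetical and not part of any SDK.

```python
def foundry_url(resource: str, path: str = "messages") -> str:
    """Hypothetical helper: build a Foundry endpoint URL from a resource name."""
    # Illustrative guard: catch a full host name or URL passed by mistake.
    if not resource or "." in resource or "/" in resource:
        raise ValueError("Pass the resource name only, not a host name or URL")
    return f"https://{resource}.services.ai.azure.com/anthropic/v1/{path.lstrip('/')}"


print(foundry_url("example-resource"))
# https://example-resource.services.ai.azure.com/anthropic/v1/messages
```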

To restrict network access, you can [add your resource to a private network](https://learn.microsoft.com/en-us/azure/foundry/how-to/configure-private-link) (Azure Virtual Network).

### Creating Foundry deployments

After creating your resource, deploy a Claude model to make it available for API calls.

Before you deploy Claude Opus 5.6, check its [data retention requirement](https://platform.claude.com/docs/en/build-with-claude/claude-in-microsoft-foundry#models-that-require-data-retention). That model is [hosted on Anthropic](https://platform.claude.com/docs/en/build-with-claude/claude-in-microsoft-foundry#hosting-options) only. If you need Azure hosting or a US Data Zone deployment, choose a [model hosted on Azure](https://platform.claude.com/docs/en/build-with-claude/claude-in-microsoft-foundry#api-model-ids-and-deployments).

To deploy a model in the new Foundry portal (the **New Foundry** toggle is on), follow these steps:

1. Sign in to the Foundry portal. From the portal homepage, select **Discover** in the upper-right navigation, then **Models** in the left pane to open the model catalog.

2. Search for and select a Claude model (for example, `claude-opus-5-6`). Each model appears once in the catalog regardless of how many hosting options it supports.

3. On the model card, select **Deploy**, then **Custom settings** to open the deployment settings pane. If you select **Default settings** instead, the deployment is automatically configured as Hosted on Azure for models available in both hosting options.

4. On your first Claude deployment, review the Azure Marketplace terms, select an industry, and select **Agree and Proceed** to accept the terms and subscribe to the Azure Marketplace offer.

5. Configure the deployment:

   * **Deployment name:** Defaults to the model ID, but you can customize it (for example, `my-claude-deployment`). The deployment name cannot be changed after creation.
   * **Model version:** This setting determines the [hosting option](https://platform.claude.com/docs/en/build-with-claude/claude-in-microsoft-foundry#hosting-options). Expand **Model version settings**, open the **Model version** dropdown menu, and select the version labeled with the hosting option that you want.
   * **Region scope:** Select **Global**, or **Data Zone** if the deployment is hosted on Azure. **Data Zone** creates a US Data Zone Standard deployment, which keeps inference within the United States. For pricing, see [Inference geography](https://platform.claude.com/docs/en/about-claude/pricing#foundry-inference-geography).

6. Select **Deploy** and wait for provisioning to complete.

7. After the deployment completes, select **Build** in the upper-right navigation, then **Models** in the left pane, and open your deployment. The **Details** tab shows the **Target URI** (your endpoint URL) and **Key** (your API key).

If the **New Foundry** toggle is off, you are in the classic portal layout. There, open **Model catalog** in the left pane to find and deploy a model, and open **Models + endpoints** (under **My assets**) to view your deployments and their endpoint details.
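
The hosting option and region scope together determine the deployment type, and **Data Zone** is valid only when the deployment is hosted on Azure. The following sketch expresses those rules as a lookup. The `deployment_type` helper and the `"azure"` and `"anthropic"` labels are hypothetical, not Foundry settings.

```python
# Hypothetical lookup: (hosting option, region scope) -> deployment type.
DEPLOYMENT_TYPES = {
    ("azure", "Global"): "Global Standard",
    ("azure", "Data Zone"): "US Data Zone Standard",
    ("anthropic", "Global"): "Global Standard",
    # No ("anthropic", "Data Zone") entry: Data Zone requires Azure hosting.
}


def deployment_type(hosting: str, region_scope: str) -> str:
    """Hypothetical helper: return the deployment type or reject the combination."""
    try:
        return DEPLOYMENT_TYPES[(hosting, region_scope)]
    except KeyError:
        raise ValueError(
            f"{region_scope!r} is not available when hosted on {hosting!r}"
        ) from None


print(deployment_type("azure", "Data Zone"))
# US Data Zone Standard
```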

<Note>
  The deployment name you choose becomes the value you pass in the `model` parameter of your API requests. You can create multiple deployments of the same model with different names to manage separate configurations or rate limits.
</Note>
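
For example, you might route two workloads to two deployments of the same model. This sketch puts the deployment name, not the model ID, in the `model` field of the request body. The workload labels, the `my-claude-background` deployment name, and the `build_body` helper are hypothetical.

```python
import json

# Hypothetical workload labels, each mapped to a deployment name in your resource.
DEPLOYMENTS = {
    "interactive": "my-claude-deployment",
    "background": "my-claude-background",  # hypothetical second deployment
}


def build_body(workload: str, prompt: str, max_tokens: int = 1024) -> str:
    """Hypothetical helper: serialize a Messages API request body."""
    return json.dumps(
        {
            "model": DEPLOYMENTS[workload],  # deployment name goes here
            "max_tokens": max_tokens,
            "messages": [{"role": "user", "content": prompt}],
        }
    )


print(build_body("interactive", "Hello!"))
```

Keeping the mapping in one place lets you move a workload to a new deployment without changing the code that sends requests.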

## Authentication

Claude in Microsoft Foundry supports two authentication methods: API keys and Entra ID tokens. Both methods use endpoints in the format `https://{resource}.services.ai.azure.com/anthropic/v1/*`. For [Claude Mythos models](https://platform.claude.com/docs/en/build-with-claude/claude-in-microsoft-foundry#api-model-ids-and-deployments), use [Entra ID tokens](https://platform.claude.com/docs/en/build-with-claude/claude-in-microsoft-foundry#microsoft-entra-authentication).
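
For direct HTTP requests, the two methods differ in the header that carries the credential. The following minimal sketch selects that header. The `auth_header` helper is hypothetical, and it assumes that Claude Mythos model IDs start with `claude-mythos`. Pass it the model ID, because a custom deployment name might not identify the model.

```python
from typing import Dict, Optional


def auth_header(
    model_id: str,
    api_key: Optional[str] = None,
    entra_token: Optional[str] = None,
) -> Dict[str, str]:
    """Hypothetical helper: return the authentication header for a request."""
    if entra_token:
        return {"Authorization": f"Bearer {entra_token}"}
    # Assumption: every Claude Mythos model ID starts with "claude-mythos".
    if model_id.startswith("claude-mythos"):
        raise ValueError("Use an Entra ID token for Claude Mythos models")
    if api_key:
        return {"api-key": api_key}
    raise ValueError("Provide an API key or an Entra ID token")


print(auth_header("claude-opus-5-6", api_key="YOUR_AZURE_API_KEY"))
# {'api-key': 'YOUR_AZURE_API_KEY'}
```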

### API key authentication

After you create your Foundry resource and Claude deployment, get an API key from the Foundry portal:

1. In the Foundry portal, select **Build** in the upper-right navigation, then **Models** in the left pane.
2. Open your Claude deployment and select the **Details** tab.
3. Copy the **Key** value (and note the **Target URI** for your endpoint).
4. Send the key in either the `api-key` or `x-api-key` header of your requests, or provide it to the SDK.

For API key authentication, the SDK’s Foundry client requires an API key and either a resource name or a base URL. It reads these values from the following environment variables if they are defined:

* `ANTHROPIC_FOUNDRY_API_KEY` - Your API key
* `ANTHROPIC_FOUNDRY_RESOURCE` - Your resource name (for example, `example-resource`)
* `ANTHROPIC_FOUNDRY_BASE_URL` - Alternative to resource name in every SDK except C#: the full base URL (for example, `https://example-resource.services.ai.azure.com/anthropic/`)

<Note>
  The `resource` and `base_url` parameters are mutually exclusive. Provide either the resource name (which the SDK uses to construct the URL as `https://{resource}.services.ai.azure.com/anthropic/`) or the full base URL directly.
</Note>
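
To check this configuration at startup, you can apply the same rule yourself. This sketch illustrates the rule and is not the SDK’s own code. The `resolve_base_url` helper is hypothetical, and raising an error when both or neither variable is set is an assumption.

```python
from typing import Mapping


def resolve_base_url(env: Mapping[str, str]) -> str:
    """Hypothetical helper: derive the base URL from environment variables."""
    resource = env.get("ANTHROPIC_FOUNDRY_RESOURCE")
    base_url = env.get("ANTHROPIC_FOUNDRY_BASE_URL")
    # Assumption: fail early unless exactly one of the two values is set.
    if bool(resource) == bool(base_url):
        raise ValueError("Set exactly one of the resource name or the base URL")
    if base_url:
        return base_url
    return f"https://{resource}.services.ai.azure.com/anthropic/"


# In an application, pass os.environ instead of a literal dict.
print(resolve_base_url({"ANTHROPIC_FOUNDRY_RESOURCE": "example-resource"}))
# https://example-resource.services.ai.azure.com/anthropic/
```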

The following example authenticates with an API key. Replace any `{resource}` or `example-resource` with your resource name. If you chose a custom deployment name, use it in place of the model ID.

<CodeGroup>
  ```bash cURL
  curl https://{resource}.services.ai.azure.com/anthropic/v1/messages \
    -H "content-type: application/json" \
    -H "api-key: YOUR_AZURE_API_KEY" \
    -H "anthropic-version: 2026-10-21" \
    -d '{
      "model": "claude-opus-5-6",
      "max_tokens": 1024,
      "messages": [
        {"role": "user", "content": "Hello!"}
      ]
    }'
  ```

  ```bash CLI
  # ant reads ANTHROPIC_API_KEY
  export ANTHROPIC_API_KEY="YOUR_AZURE_API_KEY"

  ant messages create \
    --base-url https://example-resource.services.ai.azure.com/anthropic \
    --model claude-opus-5-6 \
    --max-tokens 1024 \
    --message '{role: user, content: "Hello!"}'
  ```

  ```python Python
  import os
  from anthropic import AnthropicFoundry

  client = AnthropicFoundry(
      api_key=os.environ.get("ANTHROPIC_FOUNDRY_API_KEY"),
      resource="example-resource",  # your resource name
  )

  message = client.messages.create(
      model="claude-opus-5-6",
      max_tokens=1024,
      messages=[{"role": "user", "content": "Hello!"}],
  )
  print(message.content)
  ```

  ```typescript TypeScript
  import AnthropicFoundry from "@anthropic-ai/foundry-sdk";

  const client = new AnthropicFoundry({
    apiKey: process.env.ANTHROPIC_FOUNDRY_API_KEY,
    resource: "example-resource" // your resource name
  });

  const message = await client.messages.create({
    model: "claude-opus-5-6",
    max_tokens: 1024,
    messages: [{ role: "user", content: "Hello!" }]
  });
  console.log(message.content);
  ```

  ```csharp C#
  using Anthropic.Foundry;
  using Anthropic.Models.Messages;

  // The C# client always builds the base URL from the resource name.
  // It does not read ANTHROPIC_FOUNDRY_BASE_URL.
  var client = new AnthropicFoundryClient(
      new AnthropicFoundryApiKeyCredentials(
          Environment.GetEnvironmentVariable("ANTHROPIC_FOUNDRY_API_KEY")!,
          "example-resource"
      )
  );

  var response = await client.Messages.Create(new MessageCreateParams
  {
      Model = "claude-opus-5-6",
      MaxTokens = 1024,
      Messages = [new UserMessageParam { Content = "Hello!" }],
  });

  Console.WriteLine(
      string.Join("", response.Content
          .Select(block => block.Value)
          .OfType<TextBlock>()
          .Select(textBlock => textBlock.Text)));
  ```

  ```go Go
  package main

  import (
  	"context"
  	"fmt"
  	"os"

  	"github.com/anthropics/anthropic-sdk-go/v2"
  	"github.com/anthropics/anthropic-sdk-go/v2/foundry"
  )

  func main() {
  	client, err := foundry.NewClient(foundry.ClientConfig{
  		APIKey:   os.Getenv("ANTHROPIC_FOUNDRY_API_KEY"),
  		Resource: "example-resource", // your resource name
  	})
  	if err != nil {
  		panic(err)
  	}

  	message, err := client.Messages.New(context.Background(), anthropic.MessageNewParams{
  		Model:     "claude-opus-5-6",
  		MaxTokens: 1024,
  		Messages: []anthropic.MessageParam{
  			anthropic.NewUserMessage(anthropic.NewTextBlock("Hello!")),
  		},
  	})
  	if err != nil {
  		panic(err)
  	}
  	fmt.Println(message.Content)
  }
  ```

  ```java Java
  import com.anthropic.client.AnthropicClient;
  import com.anthropic.client.okhttp.AnthropicOkHttpClient;
  import com.anthropic.foundry.backends.FoundryBackend;
  import com.anthropic.models.messages.MessageCreateParams;

  // Compact source file syntax and IO.println require Java 25 or later
  void main() {
      // Requires env vars: ANTHROPIC_FOUNDRY_API_KEY, ANTHROPIC_FOUNDRY_RESOURCE
      AnthropicClient client = AnthropicOkHttpClient.builder()
          .backend(FoundryBackend.fromEnv())
          .build();

      MessageCreateParams params = MessageCreateParams.builder()
          .model("claude-opus-5-6")
          .maxTokens(1024)
          .addUserMessage("Hello!")
          .build();

      client.messages().create(params).content().stream()
          .flatMap(block -> block.text().stream())
          .forEach(textBlock -> IO.println(textBlock.text()));
  }
  ```

  ```php PHP
  <?php

  // array_find() requires PHP 8.4 or later
  require __DIR__ . '/vendor/autoload.php';

  use Anthropic\Foundry;

  $client = Foundry\Client::withCredentials(
      apiKey: getenv('ANTHROPIC_FOUNDRY_API_KEY'),
      baseUrl: 'https://example-resource.services.ai.azure.com/anthropic',
  );

  $message = $client->messages->create(
      maxTokens: 1024,
      messages: [
          ['role' => 'user', 'content' => 'Hello!']
      ],
      model: 'claude-opus-5-6',
  );
  echo array_find($message->content, fn ($block) => $block->type === 'text')->text;
  ```

  ```ruby Ruby
  require "anthropic"

  client = Anthropic::FoundryClient.new(
    api_key: ENV.fetch("ANTHROPIC_FOUNDRY_API_KEY"),
    resource: "example-resource" # your resource name
  )

  message = client.messages.create(
    model: "claude-opus-5-6",
    max_tokens: 1024,
    messages: [{role: "user", content: "Hello!"}]
  )

  message.content.grep(Anthropic::Models::TextBlock).each { |block| puts block.text }
  ```

  ```rust Rust
  use anthropic::{
      platforms::foundry,
      types::messages::{MessageCreateParams, MessageParam},
  };

  #[tokio::main]
  async fn main() -> Result<(), Box<dyn std::error::Error>> {
      // Reads the API key from ANTHROPIC_FOUNDRY_API_KEY
      let client = foundry::ClientBuilder::from_env()
          .resource("example-resource") // your resource name
          .build()?;

      let question = MessageParam::user("Hello!");
      let params = MessageCreateParams::new("claude-opus-5-6", [question], 1024);
      let message = client.messages().create(params).await?;
      println!("{}", message.text());
      Ok(())
  }
  ```
</CodeGroup>

<Warning>
  Keep your API keys secure. Never commit them to version control or share them publicly. Anyone with access to your API key can make requests to Claude through your Foundry resource.
</Warning>

### Microsoft Entra authentication

Entra ID authentication lets you manage access with Azure RBAC and integrate with your organization’s identity management. To use Entra ID tokens:

1. Enable [Microsoft Entra ID authentication](https://learn.microsoft.com/en-us/azure/ai-foundry/model-inference/how-to/configure-entra-id) for your Foundry resource.
2. Obtain an access token from Entra ID.
3. Send the token in the `Authorization: Bearer {TOKEN}` header.

The following example authenticates with an Entra ID token. Replace any `{resource}` or `example-resource` with your resource name. If you chose a custom deployment name, use it in place of the model ID.

<CodeGroup>
  ```bash cURL
  # Make a request with a Microsoft Entra ID token. Replace {resource} with your resource name
  curl https://{resource}.services.ai.azure.com/anthropic/v1/messages \
    -H "content-type: application/json" \
    -H "Authorization: Bearer $(az account get-access-token --resource https://ai.azure.com --query accessToken -o tsv)" \
    -H "anthropic-version: 2026-10-21" \
    -d '{
      "model": "claude-opus-5-6",
      "max_tokens": 1024,
      "messages": [
        {"role": "user", "content": "Hello!"}
      ]
    }'
  ```

  ```bash CLI
  # Make a request with a Microsoft Entra ID token. Replace {resource} with your resource name
  # env -u unsets ANTHROPIC_API_KEY, which the CLI would send instead of the token
  env -u ANTHROPIC_API_KEY \
    ANTHROPIC_AUTH_TOKEN="$(az account get-access-token --resource https://ai.azure.com --query accessToken -o tsv)" \
    ant messages create \
      --base-url https://{resource}.services.ai.azure.com/anthropic \
      --model claude-opus-5-6 \
      --max-tokens 1024 \
      --message '{role: user, content: "Hello!"}'
  ```

  ```python Python
  from anthropic import AnthropicFoundry
  from azure.identity import DefaultAzureCredential, get_bearer_token_provider

  # Get Microsoft Entra ID token using token provider pattern
  token_provider = get_bearer_token_provider(
      DefaultAzureCredential(), "https://ai.azure.com/.default"
  )

  # Create client with Entra ID authentication
  client = AnthropicFoundry(
      resource="example-resource",  # your resource name
      azure_ad_token_provider=token_provider,  # Use token provider for Entra ID auth
  )

  # Make request
  message = client.messages.create(
      model="claude-opus-5-6",
      max_tokens=1024,
      messages=[{"role": "user", "content": "Hello!"}],
  )
  print(message.content)
  ```

  ```typescript TypeScript
  import AnthropicFoundry from "@anthropic-ai/foundry-sdk";
  import { DefaultAzureCredential, getBearerTokenProvider } from "@azure/identity";

  // Get Entra ID token using token provider pattern
  const credential = new DefaultAzureCredential();
  const tokenProvider = getBearerTokenProvider(credential, "https://ai.azure.com/.default");

  // Create client with Entra ID authentication
  const client = new AnthropicFoundry({
    resource: "example-resource", // your resource name
    azureADTokenProvider: tokenProvider // Use token provider for Entra ID auth
  });

  // Make request
  const message = await client.messages.create({
    model: "claude-opus-5-6",
    max_tokens: 1024,
    messages: [{ role: "user", content: "Hello!" }]
  });
  console.log(message.content);
  ```

  ```csharp C#
  using Anthropic.Foundry;
  using Anthropic.Models.Messages;
  using Azure.Identity;

  var client = new AnthropicFoundryClient(
      new AnthropicFoundryIdentityTokenCredentials(
          new DefaultAzureCredential(),
          "example-resource"
      )
  );

  var response = await client.Messages.Create(new MessageCreateParams
  {
      Model = "claude-opus-5-6",
      MaxTokens = 1024,
      Messages = [new UserMessageParam { Content = "Hello!" }],
  });

  Console.WriteLine(
      string.Join("", response.Content
          .Select(block => block.Value)
          .OfType<TextBlock>()
          .Select(textBlock => textBlock.Text)));
  ```

  ```go Go
  package main

  import (
  	"context"
  	"fmt"

  	"github.com/Azure/azure-sdk-for-go/sdk/azcore/policy"
  	"github.com/Azure/azure-sdk-for-go/sdk/azidentity"
  	"github.com/anthropics/anthropic-sdk-go/v2"
  	"github.com/anthropics/anthropic-sdk-go/v2/foundry"
  )

  func main() {
  	credential, err := azidentity.NewDefaultAzureCredential(nil)
  	if err != nil {
  		panic(err)
  	}

  	tokenProvider := func(ctx context.Context) (string, error) {
  		token, err := credential.GetToken(ctx, policy.TokenRequestOptions{
  			Scopes: []string{foundry.EntraIDScope},
  		})
  		return token.Token, err
  	}

  	client, err := foundry.NewClient(foundry.ClientConfig{
  		Resource:             "example-resource", // your resource name
  		AzureADTokenProvider: tokenProvider,
  	})
  	if err != nil {
  		panic(err)
  	}

  	message, err := client.Messages.New(context.Background(), anthropic.MessageNewParams{
  		Model:     "claude-opus-5-6",
  		MaxTokens: 1024,
  		Messages: []anthropic.MessageParam{
  			anthropic.NewUserMessage(anthropic.NewTextBlock("Hello!")),
  		},
  	})
  	if err != nil {
  		panic(err)
  	}
  	fmt.Println(message.Content)
  }
  ```

  ```java Java
  import com.anthropic.client.AnthropicClient;
  import com.anthropic.client.okhttp.AnthropicOkHttpClient;
  import com.anthropic.foundry.backends.FoundryBackend;
  import com.anthropic.models.messages.MessageCreateParams;
  import com.azure.identity.AuthenticationUtil;
  import com.azure.identity.DefaultAzureCredentialBuilder;
  import java.util.function.Supplier;

  // Compact source file syntax and IO.println require Java 25 or later
  void main() {
      Supplier<String> bearerTokenSupplier = AuthenticationUtil.getBearerTokenSupplier(
          new DefaultAzureCredentialBuilder().build(),
          "https://ai.azure.com/.default"
      );

      AnthropicClient client = AnthropicOkHttpClient.builder()
          .backend(FoundryBackend.builder()
              .bearerTokenSupplier(bearerTokenSupplier)
              .resource("example-resource")
              .build())
          .build();

      MessageCreateParams params = MessageCreateParams.builder()
          .model("claude-opus-5-6")
          .maxTokens(1024)
          .addUserMessage("Hello!")
          .build();

      client.messages().create(params).content().stream()
          .flatMap(block -> block.text().stream())
          .forEach(textBlock -> IO.println(textBlock.text()));
  }
  ```

  ```php PHP
  <?php

  // array_find() requires PHP 8.4 or later
  require __DIR__ . '/vendor/autoload.php';

  use Anthropic\Foundry;

  // Obtain an Entra ID access token, for example using the Azure CLI:
  //   az account get-access-token --resource https://ai.azure.com \
  //     --query accessToken -o tsv
  $token = getenv('AZURE_ACCESS_TOKEN');

  $client = Foundry\Client::withCredentials(
      authToken: $token,
      baseUrl: 'https://example-resource.services.ai.azure.com/anthropic',
  );

  $message = $client->messages->create(
      maxTokens: 1024,
      messages: [
          ['role' => 'user', 'content' => 'Hello!']
      ],
      model: 'claude-opus-5-6',
  );
  echo array_find($message->content, fn ($block) => $block->type === 'text')->text;
  ```

  ```ruby Ruby
  require "anthropic"

  # Get a Microsoft Entra ID token from the Azure CLI. The client calls this
  # lambda for every request and retry, so in production, cache the token
  # until it is close to expiry.
  token_provider = lambda do
    # strip removes the trailing newline from the command output
    `az account get-access-token --resource https://ai.azure.com --query accessToken -o tsv`.strip
  end

  client = Anthropic::FoundryClient.new(
    resource: "example-resource", # your resource name
    azure_ad_token_provider: token_provider
  )

  message = client.messages.create(
    model: "claude-opus-5-6",
    max_tokens: 1024,
    messages: [{role: "user", content: "Hello!"}]
  )

  message.content.grep(Anthropic::Models::TextBlock).each { |block| puts block.text }
  ```

  ```rust Rust
  #[tokio::main]
  async fn main() -> anyhow::Result<()> {
      use anthropic::{
          platforms::foundry::{self, Auth, ENTRA_ID_SCOPE},
          types::messages::{MessageCreateParams, MessageParam},
      };
      use azure_core::credentials::TokenCredential;
      use azure_identity::DeveloperToolsCredential;

      // Get a Microsoft Entra ID token from the Azure CLI. The client calls this
      // provider for every request and retry, so in production, use a credential
      // that caches tokens, such as ManagedIdentityCredential.
      let credential = DeveloperToolsCredential::new(None)?;
      let token_provider = Auth::token_provider(|| async move {
          let result = credential.get_token(&[ENTRA_ID_SCOPE], None).await;
          result.map(|access| access.token.secret().to_owned())
      });

      let client = foundry::Client::builder()
          .resource("example-resource") // your resource name
          .auth(token_provider)
          .build()?;

      let question = MessageParam::user("Hello!");
      let params = MessageCreateParams::new("claude-opus-5-6", [question], 1024);
      let message = client.messages().create(params).await?;
      println!("{}", message.text());
      Ok(())
  }
  ```
</CodeGroup>
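
If your token provider runs the Azure CLI, cache each token until it is close to expiry instead of starting a new process for every request and retry. The following sketch shows one way to do that. `CachedTokenProvider`, `fetch_from_azure_cli`, and the 5-minute refresh margin are hypothetical. The sketch also assumes that your Azure CLI version returns an `expires_on` field as a POSIX timestamp.

```python
import json
import subprocess
import threading
import time
from typing import Callable, Optional, Tuple


def fetch_from_azure_cli() -> Tuple[str, float]:
    """Hypothetical helper: return (token, expiry as a POSIX timestamp)."""
    result = subprocess.run(
        ["az", "account", "get-access-token",
         "--resource", "https://ai.azure.com", "-o", "json"],
        check=True, capture_output=True, text=True,
    )
    data = json.loads(result.stdout)
    # Assumption: this Azure CLI version includes the expires_on field.
    return data["accessToken"], float(data["expires_on"])


class CachedTokenProvider:
    """Hypothetical provider that refreshes the token shortly before expiry."""

    def __init__(
        self,
        fetch: Callable[[], Tuple[str, float]],
        margin_seconds: float = 300,  # assumed refresh margin
        clock: Callable[[], float] = time.time,
    ) -> None:
        self._fetch = fetch
        self._margin = margin_seconds
        self._clock = clock
        self._lock = threading.Lock()
        self._token: Optional[str] = None
        self._expires_at = 0.0

    def __call__(self) -> str:
        # The lock keeps concurrent callers from refreshing at the same time.
        with self._lock:
            near_expiry = self._clock() >= self._expires_at - self._margin
            if self._token is None or near_expiry:
                self._token, self._expires_at = self._fetch()
            return self._token


# No token is fetched until the provider is first called.
token_provider = CachedTokenProvider(fetch_from_azure_cli)
```

The resulting object is a callable that takes no arguments and returns a token string, so you could pass it as `azure_ad_token_provider` when you create the Python client.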

## Correlation request IDs

Foundry includes request identifiers in HTTP response headers for debugging and tracing. When you contact support, provide both the `request-id` and `apim-request-id` (Azure API Management) values so that support teams can locate your request in Anthropic and Azure systems.
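
The following minimal sketch logs both identifiers for successful and failed requests, using only the Python standard library. The `correlation_ids` and `send` helpers and the 60-second timeout are hypothetical.

```python
import logging
import urllib.error
import urllib.request

logger = logging.getLogger(__name__)
ID_HEADERS = ("request-id", "apim-request-id")


def correlation_ids(headers) -> dict:
    """Hypothetical helper: extract both IDs, using None for a missing header."""
    # HTTP header names are case-insensitive, so compare in lowercase.
    lowered = {name.lower(): value for name, value in headers.items()}
    return {name: lowered.get(name) for name in ID_HEADERS}


def send(request: urllib.request.Request) -> bytes:
    """Hypothetical helper: send a request and log its correlation IDs."""
    try:
        with urllib.request.urlopen(request, timeout=60) as response:  # assumed timeout
            logger.info("ok %s", correlation_ids(response.headers))
            return response.read()
    except urllib.error.HTTPError as error:
        # Error responses expose headers too, and these are the IDs support needs.
        logger.error("HTTP %s %s", error.code, correlation_ids(error.headers))
        raise
```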

## Feature support

Claude in Microsoft Foundry supports most Claude features. [Features overview](https://platform.claude.com/docs/en/build-with-claude/overview) lists Claude’s features, and the **Availability** section of a feature’s page shows whether Foundry supports it and with which hosting option.

### Context window

On Microsoft Foundry, all [available models](https://platform.claude.com/docs/en/build-with-claude/claude-in-microsoft-foundry#api-model-ids-and-deployments) have a [1M-token context window](https://platform.claude.com/docs/en/build-with-claude/context-windows) except the following, which have a 200k-token context window:

* Claude Opus 4.5 (deprecated)
* Claude Haiku 4.5
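
If your application switches between models, you can look up the limit by model ID. This sketch assumes that 1M means 1,000,000 tokens and 200k means 200,000 tokens. The `context_window` helper is hypothetical and takes a model ID, not a custom deployment name.

```python
# Model IDs with the smaller context window on Microsoft Foundry.
SMALL_WINDOW_MODELS = {"claude-opus-4-5", "claude-haiku-4-5"}


def context_window(model_id: str) -> int:
    """Hypothetical helper: return the context window size in tokens."""
    # Assumption: model_id is one of the models available on Foundry.
    return 200_000 if model_id in SMALL_WINDOW_MODELS else 1_000_000


print(context_window("claude-haiku-4-5"))  # 200000
print(context_window("claude-opus-5-6"))  # 1000000
```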

### Claude features not supported for Claude in Microsoft Foundry

The following features are not supported with either hosting option:

* Admin API
* Advisor tool
* Claude Managed Agents
* Compliance API
* Models API
* Message Batches API
* Server-side fallback (the [`fallbacks` parameter](https://platform.claude.com/docs/en/build-with-claude/refusals-and-fallback/server-side-fallback); use the [client-side fallback](https://platform.claude.com/docs/en/build-with-claude/refusals-and-fallback/client-side-fallback) pattern instead)
* [Signing in with Claude](https://platform.claude.com/docs/en/manage-claude/oauth-apps/sign-in-with-claude) (create your app in an organization on the first-party Claude API instead)
* User profile endpoints (`/v1/user_profiles`; [create profiles on the Claude API](https://platform.claude.com/docs/en/manage-claude/user-profiles#before-you-begin) instead)

### Additional features not supported when hosted on Azure

The following features are available for deployments hosted on Anthropic but are not supported for deployments hosted on Azure:

* [Code execution](https://platform.claude.com/docs/en/agents-and-tools/tool-use/code-execution-tool)
* [Web search](https://platform.claude.com/docs/en/agents-and-tools/tool-use/web-search-tool) and [web fetch](https://platform.claude.com/docs/en/agents-and-tools/tool-use/web-fetch-tool) tool versions later than `web_search_20250305` and `web_fetch_20250910`. Deployments hosted on Azure support only these basic versions, so dynamic filtering, response inclusion, and cache bypass are not available.
* [Agent Skills](https://platform.claude.com/docs/en/agents-and-tools/agent-skills/overview)
* [Programmatic tool calling](https://platform.claude.com/docs/en/agents-and-tools/tool-use/programmatic-tool-calling)
* [Files API](https://platform.claude.com/docs/en/build-with-claude/files)

Requests that use these features against a deployment hosted on Azure return a `400 Bad Request` error by design. Claude Code detects deployments hosted on Azure and automatically adapts its feature set.

Deployments hosted on Azure also replace [images from MCP tools](https://platform.claude.com/docs/en/agents-and-tools/mcp-connector#mcp-tool-images) with text, without an error.
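
To catch some of these `400 Bad Request` errors before you send a request, you can check the `tools` array. The following sketch covers only code execution and the web tool versions. It assumes that tool `type` values follow a name-plus-date pattern and that code execution types start with `code_execution_`. The `unsupported_on_azure` helper is hypothetical.

```python
from typing import List

# Latest web tool versions supported by deployments hosted on Azure.
AZURE_MAX_VERSIONS = {"web_search": 20250305, "web_fetch": 20250910}


def unsupported_on_azure(tools: List[dict]) -> List[str]:
    """Hypothetical helper: list tool types that Azure hosting would reject."""
    problems = []
    for tool in tools:
        tool_type = tool.get("type", "")
        # Assumption: types look like "<family>_<YYYYMMDD>".
        family, _, version = tool_type.rpartition("_")
        if family == "code_execution":  # assumed prefix
            problems.append(tool_type)
        elif family in AZURE_MAX_VERSIONS and version.isdigit():
            if int(version) > AZURE_MAX_VERSIONS[family]:
                problems.append(tool_type)
    return problems


tools = [
    {"type": "web_fetch_20250910"},
    {"type": "web_search_20260318"},  # later version
]
print(unsupported_on_azure(tools))
# ['web_search_20260318']
```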

## Legacy zero data retention and HIPAA readiness

You can request two data handling arrangements:

* **[Legacy zero data retention (Legacy ZDR)](https://platform.claude.com/docs/en/manage-claude/microsoft-foundry-data-handling#legacy-zero-data-retention):** Available to eligible customers, on request and subject to Anthropic’s approval.
* **[HIPAA readiness](https://platform.claude.com/docs/en/manage-claude/microsoft-foundry-data-handling#hipaa-readiness):** Use this arrangement if your organization handles protected health information (PHI). Claude in Microsoft Foundry is an eligible service if you meet the requirements.

For the requirements and whom to ask, see [Data handling on Claude in Microsoft Foundry](https://platform.claude.com/docs/en/manage-claude/microsoft-foundry-data-handling).

### Models that require data retention

[Covered Models](https://platform.claude.com/docs/en/manage-claude/api-and-data-retention#model-specific-data-retention-requirements), including Claude Opus 5.6, require 30-day data retention unless you qualify to use them with zero data retention. If you need zero data retention, ask your account team whether you qualify.

To use these models from an Azure subscription that has Legacy ZDR, see [Legacy zero data retention on Foundry](https://platform.claude.com/docs/en/manage-claude/microsoft-foundry-data-handling#legacy-zero-data-retention).

## API responses

API responses from Claude in Microsoft Foundry follow the standard [Claude API response format](https://platform.claude.com/docs/en/api/messages/create), including the `usage` object.
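
Because the format is the same, code that reads token counts from a Claude API response should work unchanged. The following is a minimal sketch that reads the standard `input_tokens` and `output_tokens` fields. The helper `read_usage` is hypothetical, and the sample body is trimmed and uses placeholder values.

```python
import json


def read_usage(body: str) -> tuple[int, int]:
    """Hypothetical helper: return (input_tokens, output_tokens) from a response body."""
    usage = json.loads(body)["usage"]
    return usage["input_tokens"], usage["output_tokens"]


# Trimmed sample response with placeholder token counts.
sample_body = '{"type": "message", "usage": {"input_tokens": 12, "output_tokens": 30}}'
print(read_usage(sample_body))  # (12, 30)
```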

For details on response headers specific to Foundry, see [Correlation request IDs](https://platform.claude.com/docs/en/build-with-claude/claude-in-microsoft-foundry#correlation-request-ids).

## API model IDs and deployments

The following Claude models are available through Foundry:

| Model | Default deployment name | Hosted on Azure | Hosted on Anthropic |
| :---- | :---- | :---: | :---: |
| Claude Fable 5.2 | `claude-fable-5-2` |  | ✓ |
| Claude Mythos 5.2 ([limited availability](https://support.claude.com/articles/14604842)) | `claude-mythos-5-2` |  | ✓ |
| Claude Fable 5.1 | `claude-fable-5-1` |  | ✓ |
| Claude Mythos 5.1 ([limited availability](https://support.claude.com/articles/14604842)) | `claude-mythos-5-1` |  | ✓ |
| Claude Fable 5 | `claude-fable-5` |  | ✓ |
| Claude Mythos 5 ([limited availability](https://support.claude.com/articles/14604842)) | `claude-mythos-5` |  | ✓ |
| Claude Opus 5.6 | `claude-opus-5-6` |  | ✓ |
| Claude Opus 5.5 | `claude-opus-5-5` | ✓ | ✓ |
| Claude Opus 5 | `claude-opus-5` | ✓ | ✓ |
| Claude Opus 4.8 | `claude-opus-4-8` | ✓ | ✓ |
| Claude Opus 4.7 | `claude-opus-4-7` |  | ✓ |
| Claude Opus 4.6 | `claude-opus-4-6` |  | ✓ |
| Claude Opus 4.5 ([deprecated](https://platform.claude.com/docs/en/about-claude/model-deprecations)) | `claude-opus-4-5` |  | ✓ |
| Claude Sonnet 5.6 | `claude-sonnet-5-6` | ✓ | ✓ |
| Claude Sonnet 5.5 | `claude-sonnet-5-5` | ✓ | ✓ |
| Claude Sonnet 5 | `claude-sonnet-5` | ✓ | ✓ |
| Claude Sonnet 4.6 | `claude-sonnet-4-6` |  | ✓ |
| Claude Haiku 5.5 | `claude-haiku-5-5` | ✓ | ✓ |
| Claude Haiku 4.5 | `claude-haiku-4-5` | ✓ | ✓ |

[Model deprecations](https://platform.claude.com/docs/en/about-claude/model-deprecations) defines lifecycle terms such as Deprecated and Retired. Its dates apply to Microsoft Foundry. Where Foundry has its own date for a model, [Deprecation history](https://platform.claude.com/docs/en/about-claude/model-deprecations#deprecation-history) gives that date.

By default, each deployment name matches the model ID, as shown in the preceding table. You can also create deployments with custom names in the Foundry portal to manage separate configurations, versions, or rate limits. In your API requests, always pass the deployment name, which might differ from the model ID.
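
One way to keep this straight is to map model IDs to deployment names in a single place and fall back to the default name. The following is a minimal sketch, assuming a custom deployment named `opus-prod`. That name, the `build_request` helper, and the `max_tokens` value are hypothetical.

```python
# Hypothetical mapping from model ID to a custom deployment name.
CUSTOM_DEPLOYMENTS = {"claude-opus-5-5": "opus-prod"}


def build_request(model_id: str, prompt: str) -> dict:
    """Hypothetical helper: build a Messages API body that targets a deployment."""
    return {
        # Use the custom name if one exists; otherwise the default name is the model ID.
        "model": CUSTOM_DEPLOYMENTS.get(model_id, model_id),
        "max_tokens": 1024,
        "messages": [{"role": "user", "content": prompt}],
    }


print(build_request("claude-opus-5-5", "Hello")["model"])   # opus-prod
print(build_request("claude-haiku-4-5", "Hello")["model"])  # claude-haiku-4-5
```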

<Info>
  [Claude Mythos Preview](https://anthropic.com/glasswing) is a research preview available to invited customers on Microsoft Foundry.
</Info>

To have Claude Code migrate your code to a newer model, enter this prompt:

```text
/claude-api migrate this project to the latest Claude Opus model
```

## Billing

Claude in Microsoft Foundry bills through the [Azure Marketplace](https://azuremarketplace.microsoft.com/). Usage is denominated in Claude Consumption Units (CCUs), metered hourly, and invoiced monthly in arrears on your Azure bill. CCUs are not prepaid credits. There is no CCU balance or commitment.

For the CCU price, conversion mechanics, and per-model token rates, see [Claude in Microsoft Foundry pricing](https://platform.claude.com/docs/en/about-claude/pricing#claude-in-microsoft-foundry-pricing).

## Migrating between hosting options

To move an existing deployment from one hosting option to the other:

1. Create a new deployment of the model with the other hosting option (Hosted on Azure or Hosted on Anthropic). You can create it in the same Foundry resource or in a new one.
2. Update your application to pass the new deployment name in the `model` parameter.
3. Delete the old deployment once traffic has moved.

If the new deployment is in the same Foundry resource, your endpoint URL and authentication are unchanged. If you created a new resource, update your application’s endpoint and credentials to point to it.
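
If you prefer to move traffic gradually rather than all at once, you can route a percentage of requests to the new deployment. The following is a minimal sketch of hash-based percentage routing in your own application, not a Foundry feature. It assumes both deployments are in the same Foundry resource. The deployment names and the `pick_deployment` helper are hypothetical.

```python
import hashlib

# Hypothetical deployment names in the same Foundry resource.
OLD_DEPLOYMENT = "opus-anthropic-hosted"
NEW_DEPLOYMENT = "opus-azure-hosted"


def pick_deployment(routing_key: str, percent_new: int) -> str:
    """Hypothetical helper: choose the value to send in the `model` parameter."""
    # Hash the key into a stable bucket from 0 to 99.
    digest = hashlib.sha256(routing_key.encode("utf-8")).digest()
    bucket = int.from_bytes(digest[:4], "big") % 100
    return NEW_DEPLOYMENT if bucket < percent_new else OLD_DEPLOYMENT


print(pick_deployment("user-123", 0))    # opus-anthropic-hosted
print(pick_deployment("user-123", 100))  # opus-azure-hosted
```

Hashing a stable key, such as a user ID, keeps each user on one deployment at a given percentage. Raise `percent_new` to 100 before you delete the old deployment.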

## Monitoring and logging

You can monitor and log your Claude usage with standard Azure services:

* **Azure Monitor:** Track API usage, latency, and error rates.
* **Azure Log Analytics:** Query and analyze request and response logs.
* **Cost Management:** Monitor and forecast costs associated with Claude usage.

Anthropic recommends keeping activity logs for a rolling window of at least 30 days so you can understand usage patterns and investigate issues.
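
If you also keep application-side logs, daily rotation gives you a rolling window. The following is a minimal sketch that uses Python's standard `TimedRotatingFileHandler` to keep 30 rotated daily files. The logger name, file name, record fields, and sample values are hypothetical.

```python
import json
import logging
import os
import tempfile
from logging.handlers import TimedRotatingFileHandler


def make_usage_logger(path: str) -> logging.Logger:
    """Hypothetical helper: rotate at midnight UTC and keep 30 old files."""
    handler = TimedRotatingFileHandler(path, when="midnight", backupCount=30, utc=True)
    logger = logging.getLogger("claude.usage")
    logger.setLevel(logging.INFO)
    logger.propagate = False  # Keep usage records out of the root logger.
    logger.addHandler(handler)
    return logger


# A temporary directory keeps this example self-contained; use durable storage in practice.
log_path = os.path.join(tempfile.mkdtemp(), "claude-usage.log")
usage_log = make_usage_logger(log_path)

# Write one JSON object per line. The values here are placeholders.
usage_log.info(json.dumps({"deployment": "claude-opus-5-5", "status": 200, "latency_ms": 850}))
```

Logging metadata instead of prompt and response text keeps sensitive content out of these files.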

<Note>
  Azure’s logging services are configured within your Azure subscription. Enabling logging does not provide Microsoft or Anthropic access to your content beyond what’s necessary for billing and service operation.
</Note>

## Troubleshooting

### Authentication errors

**Error:** `401 Unauthorized` or `Invalid API key`

* **Solution:** Verify your API key is correct. You can find it in the Foundry portal on your deployment’s **Details** tab (under **Build** > **Models**).
* **Solution:** If you use Microsoft Entra ID, check that your access token is valid and hasn’t expired. Tokens typically expire after 1 hour.
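
If you manage Entra ID tokens yourself, refresh them shortly before they expire instead of waiting for a `401`. The following is a minimal sketch, assuming you supply a `fetch_token` function that returns a token and its expiry as a Unix timestamp. `TokenCache`, `fetch_token`, and the 5-minute margin are hypothetical, and your identity library might already handle this for you.

```python
import itertools
import time
from typing import Callable, Optional


class TokenCache:
    """Hypothetical cache that refreshes a token shortly before it expires."""

    def __init__(
        self,
        fetch_token: Callable[[], tuple[str, float]],
        margin_seconds: float = 300.0,
        clock: Callable[[], float] = time.time,
    ) -> None:
        self._fetch_token = fetch_token
        self._margin = margin_seconds
        self._clock = clock
        self._token: Optional[str] = None
        self._expires_at = 0.0

    def get(self) -> str:
        # Fetch a new token on first use or when the current one is near expiry.
        if self._token is None or self._clock() >= self._expires_at - self._margin:
            self._token, self._expires_at = self._fetch_token()
        return self._token


# Stand-in for a real Entra ID call: issues numbered tokens valid for 1 hour.
counter = itertools.count(1)
cache = TokenCache(lambda: (f"token-{next(counter)}", time.time() + 3600))
print(cache.get(), cache.get())  # token-1 token-1
```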

**Error:** `403 Forbidden`

**Cause:** Your Azure account might lack the necessary permissions.

* **Solution:** Ensure you have the appropriate Azure RBAC role assigned (for example, **Foundry User** or **Cognitive Services User**).

### Rate limiting

**Error:** `429 Too Many Requests`

**Cause:** You’ve exceeded your rate limit.

* **Solution:** Implement exponential backoff and retry logic in your application.
* **Solution:** Consider requesting rate limit increases through the Azure portal or Azure support.
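
The following is a minimal sketch of exponential backoff with full jitter for direct HTTP requests. It assumes you supply a `send` function that makes the request and returns the status code and body. `send_with_backoff`, the attempt limit, and the delay values are hypothetical.

```python
import random
import time
from typing import Callable


def send_with_backoff(
    send: Callable[[], tuple[int, str]],
    max_attempts: int = 5,
    base_delay: float = 1.0,
    max_delay: float = 30.0,
    sleep: Callable[[float], None] = time.sleep,
) -> tuple[int, str]:
    """Hypothetical helper: retry on 429 and return the last response."""
    for attempt in range(max_attempts):
        status, body = send()
        if status != 429 or attempt == max_attempts - 1:
            return status, body
        # Full jitter: wait a random time up to a doubling, capped ceiling.
        sleep(random.uniform(0, min(max_delay, base_delay * 2**attempt)))
    raise ValueError("max_attempts must be at least 1")


# Stand-in for real requests: two rate-limited responses, then success.
responses = iter([(429, ""), (429, ""), (200, "ok")])
result = send_with_backoff(lambda: next(responses), sleep=lambda seconds: None)
print(result)  # (200, 'ok')
```

Random jitter spreads retries out so that many clients don't retry at the same moment. If you use the Anthropic Python SDK, it already retries `429` responses, and you can tune that with `max_retries`.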

#### Rate limit headers

Foundry does not include Anthropic’s standard rate limit headers in responses:

* `anthropic-ratelimit-tokens-limit`, `anthropic-ratelimit-tokens-remaining`, and `anthropic-ratelimit-tokens-reset`
* `anthropic-ratelimit-input-tokens-limit`, `anthropic-ratelimit-input-tokens-remaining`, and `anthropic-ratelimit-input-tokens-reset`
* `anthropic-ratelimit-output-tokens-limit`, `anthropic-ratelimit-output-tokens-remaining`, and `anthropic-ratelimit-output-tokens-reset`

Manage rate limiting through Azure’s monitoring tools instead.

### Model and deployment errors

**Error:** `Model not found` or `Deployment not found`

* **Solution:** Check that you’ve [deployed the model](https://platform.claude.com/docs/en/build-with-claude/claude-in-microsoft-foundry#creating-foundry-deployments) and that `model` (`Model` in C# and Go) is set to your deployment name. The default name is the model ID (for example, `claude-opus-5-6`).
* **Solution:** Check that the model or deployment is available in your Azure region.

**Error:** `Invalid model parameter`

* **Solution:** Set `model` (`Model` in C# and Go) to your deployment name. In the Foundry portal, check that the deployment exists and is configured correctly.

## Next steps

<CardGroup cols={2}>
  <Card title="Features overview" icon="stack" href="https://platform.claude.com/docs/en/build-with-claude/overview">
    Explore Claude’s advanced features and capabilities.
  </Card>

  <Card title="Pricing" icon="chart" href="https://platform.claude.com/docs/en/about-claude/pricing#claude-in-microsoft-foundry-pricing">
    Learn about Anthropic’s pricing structure for models and features.
  </Card>

  <Card title="Model deprecations" icon="arrow-clockwise" href="https://platform.claude.com/docs/en/about-claude/model-deprecations">
    As safer and more capable models launch, Anthropic regularly retires older ones. See all API deprecations, along with recommended replacements.
  </Card>
</CardGroup>

## Additional resources

<CardGroup cols={2}>
  <Card title="Foundry model catalog" icon="grid" href="https://ai.azure.com/catalog/publishers/anthropic">
    Browse Anthropic models in the Foundry catalog.
  </Card>

  <Card title="Microsoft Foundry pricing" icon="calculator" href="https://azure.microsoft.com/en-us/pricing/details/ai-foundry/#pricing">
    View Microsoft’s pricing details for Microsoft Foundry.
  </Card>

  <Card title="Model pricing" icon="table" href="https://platform.claude.com/docs/en/about-claude/pricing#model-pricing">
    View Anthropic’s per-model pricing details.
  </Card>

  <Card title="Azure portal" icon="cloud" href="https://portal.azure.com/">
    Manage your Azure resources.
  </Card>
</CardGroup>