---
title: Claude on Amazon Bedrock (bedrock-runtime)
url: https://platform.claude.com/docs/en/build-with-claude/claude-on-amazon-bedrock-legacy
description: Use Claude models on Amazon Bedrock's bedrock-runtime endpoint, through the InvokeModel and Converse APIs.
---

This page covers Amazon Bedrock’s `bedrock-runtime` endpoint: the `InvokeModel` and `Converse` APIs, with AWS event-stream encoding. For models available on the `bedrock-mantle` endpoint, see [Claude in Amazon Bedrock](https://platform.claude.com/docs/en/build-with-claude/claude-in-amazon-bedrock), which uses the Messages API at `/anthropic/v1/messages` with SSE streaming. For an Anthropic-operated alternative with AWS Marketplace billing and typically same-day feature access, see [Claude Platform on AWS](https://platform.claude.com/docs/en/build-with-claude/claude-platform-on-aws). Existing Bedrock users can follow the [migration guide](https://platform.claude.com/docs/en/build-with-claude/claude-platform-on-aws#migrating-from-amazon-bedrock).

<Warning>
  The latest version of the SDK sends API version `2026-10-21` by default, including through Amazon Bedrock. The models numbered 4.6 or lower in the model table on this page don’t support `2026-10-21` on Bedrock, and requests to them that send it can return a 400 error. If you call them through the SDK, keep the SDK on the version you use today, and pin that version where you install it so a later install doesn’t upgrade it. If you call `InvokeModel` through an AWS SDK such as Boto3, you set `anthropic_version` in the request body yourself. The Anthropic SDK’s new default doesn’t apply to those requests.

  To install an SDK for these models, use the commands in [Install an SDK for accessing Bedrock](https://platform.claude.com/docs/en/build-with-claude/claude-on-amazon-bedrock-legacy#install-an-sdk-for-accessing-bedrock), which install the last major version before API version `2026-10-21`.
</Warning>
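
If your code calls several models, it can help to flag the ones this warning covers. The following is a minimal sketch that reads the version number from a model ID. It assumes that IDs follow the `claude-<family>-<major>-<minor>` pattern used in the model table on this page, and the `is_4_6_or_lower` helper is hypothetical, not part of any SDK.

```python
import re

# Assumption: model IDs contain "claude-<family>-<major>" and an optional "-<minor>".
# The (?!\d) lookahead keeps a date such as 20251101 from being read as the minor version.
MODEL_VERSION = re.compile(r"claude-[a-z]+-(\d+)(?:-(\d{1,2})(?!\d))?")


def is_4_6_or_lower(model_id: str) -> bool:
    """Hypothetical helper: True if the model is numbered 4.6 or lower."""
    match = MODEL_VERSION.search(model_id)
    if match is None:
        raise ValueError(f"Unrecognized model ID: {model_id}")
    major = int(match.group(1))
    minor = int(match.group(2) or 0)  # An ID with no minor version counts as x.0
    return (major, minor) <= (4, 6)


print(is_4_6_or_lower("global.anthropic.claude-opus-4-6-v1"))  # True
print(is_4_6_or_lower("global.anthropic.claude-opus-5-6"))  # False
```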

Calling Claude through Bedrock differs slightly from calling the Claude API directly. This guide walks you through making an API call to Claude on Bedrock with one of Anthropic’s [client SDKs](https://platform.claude.com/docs/en/cli-sdks-libraries/overview).

This guide assumes that you have an [AWS account](https://portal.aws.amazon.com/billing/signup) and have configured programmatic access.

## Install and configure the AWS CLI

1. [Install the AWS CLI](https://docs.aws.amazon.com/cli/latest/userguide/cli-chap-welcome.html), version `2.13.23` or later.
2. Configure your AWS credentials with the `aws configure` command (see [Configure the AWS CLI](https://docs.aws.amazon.com/cli/latest/userguide/cli-chap-configure.html)). Alternatively, open **Command line or programmatic access** in your AWS dashboard and follow the directions in the modal window to find your credentials.
3. Verify that your credentials are working:

```bash AWS CLI
aws sts get-caller-identity
```

## Install an SDK for accessing Bedrock

Anthropic’s [client SDKs](https://platform.claude.com/docs/en/cli-sdks-libraries/overview) support Bedrock. You can also use an AWS SDK such as `boto3` directly.

<Tabs>
  <Tab title="Python">
    ```bash
    pip install -U "anthropic[bedrock]<2"
    ```
  </Tab>

  <Tab title="TypeScript">
    ```bash
    npm install @anthropic-ai/bedrock-sdk@0
    ```

    The example in [List available models](https://platform.claude.com/docs/en/build-with-claude/claude-on-amazon-bedrock-legacy#list-available-models) also needs AWS’s Bedrock client. Install it with `npm install @aws-sdk/client-bedrock`.
  </Tab>

  <Tab title="C#">
    ```bash
    dotnet add package Anthropic.Bedrock --version 0.14.1
    ```

    If your project also references the `Anthropic` package, keep it below version 13.

    Set the `AWS_REGION` environment variable, because this version can’t use the region from your AWS configuration file.

    The example in [List available models](https://platform.claude.com/docs/en/build-with-claude/claude-on-amazon-bedrock-legacy#list-available-models) also needs AWS’s Bedrock client. Install it with `dotnet add package AWSSDK.Bedrock`.
  </Tab>

  <Tab title="Go">
    ```bash
    go get github.com/anthropics/anthropic-sdk-go/bedrock
    ```

    The example in [List available models](https://platform.claude.com/docs/en/build-with-claude/claude-on-amazon-bedrock-legacy#list-available-models) also needs AWS’s Bedrock client. Install it with `go get github.com/aws/aws-sdk-go-v2/service/bedrock`.
  </Tab>

  <Tab title="Java">
    <CodeGroup exclude="shell, python, typescript, csharp, go, php, ruby">
      ```groovy Gradle
      implementation("com.anthropic:anthropic-java:2.+")
      implementation("com.anthropic:anthropic-java-bedrock:2.+")
      ```

      ```xml Maven
      <dependency>
          <groupId>com.anthropic</groupId>
          <artifactId>anthropic-java</artifactId>
          <version>[2.0.0,3.0.0)</version>
      </dependency>
      <dependency>
          <groupId>com.anthropic</groupId>
          <artifactId>anthropic-java-bedrock</artifactId>
          <version>[2.0.0,3.0.0)</version>
      </dependency>
      ```

      ```java Java
      import com.anthropic.client.AnthropicClient;
      import com.anthropic.client.okhttp.AnthropicOkHttpClient;
      import com.anthropic.bedrock.backends.BedrockBackend;
      import com.anthropic.models.messages.MessageCreateParams;
      import com.anthropic.models.messages.Message;

      void main() {
          AnthropicClient client = AnthropicOkHttpClient.builder()
              .backend(BedrockBackend.fromEnv())
              .build();

          MessageCreateParams params = MessageCreateParams.builder()
              .model("global.anthropic.claude-opus-4-6-v1")
              .maxTokens(1024L)
              .addUserMessage("What is the capital of France?")
              .build();

          Message response = client.messages().create(params);
          response.content().stream()
              .flatMap(block -> block.text().stream())
              .forEach(textBlock -> IO.println(textBlock.text()));
      }
      ```
    </CodeGroup>

    The example in [List available models](https://platform.claude.com/docs/en/build-with-claude/claude-on-amazon-bedrock-legacy#list-available-models) also needs AWS’s Bedrock client. Add `software.amazon.awssdk:bedrock` to your build.
  </Tab>

  <Tab title="PHP">
    ```bash
    composer require "anthropic-ai/sdk:<1.0" aws/aws-sdk-php
    ```
  </Tab>

  <Tab title="Ruby">
    ```ruby
    # Gemfile
    gem "anthropic", "~> 1.0"
    gem "aws-sdk-bedrockruntime"
    ```

    The example in [List available models](https://platform.claude.com/docs/en/build-with-claude/claude-on-amazon-bedrock-legacy#list-available-models) also needs AWS’s Bedrock client. Add `gem "aws-sdk-bedrock"` to your `Gemfile`.
  </Tab>

  <Tab title="Rust">
    ```bash
    cargo add anthropic --features bedrock
    cargo add tokio --features macros,rt-multi-thread
    ```

    The Rust SDK has no version from before API version `2026-10-21`. To call models numbered 4.6 or lower, set the client’s `anthropic-version` header to `bedrock-2023-05-31`.
  </Tab>

  <Tab title="Boto3 (Python)">
    ```bash
    pip install "boto3>=1.28.59"
    ```
  </Tab>
</Tabs>
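
A pin only helps if every environment honors it, so you might also check the installed version at startup. This sketch mirrors the Python `<2` constraint. The `require_major_below` helper is hypothetical, and it assumes that the version string starts with a numeric major version.

```python
from importlib.metadata import version


def require_major_below(installed: str, limit: int) -> None:
    """Hypothetical helper: raise if the major version has reached the limit."""
    # Assumption: the version string looks like "1.2.3"
    major = int(installed.split(".")[0])
    if major >= limit:
        raise RuntimeError(f"Expected a version below {limit}, found {installed}")


def check_anthropic_pin() -> None:
    """Hypothetical startup check for the installed anthropic package."""
    require_major_below(version("anthropic"), 2)
```

Call `check_anthropic_pin()` before you create the client, so an accidental upgrade fails with a clear message instead of a 400 error.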

## Accessing Bedrock

### Subscribe to Anthropic models

Go to [AWS Console > Bedrock > Model Access](https://console.aws.amazon.com/bedrock/home?region=us-west-2#/modelaccess) and request access to Anthropic models. Availability varies by region. For the latest information, see the [AWS documentation on model availability by region](https://docs.aws.amazon.com/bedrock/latest/userguide/models-regions.html).

### Data retention

[Covered Models](https://platform.claude.com/docs/en/manage-claude/api-and-data-retention#model-specific-data-retention-requirements), including Claude Opus 5.6, require 30-day data retention unless you qualify to use them with zero data retention. If you need zero data retention, ask your account team whether you qualify.

Unless Anthropic or AWS has confirmed that your account can use Claude Opus 5.6 with zero data retention, it runs only in a [data retention mode](https://docs.aws.amazon.com/bedrock/latest/userguide/data-retention.html) that retains prompts and responses, such as `aws_review`:

* If your account already has data retention turned on, for example to use Claude Fable, prompts and responses for Claude Opus 5.6 are retained too. That setting applies across your AWS account in each region where you set it. A project can also have its own setting.
* If data retention is turned off and your account isn’t confirmed for zero data retention, Amazon Bedrock rejects requests to this model. To turn on 30-day retention, open the model’s card from AWS’s [Anthropic model cards](https://docs.aws.amazon.com/bedrock/latest/userguide/model-cards-anthropic.html) and follow its instructions.
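
These cases can be sketched as a small decision function. It’s a simplified reading of the rules for regions outside AWS GovCloud (US), not an AWS check. The function name, parameters, and return strings are hypothetical.

```python
def opus_5_6_outcome(zdr_confirmed: bool, retention_on: bool) -> str:
    """Hypothetical summary of how a Claude Opus 5.6 request is handled.

    zdr_confirmed: Anthropic or AWS confirmed zero data retention for the account.
    retention_on: data retention is on for the region (or project) you call from.
    """
    if zdr_confirmed:
        return "can run with zero data retention"
    if retention_on:
        return "runs, with prompts and responses retained"
    # No confirmation and no retention mode: Bedrock rejects the request
    return "rejected"


print(opus_5_6_outcome(zdr_confirmed=False, retention_on=False))  # rejected
```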

If you’re eligible for [Enterprise Frontier Safeguards on Amazon Bedrock](https://platform.claude.com/docs/en/manage-claude/enterprise-frontier-safeguards/setup-amazon-bedrock), your own use of this model can qualify for zero data retention. That doesn’t require an Amazon S3 bucket. Before you rely on it, confirm with AWS that zero data retention is on for your account. If you already have a bucket connected, ask AWS whether it receives this model’s data. The [Cyber Verification Program has its own requirements](https://platform.claude.com/docs/en/manage-claude/enterprise-frontier-safeguards/cyber-verification-program#amazon-bedrock).

If you need zero data retention, stay on Claude Opus 5.5 until your AWS or Anthropic account team confirms zero data retention for your account.

In AWS GovCloud (US), Claude Opus 5.6 is available only with zero data retention, to customers who are eligible for [Enterprise Frontier Safeguards](https://platform.claude.com/docs/en/manage-claude/enterprise-frontier-safeguards/overview). You don’t set up Enterprise Frontier Safeguards to get this access. Ask your AWS account team whether your account can use the model there.

### API model IDs

To call a model, pass its inference profile ID: a prefix, a period, and the base model ID. For example, `global.anthropic.claude-opus-5-6` calls Claude Opus 5.6. The prefix sets where AWS routes the request through [cross-region inference](https://docs.aws.amazon.com/bedrock/latest/userguide/cross-region-inference.html) (CRIS). To learn how the prefixes affect routing and pricing, see [Global versus regional endpoints](https://platform.claude.com/docs/en/build-with-claude/claude-on-amazon-bedrock-legacy#global-vs-regional-endpoints).

In place of the inference profile ID, you can pass its full ARN: `arn:aws:bedrock:{region}:{account-id}:inference-profile/{inference-profile-id}`.
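
The following sketch builds both forms from their parts. The helper names are hypothetical, and `111122223333` is a placeholder account ID.

```python
def inference_profile_id(prefix: str, base_model_id: str) -> str:
    """Hypothetical helper: join the prefix and base model ID with a period."""
    return f"{prefix}.{base_model_id}"


def inference_profile_arn(region: str, account_id: str, profile_id: str) -> str:
    """Hypothetical helper: fill in the inference profile ARN template."""
    return f"arn:aws:bedrock:{region}:{account_id}:inference-profile/{profile_id}"


profile_id = inference_profile_id("global", "anthropic.claude-opus-5-6")
# 111122223333 is a placeholder: use your own AWS account ID
profile_arn = inference_profile_arn("us-west-2", "111122223333", profile_id)

print(profile_id)  # global.anthropic.claude-opus-5-6
print(profile_arn)
```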

The following table gives each model’s base ID and the prefixes it takes:

| Model | Base Bedrock model ID | `global` | `us` | `eu` | `jp` | `au` |
| :---- | :---- | :---- | :---- | :---- | :---- | :---- |
| Claude Fable 5.2 | `anthropic.claude-fable-5-2` | Yes | Yes | Yes | No | No |
| Claude Mythos 5.2 ([limited availability](https://support.claude.com/articles/14604842)) | `anthropic.claude-mythos-5-2` | Yes | Yes | Yes | No | No |
| Claude Fable 5.1 | `anthropic.claude-fable-5-1` | Yes | Yes | No | No | No |
| Claude Mythos 5.1 ([limited availability](https://support.claude.com/articles/14604842)) | `anthropic.claude-mythos-5-1` | Yes | Yes | No | No | No |
| Claude Fable 5 | `anthropic.claude-fable-5` | Yes | Yes | No | No | No |
| Claude Opus 5.6 | `anthropic.claude-opus-5-6` | Yes | Yes | No | No | No |
| Claude Opus 5.5 | `anthropic.claude-opus-5-5` | Yes | Yes | Yes | Yes | Yes |
| Claude Opus 5 | `anthropic.claude-opus-5` | Yes | Yes | Yes | No | Yes |
| Claude Opus 4.8 | `anthropic.claude-opus-4-8` | Yes | Yes | Yes | Yes | Yes |
| Claude Opus 4.7 | `anthropic.claude-opus-4-7` | Yes | Yes | Yes | Yes | Yes |
| Claude Opus 4.6 | `anthropic.claude-opus-4-6-v1` | Yes | Yes | Yes | No | Yes |
| Claude Opus 4.5 ([deprecated](https://platform.claude.com/docs/en/about-claude/model-deprecations)) | `anthropic.claude-opus-4-5-20251101-v1:0` | Yes | Yes | Yes | No | No |
| Claude Opus 4.1 ([deprecated](https://platform.claude.com/docs/en/about-claude/model-deprecations)) | `anthropic.claude-opus-4-1-20250805-v1:0` | No | Yes | No | No | No |
| Claude Sonnet 5.6 | `anthropic.claude-sonnet-5-6` | Yes | Yes | No | No | No |
| Claude Sonnet 5.5 | `anthropic.claude-sonnet-5-5` | Yes | Yes | Yes | Yes | Yes |
| Claude Sonnet 5 | `anthropic.claude-sonnet-5` | Yes | Yes | Yes | No | Yes |
| Claude Sonnet 4.6 | `anthropic.claude-sonnet-4-6` | Yes | Yes | Yes | Yes | Yes |
| Claude Sonnet 4.5 ([deprecated](https://platform.claude.com/docs/en/about-claude/model-deprecations)) | `anthropic.claude-sonnet-4-5-20250929-v1:0` | Yes | Yes | Yes | Yes | Yes |
| Claude Haiku 5.5 | `anthropic.claude-haiku-5-5` | Yes | Yes | Yes | Yes | Yes |
| Claude Haiku 4.5 | `anthropic.claude-haiku-4-5-20251001-v1:0` | Yes | Yes | Yes | Yes | Yes |

In most AWS regions, a request that passes the base model ID with no prefix fails with an HTTP 400 error such as this one:

```text wrap
Invocation of model ID anthropic.claude-opus-5 with on-demand throughput isn’t supported. Retry your request with the ID or ARN of an inference profile that contains this model.
```

AWS adds prefixes over a model’s life, so the table can differ from AWS’s [Anthropic model cards](https://docs.aws.amazon.com/bedrock/latest/userguide/model-cards-anthropic.html). The cards list inference profile IDs and the regions where each one works. A card can also show regions where the base model ID works on its own.
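
Because each model takes a different set of prefixes, you might pick one from an ordered list of prefixes that you accept. This sketch copies four rows from the table, so treat its data as a snapshot that can fall out of date. The `choose_profile_id` helper is hypothetical.

```python
# Snapshot of four rows from the model table; AWS can add prefixes later
SUPPORTED_PREFIXES = {
    "anthropic.claude-opus-5-6": {"global", "us"},
    "anthropic.claude-opus-5-5": {"global", "us", "eu", "jp", "au"},
    "anthropic.claude-opus-4-6-v1": {"global", "us", "eu", "au"},
    "anthropic.claude-opus-4-1-20250805-v1:0": {"us"},
}


def choose_profile_id(base_model_id: str, preferred: list[str]) -> str:
    """Hypothetical helper: use the first preferred prefix that the model takes."""
    supported = SUPPORTED_PREFIXES[base_model_id]
    for prefix in preferred:
        if prefix in supported:
            return f"{prefix}.{base_model_id}"
    raise ValueError(f"{base_model_id} takes none of these prefixes: {preferred}")


# Claude Opus 5.6 has no "eu" prefix in the table, so this falls back to "global"
print(choose_profile_id("anthropic.claude-opus-5-6", ["eu", "global"]))
```

The prefix sets where AWS routes the request, so list only the prefixes whose routing you accept.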

The Claude Mythos models in the table are available only to organizations verified through Anthropic’s verification programs, such as the [Cyber Verification Program](https://support.claude.com/en/articles/14604842).

[Model deprecations](https://platform.claude.com/docs/en/about-claude/model-deprecations) defines the lifecycle terms (Deprecated, Retired). On partner-operated platforms, the partner sets lifecycle dates, which can differ from the Claude API schedule. For the current retirement date of any model on Amazon Bedrock, see [Amazon Bedrock’s model lifecycle page](https://docs.aws.amazon.com/bedrock/latest/userguide/model-lifecycle.html).

### List available models

To print the inference profile IDs that you can call from a region, run `aws bedrock list-inference-profiles --region us-west-2`. Replace `us-west-2` with your region.
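
To get a similar list from code, you can page through the same API with Boto3. This sketch assumes a Boto3 version recent enough to include `list_inference_profiles`, and it assumes that Claude profile IDs contain `.anthropic.`. The `list_claude_profile_ids` helper is hypothetical.

```python
def list_claude_profile_ids(bedrock) -> list[str]:
    """Hypothetical helper: collect Claude inference profile IDs across all pages.

    bedrock is a Boto3 client for the "bedrock" service.
    """
    profile_ids = []
    request = {}
    while True:
        page = bedrock.list_inference_profiles(**request)
        for summary in page.get("inferenceProfileSummaries", []):
            profile_id = summary["inferenceProfileId"]
            # Assumption: Claude profile IDs look like "<prefix>.anthropic.<model>"
            if ".anthropic." in profile_id:
                profile_ids.append(profile_id)
        token = page.get("nextToken")
        if not token:  # No token means this was the last page
            return sorted(profile_ids)
        request = {"nextToken": token}
```

For example, pass it `boto3.client("bedrock", region_name="us-west-2")`.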

The following examples print the base model IDs of all the Claude models available through Bedrock:

<CodeGroup exclude="shell">
  ```bash AWS CLI
  aws bedrock list-foundation-models --region=us-west-2 --by-provider anthropic --query "modelSummaries[*].modelId"
  ```

  ```python Boto3 (Python)
  import boto3

  bedrock = boto3.client(service_name="bedrock")
  response = bedrock.list_foundation_models(byProvider="anthropic")

  for summary in response["modelSummaries"]:
      print(summary["modelId"])
  ```

  ```typescript TypeScript
  import { BedrockClient, ListFoundationModelsCommand } from "@aws-sdk/client-bedrock";

  const client = new BedrockClient({ region: "us-west-2" });

  const command = new ListFoundationModelsCommand({ byProvider: "anthropic" });
  const response = await client.send(command);

  if (response.modelSummaries) {
    for (const summary of response.modelSummaries) {
      console.log(summary.modelId);
    }
  }
  ```

  ```csharp C#
  using Amazon;
  using Amazon.Bedrock;
  using Amazon.Bedrock.Model;

  var client = new AmazonBedrockClient(RegionEndpoint.USWest2);

  var request = new ListFoundationModelsRequest
  {
      ByProvider = "anthropic"
  };

  var response = await client.ListFoundationModelsAsync(request);

  foreach (var summary in response.ModelSummaries)
  {
      Console.WriteLine(summary.ModelId);
  }
  ```

  ```go Go
  package main

  import (
  	"context"
  	"fmt"
  	"log"

  	"github.com/aws/aws-sdk-go-v2/config"
  	"github.com/aws/aws-sdk-go-v2/service/bedrock"
  )

  func main() {
  	cfg, err := config.LoadDefaultConfig(context.TODO(), config.WithRegion("us-west-2"))
  	if err != nil {
  		log.Fatal(err)
  	}

  	client := bedrock.NewFromConfig(cfg)

  	byProvider := "anthropic"
  	response, err := client.ListFoundationModels(context.TODO(), &bedrock.ListFoundationModelsInput{
  		ByProvider: &byProvider,
  	})
  	if err != nil {
  		log.Fatal(err)
  	}

  	for _, summary := range response.ModelSummaries {
  		fmt.Println(*summary.ModelId)
  	}
  }
  ```

  ```java Java
  import software.amazon.awssdk.regions.Region;
  import software.amazon.awssdk.services.bedrock.BedrockClient;
  import software.amazon.awssdk.services.bedrock.model.ListFoundationModelsRequest;
  import software.amazon.awssdk.services.bedrock.model.ListFoundationModelsResponse;
  import software.amazon.awssdk.services.bedrock.model.FoundationModelSummary;

  void main() {
      BedrockClient client = BedrockClient.builder()
          .region(Region.US_WEST_2)
          .build();

      ListFoundationModelsRequest request = ListFoundationModelsRequest.builder()
          .byProvider("anthropic")
          .build();

      ListFoundationModelsResponse response = client.listFoundationModels(request);

      for (FoundationModelSummary summary : response.modelSummaries()) {
          IO.println(summary.modelId());
      }

      client.close();
  }
  ```

  ```php PHP
  <?php

  // Load the packages installed with Composer
  require __DIR__ . '/vendor/autoload.php';

  use Aws\Bedrock\BedrockClient;

  $client = new BedrockClient([
      'region' => 'us-west-2',
      'version' => 'latest'
  ]);

  $result = $client->listFoundationModels([
      'byProvider' => 'anthropic'
  ]);

  foreach ($result['modelSummaries'] as $summary) {
      echo $summary['modelId'] . PHP_EOL;
  }
  ```

  ```ruby Ruby
  require "aws-sdk-bedrock"

  client = Aws::Bedrock::Client.new(region: "us-west-2")

  response = client.list_foundation_models({
    by_provider: "anthropic"
  })

  response.model_summaries.each do |summary|
    puts summary.model_id
  end
  ```
</CodeGroup>

### Making requests

Before you call a [Covered Model](https://platform.claude.com/docs/en/manage-claude/api-and-data-retention#model-specific-data-retention-requirements), such as Claude Opus 5.6, make sure that you meet its [data retention requirement](https://platform.claude.com/docs/en/build-with-claude/claude-on-amazon-bedrock-legacy#data-retention).

The following examples show how to generate text from Claude on Bedrock:

<Tabs>
  <Tab title="cURL">
    cURL signs the request with the AWS credentials in environment variables. For a model ID that contains a colon, use cURL 8.9.0 or later, which signs that path correctly.

    ```bash
    # Set the variables from your AWS CLI configuration
    eval "$(aws configure export-credentials --format env)"

    curl https://bedrock-runtime.us-west-2.amazonaws.com/model/global.anthropic.claude-opus-5-6/invoke \
      --aws-sigv4 "aws:amz:us-west-2:bedrock" \
      -u "$AWS_ACCESS_KEY_ID:$AWS_SECRET_ACCESS_KEY" \
      -H "x-amz-security-token: $AWS_SESSION_TOKEN" \
      -H "content-type: application/json" \
      -d '{
        "anthropic_version": "bedrock-2023-05-31",
        "max_tokens": 1024,
        "messages": [{"role": "user", "content": "Hello, world"}]
      }'
    ```
  </Tab>

  <Tab title="CLI">
    The [latest version of `ant`](https://platform.claude.com/docs/en/cli-sdks-libraries/cli/quickstart#installation) sends this request to `bedrock-runtime` when you set `ANTHROPIC_BEDROCK_REGION` or pass `--bedrock-region`. It signs the request with credentials from the default AWS credential chain, unless `AWS_BEARER_TOKEN_BEDROCK` is set.

    The following settings take precedence over the region and can send the request elsewhere, so leave them unset:

    * `ANTHROPIC_API_KEY` and `ANTHROPIC_AUTH_TOKEN`
    * An `ant` profile set with `--profile` or `ANTHROPIC_PROFILE`
    * [Workload Identity Federation](https://platform.claude.com/docs/en/manage-claude/workload-identity-federation) variables
    * Settings for other cloud platforms

    To check, run `ant auth status` with the same region setting, and confirm that the `Bedrock` row is marked `(active)`.

    ```bash
    ANTHROPIC_BEDROCK_REGION=us-west-2 ant messages create \
      --model global.anthropic.claude-opus-5-6 \
      --max-tokens 1024 \
      --message '{role: user, content: "Hello, world"}'
    ```

    By default, the CLI sends [API version `2026-10-21`](https://platform.claude.com/docs/en/api/versioning), which the models numbered 4.6 or lower in the [model table](https://platform.claude.com/docs/en/build-with-claude/claude-on-amazon-bedrock-legacy#api-model-ids) don’t support on Amazon Bedrock. To call them, set `anthropic_version` to `bedrock-2023-05-31` in a [request body on stdin](https://platform.claude.com/docs/en/cli-sdks-libraries/cli/using#stdin), as in [Send a beta through InvokeModel](https://platform.claude.com/docs/en/build-with-claude/claude-on-amazon-bedrock-legacy#send-a-beta-through-invoke-model).
  </Tab>

  <Tab title="Python">
    ```python
    from anthropic import AnthropicBedrock

    client = AnthropicBedrock(
        # Authenticate by either providing the following keys or using the default AWS credential providers, such as
        # ~/.aws/credentials or the "AWS_SECRET_ACCESS_KEY" and "AWS_ACCESS_KEY_ID" environment variables.
        aws_access_key="<access key>",
        aws_secret_key="<secret key>",
        # Temporary credentials can be used with aws_session_token.
        # Read more at https://docs.aws.amazon.com/IAM/latest/UserGuide/id_credentials_temp.html.
        aws_session_token="<session_token>",
        # aws_region changes the AWS region to which the request is made. If it is not provided, the SDK reads
        # AWS_REGION / AWS_DEFAULT_REGION, then the region configured for your boto3 session or AWS profile
        # (including ~/.aws/config), and raises ValueError if no region can be resolved.
        aws_region="us-west-2",
    )

    message = client.messages.create(
        model="global.anthropic.claude-opus-4-6-v1",
        max_tokens=256,
        messages=[{"role": "user", "content": "Hello, world"}],
    )
    print(message.content)
    ```
  </Tab>

  <Tab title="TypeScript">
    ```typescript
    import AnthropicBedrock from "@anthropic-ai/bedrock-sdk";

    const client = new AnthropicBedrock({
      // Authenticate by either providing the following keys or using
      // the default AWS credential providers, such as
      // ~/.aws/credentials or the "AWS_SECRET_ACCESS_KEY" and
      // "AWS_ACCESS_KEY_ID" environment variables.
      awsAccessKey: "<access key>",
      awsSecretKey: "<secret key>",

      // Temporary credentials can be used with awsSessionToken.
      // Read more at https://docs.aws.amazon.com/IAM/latest/UserGuide/id_credentials_temp.html.
      awsSessionToken: "<session_token>",

      // awsRegion changes the AWS region to which the request
      // is made. By default, the SDK reads AWS_REGION, and if
      // that's not present, defaults to us-east-1. Note that
      // the SDK does not read ~/.aws/config for the region.
      awsRegion: "us-west-2"
    });

    const message = await client.messages.create({
      model: "global.anthropic.claude-opus-4-6-v1",
      max_tokens: 256,
      messages: [{ role: "user", content: "Hello, world" }]
    });
    console.log(message);
    ```
  </Tab>

  <Tab title="C#">
    ```csharp
    using Anthropic.Bedrock;
    using Anthropic.Models.Messages;

    AnthropicBedrockClient client = new(
        await AnthropicBedrockCredentialsHelper.FromEnv()
        ?? throw new InvalidOperationException("AWS credentials not configured.")
    );

    var response = await client.Messages.Create(new MessageCreateParams
    {
        Model = "global.anthropic.claude-opus-4-6-v1",
        MaxTokens = 256,
        Messages = [new() { Role = Role.User, Content = "Hello, world" }],
    });

    Console.WriteLine(
        string.Join("", response.Content
            .Select(block => block.Value)
            .OfType<TextBlock>()
            .Select(textBlock => textBlock.Text)));
    ```
  </Tab>

  <Tab title="Go">
    ```go
    package main

    import (
    	"context"
    	"fmt"

    	"github.com/anthropics/anthropic-sdk-go"
    	"github.com/anthropics/anthropic-sdk-go/bedrock"
    )

    func main() {
    	// Uses default AWS credential provider chain
    	client := anthropic.NewClient(
    		bedrock.WithLoadDefaultConfig(context.Background()),
    	)

    	message, err := client.Messages.New(context.Background(), anthropic.MessageNewParams{
    		Model:     "global.anthropic.claude-opus-4-6-v1",
    		MaxTokens: 256,
    		Messages: []anthropic.MessageParam{
    			anthropic.NewUserMessage(anthropic.NewTextBlock("Hello, world")),
    		},
    	})
    	if err != nil {
    		panic(err)
    	}
    	fmt.Println(message.Content)
    }
    ```
  </Tab>

  <Tab title="Java">
    ```java
    import com.anthropic.bedrock.backends.BedrockBackend;
    import com.anthropic.client.AnthropicClient;
    import com.anthropic.client.okhttp.AnthropicOkHttpClient;
    import com.anthropic.models.messages.Message;
    import com.anthropic.models.messages.MessageCreateParams;

    void main() {
        // Uses default AWS credential provider chain
        AnthropicClient client = AnthropicOkHttpClient.builder()
            .backend(BedrockBackend.fromEnv())
            .build();

        Message message = client
            .messages()
            .create(
                MessageCreateParams.builder()
                    .model("global.anthropic.claude-opus-4-6-v1")
                    .maxTokens(256)
                    .addUserMessage("Hello, world")
                    .build()
            );

        IO.println(message.content());
    }
    ```
  </Tab>

  <Tab title="PHP">
    ```php
    <?php

    // Load the packages installed with Composer
    require __DIR__ . '/vendor/autoload.php';

    use Anthropic\Bedrock;

    $client = Bedrock\Client::withCredentials(
        accessKeyId: getenv('AWS_ACCESS_KEY_ID'),
        secretAccessKey: getenv('AWS_SECRET_ACCESS_KEY'),
        region: 'us-west-2',
        securityToken: getenv('AWS_SESSION_TOKEN'),
    );

    $message = $client->messages->create(
        maxTokens: 256,
        messages: [
            ['role' => 'user', 'content' => 'Hello, world']
        ],
        model: 'global.anthropic.claude-opus-4-6-v1',
    );
    echo $message->content[0]->text;
    ```
  </Tab>

  <Tab title="Ruby">
    ```ruby
    require "anthropic"

    client = Anthropic::BedrockClient.new

    message = client.messages.create(
      model: "global.anthropic.claude-opus-4-6-v1",
      max_tokens: 256,
      messages: [{role: "user", content: "Hello, world"}]
    )

    puts message.content.first.text
    ```
  </Tab>

  <Tab title="Rust">
    ```rust
    use anthropic::{
        platforms::bedrock,
        types::messages::{MessageCreateParams, MessageParam},
    };

    #[tokio::main]
    async fn main() -> anthropic::Result<()> {
        // Uses the default AWS credential providers, such as ~/.aws/credentials or the
        // AWS_ACCESS_KEY_ID and AWS_SECRET_ACCESS_KEY environment variables.
        let client = bedrock::ClientBuilder::from_env()
            .region("us-west-2")
            // Required for models numbered 4.6 or lower
            .default_header("anthropic-version", "bedrock-2023-05-31")
            .build()?;

        let model = "global.anthropic.claude-opus-4-6-v1";
        let question = MessageParam::user("Hello, world");
        let params = MessageCreateParams::builder()
            .model(model)
            .max_tokens(256)
            .messages([question])
            .build();
        let message = client.messages().create(params).await?;
        println!("{}", message.text());
        Ok(())
    }
    ```
  </Tab>

  <Tab title="Boto3 (Python)">
    ```python
    import boto3
    import json

    bedrock = boto3.client(service_name="bedrock-runtime")
    body = json.dumps(
        {
            "max_tokens": 256,
            "messages": [{"role": "user", "content": "Hello, world"}],
            "anthropic_version": "bedrock-2023-05-31",
        }
    )

    response = bedrock.invoke_model(
        body=body, modelId="global.anthropic.claude-opus-5-6"
    )

    response_body = json.loads(response.get("body").read())
    print(response_body.get("content"))
    ```
  </Tab>
</Tabs>
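
The response’s `content` field is a list of blocks rather than a string. The following sketch wraps the Boto3 request and joins the text blocks. It assumes that each text block has `type` set to `text` and a `text` field, and the `invoke_text` helper is hypothetical.

```python
import json


def invoke_text(bedrock_runtime, model_id: str, prompt: str, max_tokens: int = 256) -> str:
    """Hypothetical helper: send one user message and return the response text.

    bedrock_runtime is a Boto3 client for the "bedrock-runtime" service.
    """
    body = json.dumps(
        {
            "anthropic_version": "bedrock-2023-05-31",
            "max_tokens": max_tokens,
            "messages": [{"role": "user", "content": prompt}],
        }
    )
    # The model ID is a request parameter, not part of the JSON body
    response = bedrock_runtime.invoke_model(modelId=model_id, body=body)
    payload = json.loads(response["body"].read())
    # Assumption: text blocks look like {"type": "text", "text": "..."}; skip other types
    return "".join(
        block["text"] for block in payload["content"] if block["type"] == "text"
    )
```

For example, pass it `boto3.client("bedrock-runtime", region_name="us-west-2")` and the model ID `global.anthropic.claude-opus-5-6`.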

For details, see [SDKs, CLI, and libraries](https://platform.claude.com/docs/en/cli-sdks-libraries/overview) and the [Amazon Bedrock documentation](https://docs.aws.amazon.com/bedrock/).

### Send a beta through InvokeModel

The SDK and the `ant` CLI call the InvokeModel API on this endpoint. InvokeModel reads betas from the `anthropic_beta` array in the request body, not from a header.
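
If you call InvokeModel through an AWS SDK such as Boto3, you add that array yourself. A minimal sketch follows. The `build_invoke_body` helper is hypothetical, and leaving out `anthropic_beta` when there are no betas is a choice made for this example.

```python
import json


def build_invoke_body(messages, max_tokens, betas=(), **params) -> str:
    """Hypothetical helper: build an InvokeModel body with betas in the JSON."""
    body = {
        "anthropic_version": "bedrock-2023-05-31",
        "max_tokens": max_tokens,
        "messages": messages,
        **params,  # Extra top-level fields, such as "compaction"
    }
    if betas:
        # Betas go in the request body, not in a header
        body["anthropic_beta"] = list(betas)
    return json.dumps(body)


body = build_invoke_body(
    messages=[{"role": "user", "content": "Name the main entities for a recipe app."}],
    max_tokens=16000,
    betas=["compact-2026-09-04"],
    compaction={"type": "summarize"},
)
print(body)
```

Pass the result as the `body` argument of `invoke_model`.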

If you use the SDK, install the version in [Install an SDK for accessing Bedrock](https://platform.claude.com/docs/en/build-with-claude/claude-on-amazon-bedrock-legacy#install-an-sdk-for-accessing-bedrock).

This request sends the `compact-2026-09-04` beta to summarize a conversation with [compaction on demand on Bedrock](https://platform.claude.com/docs/en/build-with-claude/claude-on-amazon-bedrock-legacy#compaction-on-demand-on-bedrock):

<CodeGroup>
  <CodeGroupItem>
    ```bash cURL
    curl https://bedrock-runtime.us-west-2.amazonaws.com/model/global.anthropic.claude-opus-5-6/invoke \
      --aws-sigv4 "aws:amz:us-west-2:bedrock" \
      -u "$AWS_ACCESS_KEY_ID:$AWS_SECRET_ACCESS_KEY" \
      -H "x-amz-security-token: $AWS_SESSION_TOKEN" \
      -H "content-type: application/json" \
      -d '{
        "anthropic_version": "bedrock-2023-05-31",
        "anthropic_beta": ["compact-2026-09-04"],
        "max_tokens": 16000,
        "messages": [
          {"role": "user", "content": "Name the main entities for a recipe app."},
          {"role": "assistant", "content": "Recipe, Ingredient, and Step."},
          {"role": "user", "content": "Now suggest field names for Recipe."}
        ],
        "compaction": {"type": "summarize"}
      }'
    ```

    To set the credential variables, see [Making requests](https://platform.claude.com/docs/en/build-with-claude/claude-on-amazon-bedrock-legacy#making-requests).
  </CodeGroupItem>

  <CodeGroupItem>
    ```bash CLI
    ANTHROPIC_BEDROCK_REGION=us-west-2 ant beta:messages create \
      --beta compact-2026-09-04 <<'YAML'
    anthropic_version: bedrock-2023-05-31
    model: global.anthropic.claude-opus-5-6
    max_tokens: 16000
    messages:
      - role: user
        content: Name the main entities for a recipe app.
      - role: assistant
        content: Recipe, Ingredient, and Step.
      - role: user
        content: Now suggest field names for Recipe.
    compaction:
      type: summarize
    YAML
    ```

    The CLI puts the beta in the request body. For the API version and the settings to leave unset, see [Making requests](https://platform.claude.com/docs/en/build-with-claude/claude-on-amazon-bedrock-legacy#making-requests).
  </CodeGroupItem>

  ```python Python
  from anthropic import AnthropicBedrock

  client = AnthropicBedrock(aws_region="us-west-2")

  response = client.beta.messages.create(
      model="global.anthropic.claude-opus-4-6-v1",
      max_tokens=16000,
      # The SDK puts this in the request body
      betas=["compact-2026-09-04"],
      messages=[
          {"role": "user", "content": "Name the main entities for a recipe app."},
          {"role": "assistant", "content": "Recipe, Ingredient, and Step."},
          {"role": "user", "content": "Now suggest field names for Recipe."},
      ],
      compaction={"type": "summarize"},
  )
  print(f"Stop reason: {response.stop_reason}")
  ```

  ```typescript TypeScript
  import AnthropicBedrock from "@anthropic-ai/bedrock-sdk";

  const client = new AnthropicBedrock({ awsRegion: "us-west-2" });

  const response = await client.beta.messages.create({
    model: "global.anthropic.claude-opus-4-6-v1",
    max_tokens: 16000,
    // The SDK puts this in the request body
    betas: ["compact-2026-09-04"],
    messages: [
      { role: "user", content: "Name the main entities for a recipe app." },
      { role: "assistant", content: "Recipe, Ingredient, and Step." },
      { role: "user", content: "Now suggest field names for Recipe." }
    ],
    compaction: { type: "summarize" }
  });
  console.log(`Stop reason: ${response.stop_reason}`);
  ```

  ```csharp C#
  using Anthropic.Bedrock;
  using Anthropic.Models.Beta;
  using Anthropic.Models.Beta.Messages;

  AnthropicBedrockClient client = new(
      await AnthropicBedrockCredentialsHelper.FromEnv()
      ?? throw new InvalidOperationException("AWS credentials not configured.")
  );

  var response = await client.Beta.Messages.Create(new MessageCreateParams
  {
      Model = "global.anthropic.claude-opus-4-6-v1",
      MaxTokens = 16000,
      // The SDK puts this in the request body
      Betas = [AnthropicBeta.Compact2026_09_04],
      Messages =
      [
          new() { Role = Role.User, Content = "Name the main entities for a recipe app." },
          new() { Role = Role.Assistant, Content = "Recipe, Ingredient, and Step." },
          new() { Role = Role.User, Content = "Now suggest field names for Recipe." },
      ],
      Compaction = new BetaCompactionConfig(), // type defaults to "summarize"
  });

  Console.WriteLine($"Stop reason: {response.StopReason?.Raw()}");
  ```

  ```go Go
  package main

  import (
  	"context"
  	"fmt"
  	"log"

  	"github.com/anthropics/anthropic-sdk-go"
  	"github.com/anthropics/anthropic-sdk-go/bedrock"
  )

  func main() {
  	ctx := context.Background()
  	// Uses default AWS credential provider chain
  	client := anthropic.NewClient(bedrock.WithLoadDefaultConfig(ctx))

  	response, err := client.Beta.Messages.New(ctx, anthropic.BetaMessageNewParams{
  		Model:     "global.anthropic.claude-opus-4-6-v1",
  		MaxTokens: 16000,
  		// The SDK puts this in the request body
  		Betas: []anthropic.AnthropicBeta{anthropic.AnthropicBetaCompact2026_09_04},
  		Messages: []anthropic.BetaMessageParam{
  			anthropic.NewBetaUserMessage(
  				anthropic.NewBetaTextBlock("Name the main entities for a recipe app."),
  			),
  			{
  				Role: anthropic.BetaMessageParamRoleAssistant,
  				Content: []anthropic.BetaContentBlockParamUnion{
  					anthropic.NewBetaTextBlock("Recipe, Ingredient, and Step."),
  				},
  			},
  			anthropic.NewBetaUserMessage(
  				anthropic.NewBetaTextBlock("Now suggest field names for Recipe."),
  			),
  		},
  		Compaction: anthropic.BetaCompactionConfigUnionParam{
  			OfSummarize: &anthropic.BetaSummarizeCompactionParam{},
  		},
  	})
  	if err != nil {
  		log.Fatal(err)
  	}
  	fmt.Println("Stop reason:", response.StopReason)
  }
  ```

  ```java Java
  import com.anthropic.bedrock.backends.BedrockBackend;
  import com.anthropic.client.okhttp.AnthropicOkHttpClient;
  import com.anthropic.models.beta.AnthropicBeta;
  import com.anthropic.models.beta.messages.BetaCompactionConfig;
  import com.anthropic.models.beta.messages.MessageCreateParams;

  void main() {
      var client = AnthropicOkHttpClient.builder()
          .backend(BedrockBackend.fromEnv())
          .build();

      var params = MessageCreateParams.builder()
          .model("global.anthropic.claude-opus-4-6-v1")
          .maxTokens(16000)
          // The SDK puts this in the request body
          .addBeta(AnthropicBeta.COMPACT_2026_09_04)
          .addUserMessage("Name the main entities for a recipe app.")
          .addAssistantMessage("Recipe, Ingredient, and Step.")
          .addUserMessage("Now suggest field names for Recipe.")
          .compaction(BetaCompactionConfig.builder().build()) // type defaults to "summarize"
          .build();

      var response = client.beta().messages().create(params);
      response.stopReason().ifPresent(reason -> IO.println("Stop reason: " + reason));
  }
  ```

  ```php PHP
  <?php

  use Anthropic\Bedrock\Client;
  use Anthropic\Beta\AnthropicBeta;
  use Anthropic\Beta\Messages\BetaCompactionConfig;

  $client = Client::fromEnvironment(region: 'us-west-2');

  $response = $client->beta->messages->create(
      model: 'global.anthropic.claude-opus-4-6-v1',
      maxTokens: 16000,
      // The SDK puts this in the request body
      betas: [AnthropicBeta::COMPACT_2026_09_04],
      messages: [
          ['role' => 'user', 'content' => 'Name the main entities for a recipe app.'],
          ['role' => 'assistant', 'content' => 'Recipe, Ingredient, and Step.'],
          ['role' => 'user', 'content' => 'Now suggest field names for Recipe.'],
      ],
      compaction: BetaCompactionConfig::with(), // type defaults to 'summarize'
  );

  echo "Stop reason: {$response->stopReason}", PHP_EOL;
  ```

  ```ruby Ruby
  require "anthropic"

  client = Anthropic::BedrockClient.new(aws_region: "us-west-2")

  response = client.beta.messages.create(
    model: "global.anthropic.claude-opus-4-6-v1",
    max_tokens: 16000,
    messages: [
      { role: "user", content: "Name the main entities for a recipe app." },
      { role: "assistant", content: "Recipe, Ingredient, and Step." },
      { role: "user", content: "Now suggest field names for Recipe." }
    ],
    compaction: { type: "summarize" },
    # This SDK version sends betas as a header, so set the body field instead
    request_options: { extra_body: { anthropic_beta: ["compact-2026-09-04"] } }
  )
  puts "Stop reason: #{response.stop_reason}"
  ```

  ```rust Rust
  use anthropic::{
      platforms::bedrock,
      types::beta::{
          AnthropicBeta,
          messages::{BetaCompactionConfig, BetaMessageParam, MessageCreateParams},
      },
  };

  #[tokio::main]
  async fn main() -> anthropic::Result<()> {
      let client = bedrock::ClientBuilder::from_env()
          .region("us-west-2")
          // Required for models numbered 4.6 or lower
          .default_header("anthropic-version", "bedrock-2023-05-31")
          .build()?;

      let params = MessageCreateParams::builder()
          .model("global.anthropic.claude-opus-4-6-v1")
          .max_tokens(16_000)
          // The SDK puts this in the request body
          .add_beta(AnthropicBeta::Compact2026_09_04)
          .messages([
              BetaMessageParam::user("Name the main entities for a recipe app."),
              BetaMessageParam::assistant("Recipe, Ingredient, and Step."),
              BetaMessageParam::user("Now suggest field names for Recipe."),
          ])
          .compaction(BetaCompactionConfig::summarize())
          .build();
      let response = client.beta().messages().create(params).await?;
      if let Some(stop_reason) = response.stop_reason {
          println!("Stop reason: {stop_reason}");
      }
      Ok(())
  }
  ```

  ```python Boto3 (Python)
  import json

  import boto3

  bedrock = boto3.client(service_name="bedrock-runtime", region_name="us-west-2")

  body = {
      "anthropic_version": "bedrock-2023-05-31",
      "anthropic_beta": ["compact-2026-09-04"],
      "max_tokens": 16000,
      "messages": [
          {"role": "user", "content": "Name the main entities for a recipe app."},
          {"role": "assistant", "content": "Recipe, Ingredient, and Step."},
          {"role": "user", "content": "Now suggest field names for Recipe."},
      ],
      "compaction": {"type": "summarize"},
  }

  response = bedrock.invoke_model(
      modelId="global.anthropic.claude-opus-5-6", body=json.dumps(body)
  )
  message = json.loads(response["body"].read())
  print(f"Stop reason: {message['stop_reason']}")
  ```
</CodeGroup>

To send a different beta, replace the compaction beta name and parameter with the ones for your beta.
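Only two parts of an InvokeModel body change from one beta to the next: the name in `anthropic_beta` and the parameters that the beta enables. The following minimal sketch isolates those two parts. The `build_beta_body` helper is hypothetical, and it assumes the beta’s parameters are top-level body fields, as `compaction` is.

```python
import json


def build_beta_body(messages, beta, beta_params, max_tokens=1024):
    """Hypothetical helper: return an InvokeModel body that enables one beta."""
    body = {
        "anthropic_version": "bedrock-2023-05-31",
        # The beta name goes in the request body
        "anthropic_beta": [beta],
        "max_tokens": max_tokens,
        "messages": messages,
    }
    # Assumption: the beta's parameters are top-level body fields
    body.update(beta_params)
    return json.dumps(body)


body = build_beta_body(
    messages=[{"role": "user", "content": "Name the main entities for a recipe app."}],
    beta="compact-2026-09-04",
    beta_params={"compaction": {"type": "summarize"}},
)
print(body)
```

Pass the returned string as the `body` argument of Boto3’s `invoke_model`.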

### Bearer token authentication

You can authenticate with Bedrock by using a bearer token instead of AWS credentials. This is useful in corporate environments where teams need Bedrock access without managing AWS credentials, IAM roles, or account-level permissions.

Set the `AWS_BEARER_TOKEN_BEDROCK` environment variable to your token. The SDK reads the variable when it resolves credentials from the environment.

You can also pass the token to an SDK client. These examples send a request with a bearer token:

<Tabs>
  <Tab title="cURL">
    This section shows how to configure a bearer token in an SDK client, which also reads the token from the `AWS_BEARER_TOKEN_BEDROCK` environment variable. To make direct HTTP requests with a bearer token, see the [Amazon Bedrock documentation](https://docs.aws.amazon.com/bedrock/).
  </Tab>

  <Tab title="CLI">
    The `ant` CLI reads the token from the `AWS_BEARER_TOKEN_BEDROCK` environment variable. For the settings to leave unset and the models that need an earlier API version, see [Making requests](https://platform.claude.com/docs/en/build-with-claude/claude-on-amazon-bedrock-legacy#making-requests).

    ```bash
    AWS_BEARER_TOKEN_BEDROCK="your-bearer-token" \
      ANTHROPIC_BEDROCK_REGION=us-west-2 \
      ant messages create \
        --model us.anthropic.claude-opus-5-6 \
        --max-tokens 1024 \
        --message '{role: user, content: "Hello!"}'
    ```
  </Tab>

  <Tab title="Python">
    ```python
    from anthropic import AnthropicBedrock

    client = AnthropicBedrock(
        api_key="your-bearer-token",
        aws_region="us-west-2",
    )

    message = client.messages.create(
        model="us.anthropic.claude-opus-4-6-v1",
        max_tokens=1024,
        messages=[{"role": "user", "content": "Hello!"}],
    )
    print(message.content)
    ```
  </Tab>

  <Tab title="TypeScript">
    ```typescript
    import AnthropicBedrock from "@anthropic-ai/bedrock-sdk";

    const client = new AnthropicBedrock({
      apiKey: "your-bearer-token",
      awsRegion: "us-west-2"
    });

    const message = await client.messages.create({
      model: "us.anthropic.claude-opus-4-6-v1",
      max_tokens: 1024,
      messages: [{ role: "user", content: "Hello!" }]
    });
    console.log(message);
    ```
  </Tab>

  <Tab title="C#">
    ```csharp
    using Anthropic.Bedrock;
    using Anthropic.Models.Messages;

    var client = new AnthropicBedrockClient(
        new AnthropicBedrockApiTokenCredentials
        {
            BearerToken = "your-bearer-token",
            Region = "us-west-2",
        }
    );

    var response = await client.Messages.Create(new MessageCreateParams
    {
        Model = "us.anthropic.claude-opus-4-6-v1",
        MaxTokens = 1024,
        Messages = [new() { Role = Role.User, Content = "Hello!" }],
    });
    ```
  </Tab>

  <Tab title="Go">
    ```go
    package main

    import (
    	"context"
    	"fmt"

    	"github.com/anthropics/anthropic-sdk-go"
    	"github.com/anthropics/anthropic-sdk-go/bedrock"
    	"github.com/aws/aws-sdk-go-v2/aws"
    )

    func main() {
    	cfg := aws.Config{
    		Region:                  "us-west-2",
    		BearerAuthTokenProvider: bedrock.NewStaticBearerTokenProvider("your-bearer-token"),
    	}
    	client := anthropic.NewClient(
    		bedrock.WithConfig(cfg),
    	)

    	message, err := client.Messages.New(context.TODO(), anthropic.MessageNewParams{
    		Model:     "us.anthropic.claude-opus-4-6-v1",
    		MaxTokens: 1024,
    		Messages: []anthropic.MessageParam{
    			anthropic.NewUserMessage(anthropic.NewTextBlock("Hello!")),
    		},
    	})
    	if err != nil {
    		panic(err)
    	}
    	fmt.Println(message.Content[0].Text)
    }
    ```
  </Tab>

  <Tab title="Java">
    ```java
    import com.anthropic.bedrock.backends.BedrockBackend;
    import com.anthropic.client.AnthropicClient;
    import com.anthropic.client.okhttp.AnthropicOkHttpClient;
    import com.anthropic.models.messages.MessageCreateParams;
    import software.amazon.awssdk.regions.Region;

    void main() {
        // Option 1: Set AWS_BEARER_TOKEN_BEDROCK environment variable and use fromEnv()
        AnthropicClient client = AnthropicOkHttpClient.builder()
            .backend(BedrockBackend.fromEnv())
            .build();

        // Option 2: Provide the token programmatically
        client = AnthropicOkHttpClient.builder()
            .backend(BedrockBackend.builder()
                .apiKey("your-bearer-token")
                .region(Region.US_WEST_2)
                .build())
            .build();

        MessageCreateParams params = MessageCreateParams.builder()
            .model("us.anthropic.claude-opus-4-6-v1")
            .maxTokens(1024)
            .addUserMessage("Hello!")
            .build();

        client.messages().create(params).content().stream()
            .flatMap(block -> block.text().stream())
            .forEach(textBlock -> IO.println(textBlock.text()));
    }
    ```
  </Tab>

  <Tab title="PHP">
    ```php
    <?php

    use Anthropic\Bedrock;

    $client = Bedrock\Client::withApiKey('your-bearer-token', 'us-west-2');

    $message = $client->messages->create(
        maxTokens: 1024,
        messages: [
            ['role' => 'user', 'content' => 'Hello!']
        ],
        model: 'us.anthropic.claude-opus-4-6-v1',
    );
    echo $message->content[0]->text;
    ```
  </Tab>

  <Tab title="Ruby">
    ```ruby
    require "anthropic"

    client = Anthropic::BedrockClient.new(
      api_key: "your-bearer-token",
      aws_region: "us-west-2"
    )

    message = client.messages.create(
      model: "us.anthropic.claude-opus-4-6-v1",
      max_tokens: 1024,
      messages: [{role: "user", content: "Hello!"}]
    )
    puts message.content.first.text
    ```
  </Tab>

  <Tab title="Rust">
    ```rust
    use anthropic::{
        platforms::bedrock,
        types::messages::{MessageCreateParams, MessageParam},
    };

    #[tokio::main]
    async fn main() -> anthropic::Result<()> {
        let client = bedrock::ClientBuilder::from_env()
            .auth(bedrock::Auth::ApiKey("your-bearer-token".into()))
            .region("us-west-2")
            // Required for models numbered 4.6 or lower
            .default_header("anthropic-version", "bedrock-2023-05-31")
            .build()?;

        let model = "us.anthropic.claude-opus-4-6-v1";
        let question = MessageParam::user("Hello!");
        let params = MessageCreateParams::builder()
            .model(model)
            .max_tokens(1024)
            .messages([question])
            .build();
        let message = client.messages().create(params).await?;
        println!("{}", message.text());
        Ok(())
    }
    ```
  </Tab>
</Tabs>
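Without an SDK, a bearer token replaces SigV4 request signing. The following minimal sketch sends an InvokeModel request with only the Python standard library. It assumes Bedrock accepts the token in an `Authorization: Bearer` header, so confirm that against the Amazon Bedrock documentation. The `build_invoke_request` helper is hypothetical.

```python
import json
import os
import urllib.parse
import urllib.request


def build_invoke_request(token, region, model_id, prompt):
    """Hypothetical helper: build a POST request for the InvokeModel endpoint."""
    model_path = urllib.parse.quote(model_id, safe="")
    url = f"https://bedrock-runtime.{region}.amazonaws.com/model/{model_path}/invoke"
    body = {
        "anthropic_version": "bedrock-2023-05-31",
        "max_tokens": 1024,
        "messages": [{"role": "user", "content": prompt}],
    }
    return urllib.request.Request(
        url,
        data=json.dumps(body).encode("utf-8"),
        headers={
            # Assumption: the token is sent as a standard bearer credential
            "Authorization": f"Bearer {token}",
            "Content-Type": "application/json",
        },
        method="POST",
    )


# Send the request only when a token is configured
token = os.environ.get("AWS_BEARER_TOKEN_BEDROCK")
if token:
    request = build_invoke_request(
        token, "us-west-2", "us.anthropic.claude-opus-5-6", "Hello!"
    )
    with urllib.request.urlopen(request) as response:
        print(json.load(response)["content"])
```

Reading the token from the environment keeps it out of source control.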

## Activity logging

Bedrock provides an [invocation logging service](https://docs.aws.amazon.com/bedrock/latest/userguide/model-invocation-logging.html) that lets you log the prompts and completions associated with your usage.

Anthropic recommends that you keep logs on at least a 30-day rolling basis so you can understand your activity and investigate potential misuse.

<Note>
  Turning on this service does not give AWS or Anthropic any access to your content.
</Note>
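One way to meet the 30-day recommendation is to deliver invocation logs to CloudWatch Logs and set a retention policy on the log group. The following minimal sketch assumes the log group and an IAM role that can write to it already exist. The `enable_invocation_logging` helper is hypothetical, and you should check the `loggingConfig` fields against the Boto3 reference for your version.

```python
def enable_invocation_logging(bedrock, logs, log_group, role_arn, days=30):
    """Hypothetical helper: log text invocations and keep them for `days` days.

    `bedrock` and `logs` are Boto3 clients for the "bedrock" and "logs" services.
    Assumption: the log group and the IAM role already exist.
    """
    if days < 30:
        raise ValueError("Keep logs for at least 30 days")

    # CloudWatch Logs accepts only specific retention values; 30 is one of them
    logs.put_retention_policy(logGroupName=log_group, retentionInDays=days)

    # Deliver text prompts and completions to the log group
    bedrock.put_model_invocation_logging_configuration(
        loggingConfig={
            "cloudWatchConfig": {"logGroupName": log_group, "roleArn": role_arn},
            "textDataDeliveryEnabled": True,
        }
    )
```

Logging is configured through the `bedrock` client, not the `bedrock-runtime` client that sends inference requests.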

## Feature support

To check a feature that isn’t listed here, find it in [Features overview](https://platform.claude.com/docs/en/build-with-claude/overview) and read the Availability section on its page. That section calls this endpoint Amazon Bedrock (`bedrock-runtime`).

### Supported feature highlights

* [Messages API](https://platform.claude.com/docs/en/api/messages/create)
* [Prompt caching](https://platform.claude.com/docs/en/build-with-claude/prompt-caching)
* [Token counting](https://platform.claude.com/docs/en/build-with-claude/token-counting) on [select models](https://platform.claude.com/docs/en/build-with-claude/token-counting#feature-availability), through Amazon Bedrock’s [`CountTokens` API](https://docs.aws.amazon.com/bedrock/latest/userguide/count-tokens.html) with an AWS SDK
* [Thinking](https://platform.claude.com/docs/en/build-with-claude/thinking)
* [Tool use](https://platform.claude.com/docs/en/agents-and-tools/tool-use/overview), including the [Bash tool](https://platform.claude.com/docs/en/agents-and-tools/tool-use/bash-tool), [Computer use tool](https://platform.claude.com/docs/en/agents-and-tools/tool-use/computer-use-tool), [Memory tool](https://platform.claude.com/docs/en/agents-and-tools/tool-use/memory-tool), and [Text editor tool](https://platform.claude.com/docs/en/agents-and-tools/tool-use/text-editor-tool)
* [Citations](https://platform.claude.com/docs/en/build-with-claude/citations)
* [Compaction on demand on Bedrock](https://platform.claude.com/docs/en/build-with-claude/claude-on-amazon-bedrock-legacy#compaction-on-demand-on-bedrock), in beta on [supported models](https://platform.claude.com/docs/en/build-with-claude/compaction-on-demand#feature-availability) through the InvokeModel API
* [Structured outputs](https://platform.claude.com/docs/en/build-with-claude/structured-outputs)
* [Resumable Messages](https://platform.claude.com/docs/en/build-with-claude/resumption), in beta, through the InvokeModel API
* [User profiles](https://platform.claude.com/docs/en/manage-claude/user-profiles), on [models that accept a user profile ID](https://platform.claude.com/docs/en/manage-claude/user-profiles/platforms#amazon-bedrock-models) (send the ID in the [request body](https://platform.claude.com/docs/en/manage-claude/user-profiles/platforms#send-the-id-on-amazon-bedrock), not in a header)
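Token counting goes through Bedrock’s `CountTokens` API with an AWS SDK. The following minimal sketch wraps an InvokeModel body in a Boto3 `count_tokens` call. It assumes a Boto3 version that includes the operation and a model that supports it. The `count_input_tokens` helper is hypothetical.

```python
import json


def count_input_tokens(runtime, model_id, messages):
    """Hypothetical helper: count input tokens without running inference.

    `runtime` is a Boto3 client for the "bedrock-runtime" service.
    """
    # The same body you would send to InvokeModel
    body = json.dumps(
        {
            "anthropic_version": "bedrock-2023-05-31",
            "max_tokens": 1024,
            "messages": messages,
        }
    )
    # Assumption: this Boto3 version and model support CountTokens
    response = runtime.count_tokens(
        modelId=model_id, input={"invokeModel": {"body": body}}
    )
    return response["inputTokens"]
```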

### Features not supported

* Input sources (URL sources for images and documents, Files API)
* Server-side tools (code execution, web search, web fetch, advisor)
* Agent infrastructure (Agent Skills, MCP connector, programmatic tool calling)
* API endpoints (Message Batches, Models, Admin, Compliance, Usage and Cost)
* Claude Managed Agents
* Server-side fallback (the [`fallbacks` parameter](https://platform.claude.com/docs/en/build-with-claude/refusals-and-fallback/server-side-fallback); use the [client-side fallback](https://platform.claude.com/docs/en/build-with-claude/refusals-and-fallback/client-side-fallback) pattern instead)
* Automatic prompt caching (the [top-level `cache_control` field](https://platform.claude.com/docs/en/build-with-claude/prompt-caching#automatic-caching); use [explicit cache breakpoints](https://platform.claude.com/docs/en/build-with-claude/prompt-caching#explicit-cache-breakpoints) instead)
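With an explicit cache breakpoint, `cache_control` moves from the top level of the request to the last content block you want cached. The following minimal sketch marks a system prompt as the breakpoint. The `build_cached_body` helper and the sample text are hypothetical, and the sketch assumes your real prompt meets the model’s minimum cacheable length.

```python
import json


def build_cached_body(system_text, question):
    """Hypothetical helper: InvokeModel body with one explicit cache breakpoint."""
    return {
        "anthropic_version": "bedrock-2023-05-31",
        "max_tokens": 1024,
        "system": [
            {
                "type": "text",
                "text": system_text,
                # The breakpoint sits on the block, not at the top level of the body
                "cache_control": {"type": "ephemeral"},
            }
        ],
        "messages": [{"role": "user", "content": question}],
    }


# Placeholder text; a real prompt must meet the minimum cacheable length
body = build_cached_body("Long, reusable instructions.", "Summarize the rules.")
print(json.dumps(body, indent=2))
```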

### Computer use and browser use toolsets on Bedrock

The [computer use](https://platform.claude.com/docs/en/agents-and-tools/tool-use/computer-use-tool) and [browser use](https://platform.claude.com/docs/en/agents-and-tools/tool-use/browser-use-tool) toolsets are available through the InvokeModel API on select models. Both toolsets work on the same models. For the list, see the entry for Amazon Bedrock (`bedrock-runtime`) in [Availability of the browser use tool](https://platform.claude.com/docs/en/agents-and-tools/tool-use/browser-use-tool#feature-availability).

To use one, add an entry of type `computer_toolset_20260801` or `browser_toolset_20260801` to the `tools` array.
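The following minimal sketch shows where the entry goes in an InvokeModel body. It assumes an entry with only a `type` field is enough, so check the tool’s page for other fields. The prompt is a hypothetical example.

```python
import json

body = {
    "anthropic_version": "bedrock-2023-05-31",
    "max_tokens": 1024,
    # Assumption: `type` is the only required field on the entry.
    # For computer use, set the type to "computer_toolset_20260801".
    "tools": [{"type": "browser_toolset_20260801"}],
    "messages": [{"role": "user", "content": "Open example.com and read the title."}],
}
print(json.dumps(body, indent=2))
```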

### PDF support on Bedrock

[PDF support](https://platform.claude.com/docs/en/build-with-claude/pdf-support) is available on Bedrock through both the Converse API and the InvokeModel API.
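Because URL sources and the Files API aren’t supported on this endpoint, an InvokeModel request carries the PDF inline. The following minimal sketch base64-encodes the file into a `document` content block. The `build_pdf_body` helper and the sample bytes are hypothetical.

```python
import base64


def build_pdf_body(pdf_bytes, question):
    """Hypothetical helper: InvokeModel body with an inline, base64-encoded PDF."""
    document = {
        "type": "document",
        "source": {
            "type": "base64",
            "media_type": "application/pdf",
            # JSON can't hold raw bytes, so encode them as base64 text
            "data": base64.b64encode(pdf_bytes).decode("ascii"),
        },
    }
    return {
        "anthropic_version": "bedrock-2023-05-31",
        "max_tokens": 1024,
        "messages": [
            {"role": "user", "content": [document, {"type": "text", "text": question}]}
        ],
    }


# Placeholder bytes; read a real file with open(path, "rb") instead
body = build_pdf_body(b"%PDF-1.7 placeholder", "Summarize this document.")
```

The Converse API uses a different request shape, so this body applies only to InvokeModel.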

### Mid-conversation system messages on Bedrock

[Mid-conversation system messages](https://platform.claude.com/docs/en/build-with-claude/mid-conversation-system-messages) are available through the InvokeModel API on select models. For the list, see the entry for Amazon Bedrock (`bedrock-runtime`) in [Availability of mid-conversation system messages](https://platform.claude.com/docs/en/build-with-claude/mid-conversation-system-messages#feature-availability). This feature is not available on Claude Sonnet 5. If your model doesn’t support it, [migrate to a supported model](https://platform.claude.com/docs/en/about-claude/models/migration-guide) or use the top-level `system` field instead.

**For Converse API users:** the Converse API accepts system instructions through its top-level [`system` parameter](https://docs.aws.amazon.com/bedrock/latest/APIReference/API_runtime_Converse.html). To add system instructions mid-conversation, use the InvokeModel API.
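The following minimal sketch contrasts the two placements in an InvokeModel body: the top-level `system` field and a `role: "system"` entry in `messages`. The conversation is hypothetical, and the position and string content of the system message are assumptions, so check the feature page for the placement rules.

```python
import json

body = {
    "anthropic_version": "bedrock-2023-05-31",
    "max_tokens": 1024,
    # Instructions set at the start of the conversation
    "system": "You help design a recipe app.",
    "messages": [
        {"role": "user", "content": "Name the main entities for a recipe app."},
        {"role": "assistant", "content": "Recipe, Ingredient, and Step."},
        {"role": "user", "content": "Now suggest field names for Recipe."},
        # Assumption: a system message can follow a user turn and take string content
        {"role": "system", "content": "Use snake_case for all field names."},
    ],
}
print(json.dumps(body, indent=2))
```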

#### Per-message effort

In an InvokeModel request, a `role: "system"` message can set `output_config.effort` to [change effort mid-conversation](https://platform.claude.com/docs/en/build-with-claude/effort-per-message). Per-message effort is in beta, and the request needs both of the following:

* The `mid-conversation-output-config-2026-07-01` beta, sent as shown in [Send a beta through InvokeModel](https://platform.claude.com/docs/en/build-with-claude/claude-on-amazon-bedrock-legacy#send-a-beta-through-invoke-model)
* A model listed for Amazon Bedrock (`bedrock-runtime`) in [Availability of per-message effort](https://platform.claude.com/docs/en/build-with-claude/effort-per-message#feature-availability)

If either is missing, the request can return the 400 error `messages.N.output_config: Extra inputs are not permitted`. `N` is the index of the `system` message in `messages`.
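The following minimal sketch builds a body with the beta and a per-message effort setting, then maps the error text back to the rejected message. The system message has empty `content`, and the `low` effort level takes effect from the next user turn. The `rejected_message_index` helper is for illustration.

```python
import re

body = {
    "anthropic_version": "bedrock-2023-05-31",
    "anthropic_beta": ["mid-conversation-output-config-2026-07-01"],
    "max_tokens": 1024,
    "messages": [
        {"role": "user", "content": "List three pasta shapes."},
        {"role": "assistant", "content": "Penne, fusilli, and farfalle."},
        {
            "role": "system",
            # Effort-only system message: the new level takes effect from the next user turn
            "content": [],
            "output_config": {"effort": "low"},
        },
        {"role": "user", "content": "Which one is shaped like a bow tie?"},
    ],
}


def rejected_message_index(error_text):
    """Hypothetical helper: return N from the 400 error, or None if it doesn't match."""
    match = re.search(r"messages\.(\d+)\.output_config: Extra inputs", error_text)
    return int(match.group(1)) if match else None


error = "messages.2.output_config: Extra inputs are not permitted"
print(body["messages"][rejected_message_index(error)]["role"])  # prints "system"
```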

### Compaction on demand on Bedrock

[Compaction on demand](https://platform.claude.com/docs/en/build-with-claude/compaction-on-demand) is in beta. To use it, call the InvokeModel API, not the Converse API. For the supported models, see the entry for Amazon Bedrock (`bedrock-runtime`) in [Availability of compaction on demand](https://platform.claude.com/docs/en/build-with-claude/compaction-on-demand#feature-availability).

The request in [Send a beta through InvokeModel](https://platform.claude.com/docs/en/build-with-claude/claude-on-amazon-bedrock-legacy#send-a-beta-through-invoke-model) asks for a summary, and the response holds one `compaction` content block. Send the `compact-2026-09-04` beta the same way on every later request that includes that block. For the response and where the block goes next, see [Request a summary](https://platform.claude.com/docs/en/build-with-claude/compaction-on-demand#request-a-summary) and [Continue from the summary](https://platform.claude.com/docs/en/build-with-claude/compaction-on-demand#continue-from-the-summary) on the Compaction on demand page.
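To avoid dropping the beta on a later turn, you can derive it from the request itself. The following minimal sketch adds the beta whenever a message contains a `compaction` block. The `with_compaction_beta` helper is hypothetical, and it assumes the block appears in a message’s `content` list.

```python
COMPACT_BETA = "compact-2026-09-04"


def with_compaction_beta(body):
    """Hypothetical helper: add the beta if any message has a compaction block."""
    # Assumption: the block sits in a message's `content` list
    has_block = any(
        block.get("type") == "compaction"
        for message in body["messages"]
        if isinstance(message["content"], list)
        for block in message["content"]
    )
    betas = body.get("anthropic_beta", [])
    if has_block and COMPACT_BETA not in betas:
        # Return a copy so the caller's body is left unchanged
        return {**body, "anthropic_beta": [*betas, COMPACT_BETA]}
    return body
```

Call the helper on each body just before you serialize it for `invoke_model`.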

### Context window

On `bedrock-runtime`, Claude 4.6 and later models have a [1M-token context window](https://platform.claude.com/docs/en/build-with-claude/context-windows). Claude Opus 4.5, Claude Opus 4.1, Claude Sonnet 4.5, and Claude Haiku 4.5 have a 200k-token context window.

Bedrock limits request payloads to 20 MB. When sending large documents or many images, you might reach this limit before the token limit.
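Base64 encoding turns every 3 bytes into 4, so a file that is under 20 MB on disk can still exceed the limit once it is embedded. The following minimal sketch estimates the encoded size and checks a serialized body. Both helpers are hypothetical, and they assume 20 MB means 20,000,000 bytes, which is the stricter reading.

```python
import json

# Assumption: 20 MB is 20,000,000 bytes
MAX_PAYLOAD_BYTES = 20_000_000


def base64_size(raw_bytes):
    """Hypothetical helper: size of padded base64 output for `raw_bytes` input bytes."""
    return 4 * ((raw_bytes + 2) // 3)


def fits_payload_limit(body):
    """Hypothetical helper: True if the serialized body is within the limit."""
    return len(json.dumps(body).encode("utf-8")) <= MAX_PAYLOAD_BYTES


# A 16,000,000-byte file is over the limit after encoding
print(base64_size(16_000_000))  # prints 21333336
```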

## Global versus regional endpoints

Bedrock offers two endpoint types:

* **Global endpoints:** Dynamic routing for maximum availability
* **Regional endpoints:** Guaranteed data routing through specific geographic regions

The table in [API model IDs](https://platform.claude.com/docs/en/build-with-claude/claude-on-amazon-bedrock-legacy#api-model-ids) shows which endpoint types each model offers. The `global` prefix selects the global endpoint. The other prefixes select regional endpoints, and each is named for its geography, such as `au` for Australia and `jp` for Japan.
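Because the prefix determines the endpoint type, you can switch types by rewriting the model ID. The following minimal sketch assumes base model IDs start with `anthropic.`. Both helpers are hypothetical, and neither checks that a model offers a given prefix.

```python
def with_prefix(model_id, prefix):
    """Hypothetical helper: set or replace the endpoint prefix on a model ID."""
    # Assumption: the base model ID starts at "anthropic."
    base = model_id[model_id.index("anthropic.") :]
    return f"{prefix}.{base}"


def endpoint_type(model_id):
    """Hypothetical helper: classify a model ID by its prefix."""
    prefix = model_id.split(".", 1)[0]
    if prefix == "anthropic":
        return "no prefix"
    return "global" if prefix == "global" else "regional"


model_id = with_prefix("global.anthropic.claude-opus-4-6-v1", "us")
print(model_id)  # prints "us.anthropic.claude-opus-4-6-v1"
print(endpoint_type(model_id))  # prints "regional"
```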

### When to use each option

**Global endpoints (recommended):**

* Provide maximum availability and uptime
* Dynamically route requests to regions with available capacity
* Carry no pricing premium
* Work best for applications where data residency is flexible

**Regional endpoints (cross-region inference, or CRIS):**

* Route traffic through specific geographic regions
* Are required to meet data residency and compliance requirements
* Carry a 10 percent [pricing premium](https://platform.claude.com/docs/en/about-claude/pricing#cloud-platform-pricing) over global endpoints on Claude 4.5 and later models outside AWS GovCloud
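To weigh the premium against your residency needs, multiply your global-endpoint cost by 1.10. The following minimal sketch does that arithmetic. The `regional_cost` helper and the $200 figure are hypothetical, and it assumes a Claude 4.5 or later model outside AWS GovCloud.

```python
from decimal import Decimal

# 10 percent premium; assumes Claude 4.5 or later, outside AWS GovCloud
REGIONAL_MULTIPLIER = Decimal("1.10")


def regional_cost(global_cost):
    """Hypothetical helper: cost of the same usage on a regional endpoint."""
    return (global_cost * REGIONAL_MULTIPLIER).quantize(Decimal("0.01"))


# Hypothetical spend of $200 on the global endpoint
print(regional_cost(Decimal("200.00")))  # prints 220.00
```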

### Implementation

**Using global endpoints:**

To use global endpoints, add the `global.` prefix to the base model ID:

<Tabs>
  <Tab title="cURL">
    To set the credential variables, see [Making requests](https://platform.claude.com/docs/en/build-with-claude/claude-on-amazon-bedrock-legacy#making-requests).

    ```bash
    curl https://bedrock-runtime.us-west-2.amazonaws.com/model/global.anthropic.claude-opus-5-6/invoke \
      --aws-sigv4 "aws:amz:us-west-2:bedrock" \
      -u "$AWS_ACCESS_KEY_ID:$AWS_SECRET_ACCESS_KEY" \
      -H "x-amz-security-token: $AWS_SESSION_TOKEN" \
      -H "content-type: application/json" \
      -d '{
        "anthropic_version": "bedrock-2023-05-31",
        "max_tokens": 1024,
        "messages": [{"role": "user", "content": "Hello, world"}]
      }'
    ```
  </Tab>

  <Tab title="CLI">
    For the settings to leave unset and the models that need an earlier API version, see [Making requests](https://platform.claude.com/docs/en/build-with-claude/claude-on-amazon-bedrock-legacy#making-requests).

    ```bash
    ANTHROPIC_BEDROCK_REGION=us-west-2 ant messages create \
      --model global.anthropic.claude-opus-5-6 \
      --max-tokens 1024 \
      --message '{role: user, content: "Hello, world"}'
    ```
  </Tab>

  <Tab title="Python">
    ```python
    from anthropic import AnthropicBedrock

    client = AnthropicBedrock(aws_region="us-west-2")

    message = client.messages.create(
        model="global.anthropic.claude-opus-4-6-v1",
        max_tokens=256,
        messages=[{"role": "user", "content": "Hello, world"}],
    )
    ```
  </Tab>

  <Tab title="TypeScript">
    ```typescript
    import AnthropicBedrock from "@anthropic-ai/bedrock-sdk";

    const client = new AnthropicBedrock({
      awsRegion: "us-west-2"
    });

    const message = await client.messages.create({
      model: "global.anthropic.claude-opus-4-6-v1",
      max_tokens: 256,
      messages: [{ role: "user", content: "Hello, world" }]
    });
    ```
  </Tab>

  <Tab title="C#">
    ```csharp
    using Anthropic.Bedrock;
    using Anthropic.Models.Messages;

    // Default credentials resolve region from AWS_REGION env var
    AnthropicBedrockClient client = new(
        await AnthropicBedrockCredentialsHelper.FromEnv()
        ?? throw new InvalidOperationException("AWS credentials not configured.")
    );

    var response = await client.Messages.Create(new MessageCreateParams
    {
        // Use "global." prefix for global cross-region inference
        Model = "global.anthropic.claude-opus-4-6-v1",
        MaxTokens = 256,
        Messages = [new() { Role = Role.User, Content = "Hello, world" }],
    });
    ```
  </Tab>

  <Tab title="Go">
    ```go
    import (
    	"context"

    	"github.com/anthropics/anthropic-sdk-go"
    	"github.com/anthropics/anthropic-sdk-go/bedrock"
    )
    // ...
    	// Uses default AWS credential provider chain
    	client := anthropic.NewClient(
    		bedrock.WithLoadDefaultConfig(context.Background()),
    	)

    	message, _ := client.Messages.New(context.Background(), anthropic.MessageNewParams{
    		Model:     "global.anthropic.claude-opus-4-6-v1",
    		MaxTokens: 256,
    		Messages: []anthropic.MessageParam{
    			anthropic.NewUserMessage(anthropic.NewTextBlock("Hello, world")),
    		},
    	})
    ```
  </Tab>

  <Tab title="Java">
    ```java
    import com.anthropic.bedrock.backends.BedrockBackend;
    import com.anthropic.client.AnthropicClient;
    import com.anthropic.client.okhttp.AnthropicOkHttpClient;
    import com.anthropic.models.messages.MessageCreateParams;

    void main() {
        // Uses default AWS credential provider chain
        AnthropicClient client = AnthropicOkHttpClient.builder()
            .backend(BedrockBackend.fromEnv())
            .build();

        var message = client
            .messages()
            .create(
                MessageCreateParams.builder()
                    .model("global.anthropic.claude-opus-4-6-v1")
                    .maxTokens(256)
                    .addUserMessage("Hello, world")
                    .build()
            );
    }
    ```
  </Tab>

  <Tab title="PHP">
    ```php
    <?php

    use Anthropic\Bedrock;

    $client = Bedrock\Client::fromEnvironment();

    $message = $client->messages->create(
        maxTokens: 256,
        messages: [
            ['role' => 'user', 'content' => 'Hello, world']
        ],
        model: 'global.anthropic.claude-opus-4-6-v1',
    );
    ```
  </Tab>

  <Tab title="Ruby">
    ```ruby
    require "anthropic"

    # Default credentials resolve region from AWS_REGION env var
    client = Anthropic::BedrockClient.new

    message = client.messages.create(
      # Use "global." prefix for global cross-region inference
      model: "global.anthropic.claude-opus-4-6-v1",
      max_tokens: 256,
      messages: [{role: "user", content: "Hello, world"}]
    )
    ```
  </Tab>

  <Tab title="Rust">
    ```rust
    use anthropic::{
        platforms::bedrock,
        types::messages::{MessageCreateParams, MessageParam},
    };

    #[tokio::main]
    async fn main() -> anthropic::Result<()> {
        let client = bedrock::ClientBuilder::from_env()
            .region("us-west-2")
            // Required for models numbered 4.6 or lower
            .default_header("anthropic-version", "bedrock-2023-05-31")
            .build()?;

        let model = "global.anthropic.claude-opus-4-6-v1";
        let question = MessageParam::user("Hello, world");
        let params = MessageCreateParams::builder()
            .model(model)
            .max_tokens(256)
            .messages([question])
            .build();
        let message = client.messages().create(params).await?;
        println!("{}", message.text());
        Ok(())
    }
    ```
  </Tab>
</Tabs>

**Using regional endpoints (CRIS):**

To use regional endpoints, replace the `global.` prefix with a [regional prefix that your model takes](https://platform.claude.com/docs/en/build-with-claude/claude-on-amazon-bedrock-legacy#api-model-ids), such as `us.`. Send the request to an AWS region that the prefix covers, such as `us-west-2` for `us.` or `ap-southeast-2` for `au.`:

<Tabs>
  <Tab title="cURL">
    To set the credential variables, see [Making requests](https://platform.claude.com/docs/en/build-with-claude/claude-on-amazon-bedrock-legacy#making-requests).

    ```bash
    curl https://bedrock-runtime.us-west-2.amazonaws.com/model/us.anthropic.claude-opus-5-6/invoke \
      --aws-sigv4 "aws:amz:us-west-2:bedrock" \
      -u "$AWS_ACCESS_KEY_ID:$AWS_SECRET_ACCESS_KEY" \
      -H "x-amz-security-token: $AWS_SESSION_TOKEN" \
      -H "content-type: application/json" \
      -d '{
        "anthropic_version": "bedrock-2023-05-31",
        "max_tokens": 1024,
        "messages": [{"role": "user", "content": "Hello, world"}]
      }'
    ```
  </Tab>

  <Tab title="CLI">
    For the settings to leave unset and the models that need an earlier API version, see [Making requests](https://platform.claude.com/docs/en/build-with-claude/claude-on-amazon-bedrock-legacy#making-requests).

    ```bash
    ANTHROPIC_BEDROCK_REGION=us-west-2 ant messages create \
      --model us.anthropic.claude-opus-5-6 \
      --max-tokens 1024 \
      --message '{role: user, content: "Hello, world"}'
    ```
  </Tab>

  <Tab title="Python">
    ```python
    from anthropic import AnthropicBedrock

    client = AnthropicBedrock(aws_region="us-west-2")

    # Using US regional endpoint (CRIS)
    message = client.messages.create(
        model="us.anthropic.claude-opus-4-6-v1",  # Regional prefix
        max_tokens=256,
        messages=[{"role": "user", "content": "Hello, world"}],
    )
    ```
  </Tab>

  <Tab title="TypeScript">
    ```typescript
    import AnthropicBedrock from "@anthropic-ai/bedrock-sdk";

    const client = new AnthropicBedrock({
      awsRegion: "us-west-2"
    });

    // Using US regional endpoint (CRIS)
    const message = await client.messages.create({
      model: "us.anthropic.claude-opus-4-6-v1", // Regional prefix
      max_tokens: 256,
      messages: [{ role: "user", content: "Hello, world" }]
    });
    ```
  </Tab>

  <Tab title="C#">
    ```csharp
    using Anthropic.Bedrock;
    using Anthropic.Models.Messages;

    // Default credentials resolve region from AWS_REGION env var
    AnthropicBedrockClient client = new(
        await AnthropicBedrockCredentialsHelper.FromEnv()
        ?? throw new InvalidOperationException("AWS credentials not configured.")
    );

    // Using US regional endpoint (CRIS)
    var response = await client.Messages.Create(new MessageCreateParams
    {
        Model = "us.anthropic.claude-opus-4-6-v1", // Regional prefix
        MaxTokens = 256,
        Messages = [new() { Role = Role.User, Content = "Hello, world" }],
    });
    ```
  </Tab>

  <Tab title="Go">
    ```go
    import (
    	"context"

    	"github.com/anthropics/anthropic-sdk-go"
    	"github.com/anthropics/anthropic-sdk-go/bedrock"
    )
    // ...
    	// Uses default AWS credential provider chain
    	client := anthropic.NewClient(
    		bedrock.WithLoadDefaultConfig(context.Background()),
    	)

    	// Using US regional endpoint (CRIS)
    	message, _ := client.Messages.New(context.Background(), anthropic.MessageNewParams{
    		Model:     "us.anthropic.claude-opus-4-6-v1", // Regional prefix
    		MaxTokens: 256,
    		Messages: []anthropic.MessageParam{
    			anthropic.NewUserMessage(anthropic.NewTextBlock("Hello, world")),
    		},
    	})
    ```
  </Tab>

  <Tab title="Java">
    ```java
    import com.anthropic.bedrock.backends.BedrockBackend;
    import com.anthropic.client.AnthropicClient;
    import com.anthropic.client.okhttp.AnthropicOkHttpClient;
    import com.anthropic.models.messages.MessageCreateParams;

    void main() {
        // Uses default AWS credential provider chain
        AnthropicClient client = AnthropicOkHttpClient.builder()
            .backend(BedrockBackend.fromEnv())
            .build();

        // Using US regional endpoint (CRIS)
        var message = client
            .messages()
            .create(
                MessageCreateParams.builder()
                    .model("us.anthropic.claude-opus-4-6-v1") // Regional prefix
                    .maxTokens(256)
                    .addUserMessage("Hello, world")
                    .build()
            );
    }
    ```
  </Tab>

  <Tab title="PHP">
    ```php
    <?php

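    // Assumes the SDK was installed with Composer in this directory
    require_once __DIR__ . '/vendor/autoload.php';

    use Anthropic\Bedrock;

    $client = Bedrock\Client::fromEnvironment();

    // Using US regional endpoint (CRIS)
    $message = $client->messages->create(
        maxTokens: 256,
        messages: [
            ['role' => 'user', 'content' => 'Hello, world']
        ],
        model: 'us.anthropic.claude-opus-4-6-v1', // Regional prefix
    );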
    ```
  </Tab>

  <Tab title="Ruby">
    ```ruby
    require "anthropic"

    client = Anthropic::BedrockClient.new(aws_region: "us-west-2")

    # Using US regional endpoint (CRIS)
    message = client.messages.create(
      model: "us.anthropic.claude-opus-4-6-v1", # Regional prefix
      max_tokens: 256,
      messages: [{role: "user", content: "Hello, world"}]
    )
    ```
  </Tab>

  <Tab title="Rust">
    ```rust
    use anthropic::{
        platforms::bedrock,
        types::messages::{MessageCreateParams, MessageParam},
    };

    #[tokio::main]
    async fn main() -> anthropic::Result<()> {
        let client = bedrock::ClientBuilder::from_env()
            .region("us-west-2")
            // Required for models numbered 4.6 or lower
            .default_header("anthropic-version", "bedrock-2023-05-31")
            .build()?;

        // Using US regional endpoint (CRIS)
        let model = "us.anthropic.claude-opus-4-6-v1"; // Regional prefix
        let question = MessageParam::user("Hello, world");
        let params = MessageCreateParams::builder()
            .model(model)
            .max_tokens(256)
            .messages([question])
            .build();
        let message = client.messages().create(params).await?;
        Ok(())
    }
    ```
  </Tab>
</Tabs>
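
In each of these examples, the `us.` prefix on the model ID selects US regional routing. If you call `InvokeModel` through an AWS SDK, you pass that ID as `modelId` and set `anthropic_version` in the request body yourself. The following minimal sketch separates those two steps. The helpers `with_region_prefix` and `invoke_model_args` are hypothetical, and the sketch assumes the base model ID starts with `anthropic.` (it isn't meant for ARNs).

```python
import json


def with_region_prefix(model_id: str, prefix: str) -> str:
    """Hypothetical helper: add or replace the routing prefix on a model ID."""
    # Assumption: the base model ID starts at the first "anthropic." segment.
    start = model_id.find("anthropic.")
    if start == -1:
        raise ValueError(f"Not an Anthropic model ID: {model_id!r}")
    return f"{prefix}.{model_id[start:]}"


def invoke_model_args(model_id: str, prompt: str, max_tokens: int = 256) -> dict:
    """Hypothetical helper: build keyword arguments for an InvokeModel call."""
    body = {
        # The API version goes in the body; the model ID does not.
        "anthropic_version": "bedrock-2023-05-31",
        "max_tokens": max_tokens,
        "messages": [{"role": "user", "content": prompt}],
    }
    return {"modelId": model_id, "body": json.dumps(body)}


model_id = with_region_prefix("anthropic.claude-opus-4-6-v1", "us")
args = invoke_model_args(model_id, "Hello, world")
print(args["modelId"])  # us.anthropic.claude-opus-4-6-v1
```

You could pass the result to Boto3 with `boto3.client("bedrock-runtime", region_name="us-west-2").invoke_model(**args)`. The helper only builds a string, so confirm that the model supports the prefix you choose before you send a request.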

## Additional resources

* **Bedrock pricing:** [Amazon Bedrock pricing page](https://aws.amazon.com/bedrock/pricing/)
* **AWS pricing documentation:** [Bedrock pricing guide](https://docs.aws.amazon.com/bedrock/latest/userguide/bedrock-pricing.html)
* **AWS blog post:** [Introducing Claude Sonnet 4.5 in Amazon Bedrock](https://aws.amazon.com/blogs/aws/introducing-claude-sonnet-4-5-in-amazon-bedrock-anthropics-most-intelligent-model-best-for-coding-and-complex-agents/)
* **Anthropic pricing details:** [Cloud platform pricing](https://platform.claude.com/docs/en/about-claude/pricing#cloud-platform-pricing)