---
title: Claude Platform on AWS
url: https://platform.claude.com/docs/en/build-with-claude/claude-platform-on-aws
description: Access Claude's full platform capabilities through AWS with Anthropic-managed infrastructure.
---

Claude Platform on AWS gives you the full Anthropic platform experience, including the Messages API, Agent Skills, code execution, and beta features, accessible through your AWS account. Unlike [Amazon Bedrock](https://platform.claude.com/docs/en/build-with-claude/claude-in-amazon-bedrock), where AWS operates the inference stack, Anthropic operates Claude Platform on AWS. AWS provides the authentication layer (SigV4 or API key), IAM-based access control, and billing integration through AWS Marketplace.

<Note>
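  The Anthropic client SDK supports Claude Platform on AWS. See [Install an SDK](https://platform.claude.com/docs/en/build-with-claude/claude-platform-on-aws#install-an-sdk).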
</Note>

## How the platform integration works

Claude models run on Anthropic-managed infrastructure, and the AWS integration is a commercial one that covers billing and access. Anthropic is the data processor for inference inputs and outputs. AWS processes billing and identity metadata under the marketplace model. Customers who use Claude Platform on AWS are subject to Anthropic’s [data use terms](https://www.anthropic.com/legal).

Anthropic uses AWS infrastructure to process your API requests, run model inference, and store your workspace content (such as prompts, outputs, files, Skills, and batches). For workspaces created before September 18, 2026, 00:00 UTC, Anthropic might process requests, store data, and run inference outside AWS. In either case, subservices might change without notice. Set the [`inference_geo`](https://platform.claude.com/docs/en/build-with-claude/claude-platform-on-aws#data-residency) parameter for each request to pin inference to a specific geography.
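
The following minimal sketch shows what per-request pinning might look like in a Messages API request body. It assumes that `inference_geo` is a top-level body field and that `"us"` is an accepted value, so check the data residency section for the values your workspace supports. The `build_message_body` helper is hypothetical.

```python
import json
from typing import Optional


def build_message_body(prompt: str, inference_geo: Optional[str] = None) -> dict:
    """Hypothetical helper that builds a Messages API request body."""
    body = {
        "model": "claude-opus-5-6",
        "max_tokens": 1024,
        "messages": [{"role": "user", "content": prompt}],
    }
    # Assumption: inference_geo is a top-level field. Omit it when no pin is needed.
    if inference_geo is not None:
        body["inference_geo"] = inference_geo
    return body


# Assumption: "us" is an accepted geography value.
print(json.dumps(build_message_body("Hello!", inference_geo="us"), indent=2))
```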

### Data retention

Claude Platform on AWS follows the same data retention policy as the first-party Claude API. Zero Data Retention (ZDR) is available on request. Contact your Anthropic account representative to enable it for your organization.

A ZDR arrangement might not apply to every model. [Covered Models](https://platform.claude.com/docs/en/manage-claude/api-and-data-retention#model-specific-data-retention-requirements), including Claude Opus 5.6, require 30-day data retention unless your organization qualifies to use them under ZDR. Ask your account representative whether you qualify. If you don’t qualify, keep workloads that need ZDR on a model without this requirement, or see the [other ways to use a Covered Model](https://platform.claude.com/docs/en/manage-claude/api-and-data-retention#model-specific-data-retention-requirements).

## Claude Platform on AWS versus Amazon Bedrock

Both offerings let you use Claude through AWS, but they differ in architecture, API surface, and feature availability.

| Aspect | Claude Platform on AWS | [Amazon Bedrock (`bedrock-mantle`)](https://platform.claude.com/docs/en/build-with-claude/claude-in-amazon-bedrock) | [Amazon Bedrock (`bedrock-runtime`)](https://platform.claude.com/docs/en/build-with-claude/claude-on-amazon-bedrock-legacy) |
| ----- | ----- | ----- | ----- |
| **Who operates the stack** | Anthropic | AWS | AWS |
| **API surface** | Claude API (`/v1/{endpoint}`) | Messages API at `/anthropic/v1/messages` | Bedrock Converse / InvokeModel |
| **Feature availability** | Typically the same day as the Claude API (see [feature limitations](https://platform.claude.com/docs/en/build-with-claude/claude-platform-on-aws#features-not-supported)) | Follows the Amazon Bedrock release schedule | Follows the Amazon Bedrock release schedule |
| **Beta features** | Pass through with `anthropic-beta` headers (see [feature limitations](https://platform.claude.com/docs/en/build-with-claude/claude-platform-on-aws#features-not-supported)) | The beta features Amazon Bedrock supports, through the `anthropic-beta` header | The beta features Amazon Bedrock supports, through the `anthropic_beta` field of the InvokeModel request body |
| **Authentication** | AWS IAM (SigV4) or [Claude Platform on AWS API key](https://platform.claude.com/docs/en/build-with-claude/claude-platform-on-aws#api-key-authentication) | AWS IAM (SigV4) or Amazon Bedrock API key | AWS IAM (SigV4) or Amazon Bedrock API key |
| **Billing** | AWS Marketplace | AWS (native service) | AWS (native service) |
| **Base URL** | `aws-external-anthropic.{region}.api.aws` | `bedrock-mantle.{region}.api.aws` | `bedrock-runtime.{region}.amazonaws.com` |
| **SDK client** | `AnthropicAWS` (TypeScript: `AnthropicAws`; C#: `AnthropicAwsClient`; Go: `anthropicaws.NewClient()`; Java: `AwsBackend`; PHP: `Anthropic\Aws\Client`; Ruby: `Anthropic::AWSClient`; Rust: `aws::Client`), in beta | `AnthropicBedrockMantle` | `AnthropicBedrock` / Bedrock SDK |
| **Console** | Claude Console (`platform.claude.com`, access through the AWS Console) | Bedrock Console | Bedrock Console |
| **Rate limits and quotas** | Managed by Anthropic | Managed by AWS | Managed by AWS |
| **Inference data processor** | Anthropic | AWS | AWS |

If you need AWS-operated Claude, see [Claude in Amazon Bedrock](https://platform.claude.com/docs/en/build-with-claude/claude-in-amazon-bedrock). Claude Platform on AWS uses its own capacity pool, separate from both the first-party Claude API and Amazon Bedrock, so you can run workloads on more than one platform and fail over between them.
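
One way to structure that failover is an ordered list of senders, one for each platform. This is a sketch, not an SDK feature: `PlatformUnavailable`, `send_with_failover`, and the two stub senders are hypothetical. It assumes each real sender wraps its platform’s client and raises `PlatformUnavailable` only for errors worth retrying elsewhere.

```python
from typing import Callable, Sequence, Tuple

Sender = Callable[[str], str]


class PlatformUnavailable(Exception):
    """Hypothetical error for failures worth retrying on another platform."""


def send_with_failover(senders: Sequence[Tuple[str, Sender]], prompt: str) -> Tuple[str, str]:
    """Try each platform in order and return (platform name, reply)."""
    errors = []
    for name, send in senders:
        try:
            return name, send(prompt)
        except PlatformUnavailable as exc:
            # Record the failure and move on. Other exceptions propagate unchanged.
            errors.append(f"{name}: {exc}")
    raise PlatformUnavailable("; ".join(errors))


# Hypothetical stubs standing in for real platform clients.
def primary(prompt: str) -> str:
    raise PlatformUnavailable("rate limited")


def secondary(prompt: str) -> str:
    return f"reply to {prompt}"


print(send_with_failover([("platform-on-aws", primary), ("bedrock", secondary)], "Hello!"))
```

Because the inference data processor differs between platforms, include only platforms that your compliance requirements allow.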

[AWS PrivateLink](https://docs.aws.amazon.com/vpc/latest/privatelink/what-is-privatelink.html) is supported for connecting your VPC to the Claude Platform on AWS endpoint (see [Connect through AWS PrivateLink](https://platform.claude.com/docs/en/build-with-claude/claude-platform-on-aws#connect-through-aws-privatelink)).

**When to choose Bedrock:** Some organizations in regulated industries require FedRAMP High or need AWS to be the sole data processor. These organizations should use [Claude in Amazon Bedrock](https://platform.claude.com/docs/en/build-with-claude/claude-in-amazon-bedrock). Bedrock runs entirely on AWS-controlled infrastructure with AWS as the operating party.

**Which offering are you using?** Claude is available through several distinct products:

* **Claude Platform on AWS (this page):** The Claude API platform billed through AWS Marketplace. Managed in the [Claude Console](https://platform.claude.com/docs/en/build-with-claude/claude-platform-on-aws#using-the-claude-console) and the AWS Console.
* **[Claude in Amazon Bedrock](https://platform.claude.com/docs/en/build-with-claude/claude-in-amazon-bedrock):** An AWS-native service. Managed in the Amazon Bedrock console and billed as AWS service usage.
* **Claude Enterprise procured through AWS Marketplace:** A [claude.ai](https://claude.ai) plan (the Claude chat product), not an API platform. Managed at claude.ai, and its account and migration behavior differ from what this page describes. See the [Claude Help Center](https://support.claude.com).
* **Direct Anthropic accounts:** The first-party Claude API and claude.ai plans billed by Anthropic. Managed in the Claude Console and at claude.ai.

## Set up your account

Setting up Claude Platform on AWS takes four phases: sign up on the AWS Console service page, set up your Anthropic organization, create a workspace and note its ID, and sign in to the Claude Console.

<Note>
  Signing up through the AWS Console provisions a new Anthropic organization tied to your AWS account. This organization is separate from any existing organizations your company has with Anthropic, including Claude Enterprise organizations procured through AWS Marketplace. API keys, workspaces, and Claude Console settings from a first-party Anthropic organization don’t carry over.

  If you have an existing Amazon Bedrock private offer, contact your Anthropic or AWS account representative before signing up so your discount applies from your first request. Discounts cannot be applied retroactively to usage incurred before your private offer is accepted. See [Private offers](https://platform.claude.com/docs/en/about-claude/pricing#private-offers).
</Note>

<Steps>
  <Step title="Sign up in the AWS Console">
    1. Open the [AWS Console](https://console.aws.amazon.com/) and navigate to the **Claude Platform on AWS** service page.
    2. Click **Sign up**.
    3. On the Sign-up page, review the terms (Anthropic’s End User License Agreement, the AWS Privacy Notice, and the AWS Customer Agreement) and select the agreement checkbox.
    4. Click **Continue**.

    The page shows a **Sign-up in progress** banner. Stay on the page. Sign-up takes a few minutes while AWS handles the AWS Marketplace subscription for you, then redirects you automatically.

    If your organization has a private offer from Anthropic, the Console looks it up and prompts you to accept it in AWS Marketplace. See [Private offers](https://platform.claude.com/docs/en/about-claude/pricing#private-offers) for details.

    <Note>
      When you use Claude Platform on AWS, Anthropic processes and stores your content (such as prompts and outputs) on AWS infrastructure. For workspaces created before September 18, 2026, 00:00 UTC, Anthropic might process and store that content outside AWS. Anthropic’s [data use policies](https://www.anthropic.com/legal) describe how content and metadata are processed and stored.
    </Note>
  </Step>

  <Step title="Set up your Anthropic organization">
    After sign-up completes, you’re redirected to `platform.claude.com/partner-signup`.

    1. Enter the email address of your organization’s owner and click **Get started**.
    2. Check that email inbox for a setup link and follow it. If your browser shows a **Signed in as a different account** page, click **Log out and continue**.
    3. Complete the organization details form (organization name, entity type, country, intended use) and click **Complete setup**.

    Completing setup creates your Anthropic organization and accepts Anthropic’s Commercial Terms of Service and Usage Policy. The AWS Console service page now shows a sidebar with **Home**, **API keys**, **Quickstart**, and **Workspaces**.
  </Step>

  <Step title="Create your workspace and note its ID">
    After you complete setup, the AWS Console prompts you to create a workspace. See [Workspace scoping](https://platform.claude.com/docs/en/build-with-claude/claude-platform-on-aws#workspace-scoping) for details on region binding and IAM resource scoping, and [Managing workspaces](https://platform.claude.com/docs/en/build-with-claude/claude-platform-on-aws#managing-workspaces) for creating additional workspaces.

    Find the workspace ID under **Workspaces** on the AWS Console **Claude Platform on AWS** service page or in the [Claude Console](https://platform.claude.com/docs/en/build-with-claude/claude-platform-on-aws#using-the-claude-console). Workspace IDs use the format `wrkspc_` followed by an alphanumeric identifier.
  </Step>

  <Step title="Sign in to the Claude Console">
    Access to the Claude Console is federated through AWS IAM:

    1. Assume an IAM role with the `aws-external-anthropic:AssumeConsole` permission. See [Console access](https://platform.claude.com/docs/en/api/claude-platform-on-aws-iam-actions#console-access).
    2. On the **Claude Platform on AWS** service page, select **Admin** or **Developer** and click **Sign in**. The AWS Console issues a JWT and redirects you to `platform.claude.com`. On first sign-in, the platform provisions your Claude Console user just-in-time.

    When you’re signed in through the AWS Console, the Claude Console scopes to your Claude Platform on AWS organization. An **Account managed by AWS** indicator appears in the bottom-left of the Claude Console sidebar.
  </Step>
</Steps>

### Moving from an existing Anthropic organization

Signing up for Claude Platform on AWS always provisions a new Anthropic organization tied to your AWS account. There is no in-place conversion: an existing organization, such as a first-party Claude API organization, can’t become a Claude Platform on AWS organization.

Plan a move from an existing organization as a cutover to a new one:

* **Create the new organization first.** Sign up through the AWS Console (see [Set up your account](https://platform.claude.com/docs/en/build-with-claude/claude-platform-on-aws#set-up-your-account)). If your move involves a private offer, complete sign-up before the offer is accepted: discounts apply from acceptance, not retroactively. See [Private offers](https://platform.claude.com/docs/en/about-claude/pricing#private-offers).
* **Recreate access and configuration.** API keys, workspaces, and Claude Console settings don’t carry over from an existing organization. Create workspaces in the new organization and switch your applications to [Claude Platform on AWS authentication](https://platform.claude.com/docs/en/build-with-claude/claude-platform-on-aws#authentication).
* **Update your integration.** Claude Platform on AWS serves the Claude API (`/v1/{endpoint}`), so request and response shapes are unchanged from the first-party Claude API. What changes is the base URL, the authentication method, and the `anthropic-workspace-id` header on inference and resource requests; see [Making requests](https://platform.claude.com/docs/en/build-with-claude/claude-platform-on-aws#making-requests). Some platform features differ; see [Features not supported](https://platform.claude.com/docs/en/build-with-claude/claude-platform-on-aws#features-not-supported).
* **Cut over on your own schedule.** The new organization is independent of your existing one, and both can serve traffic in parallel. There’s no need for a hard cutover: shift workloads gradually until all of your traffic is on the new organization.
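
A gradual shift can be sketched as hash-based percentage routing. This is one possible approach rather than a platform feature. The `pick_organization` function, the routing key (for example, a tenant ID), and the `"aws"` and `"existing"` labels are hypothetical.

```python
import hashlib


def pick_organization(routing_key: str, percent_to_aws: int) -> str:
    """Hypothetical router: send a stable share of keys to the new organization."""
    if not 0 <= percent_to_aws <= 100:
        raise ValueError("percent_to_aws must be between 0 and 100")
    # Hash the key into one of 100 buckets. The same key always gets the same bucket.
    digest = hashlib.sha256(routing_key.encode("utf-8")).digest()
    bucket = int.from_bytes(digest[:8], "big") % 100
    return "aws" if bucket < percent_to_aws else "existing"


for percent in (0, 25, 100):
    print(percent, pick_organization("tenant-42", percent))
```

Raising the percentage only moves keys from the existing organization to the new one, so a key doesn’t bounce between organizations as the rollout grows.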

Once the new organization is running, the differences are concentrated in billing and authentication, which are handled through AWS:

* **Billing** moves to AWS Marketplace: usage is billed in Claude Consumption Units rather than prepaid credits (see [Billing](https://platform.claude.com/docs/en/build-with-claude/claude-platform-on-aws#billing)). You set spend limits in the Claude Console (see [Spend limits](https://platform.claude.com/docs/en/build-with-claude/claude-platform-on-aws#spend-limits)). During the transition, billing stays separate: the existing organization keeps its current billing.
* **Authentication and access** move to AWS: requests authenticate with AWS credentials or with API keys generated in the AWS Console, not the Claude Console (see [Authentication](https://platform.claude.com/docs/en/build-with-claude/claude-platform-on-aws#authentication)). You manage organization membership in AWS IAM, not in the Claude Console (see [Available pages](https://platform.claude.com/docs/en/build-with-claude/claude-platform-on-aws#available-pages)). The Anthropic SDK has a separate client class for Claude Platform on AWS (see [Install an SDK](https://platform.claude.com/docs/en/build-with-claude/claude-platform-on-aws#install-an-sdk)).
* **Day-to-day API usage** works the way it does on the first-party Claude API, except where noted in the [feature limitations](https://platform.claude.com/docs/en/build-with-claude/claude-platform-on-aws#features-not-supported). Before shifting production traffic, check your rate limits. New organizations are placed on the Start tier, and you can request higher limits in the Claude Console (see [Rate limits and quotas](https://platform.claude.com/docs/en/build-with-claude/claude-platform-on-aws#rate-limits-and-quotas)).

For Claude Enterprise (claude.ai) organizations, which behave differently, see the [offering comparison](https://platform.claude.com/docs/en/build-with-claude/claude-platform-on-aws#claude-platform-on-aws-vs-amazon-bedrock).

### Troubleshooting account setup

* **“Sign-up failed: Failed to enable OutboundWebIdentityFederation”:** If you see this banner the first time you submit the form, click **Continue** again. The IAM setting might need a moment to take effect.
* **No progress indicator during sign-up:** Sign-up takes a few minutes. The page shows a static **Sign-up in progress** banner without a progress bar while AWS provisions your account.
* **“Signed in as a different account” after following the setup link:** Click **Log out and continue**. The page reauthenticates you with the email address you entered.
* **“Not found” message during sign-in:** This message might appear briefly during redirect. You can dismiss it.
* **Usage page shows no data after your first API call:** Usage data can take a few minutes to appear in the Claude Console.
* **“Outbound web identity federation is disabled” on your first API call:** Enable federation once per account. See [Enable outbound web identity federation](https://platform.claude.com/docs/en/build-with-claude/claude-platform-on-aws#enable-outbound-web-identity-federation).
* **403 `permission_error` that names `sts:GetWebIdentityToken` or `sts:TagGetWebIdentityToken`:** Grant both actions to the IAM principal that the error message names. See [IAM policies](https://platform.claude.com/docs/en/build-with-claude/claude-platform-on-aws#iam-policies).

## Before making API calls

Ensure you have:

1. An active AWS account with a subscription to Claude Platform on AWS (see [Set up your account](https://platform.claude.com/docs/en/build-with-claude/claude-platform-on-aws#set-up-your-account)).
2. The [AWS CLI](https://docs.aws.amazon.com/cli/latest/userguide/cli-chap-welcome.html) installed and configured.
3. **Outbound web identity federation enabled** on your AWS account, a one-time setup step (see [Enable outbound web identity federation](https://platform.claude.com/docs/en/build-with-claude/claude-platform-on-aws#enable-outbound-web-identity-federation)).
4. Your workspace ID (see [Obtain your workspace ID](https://platform.claude.com/docs/en/build-with-claude/claude-platform-on-aws#obtain-your-workspace-id)).
5. IAM permission to call the API: the `aws-external-anthropic:CreateInference` action on your workspace, plus the `sts:GetWebIdentityToken` and `sts:TagGetWebIdentityToken` actions (see [IAM policies](https://platform.claude.com/docs/en/build-with-claude/claude-platform-on-aws#iam-policies)).
6. IAM permission for the `aws-external-anthropic:CallWithBearerToken` action if you authenticate with an API key (see [API key authentication](https://platform.claude.com/docs/en/build-with-claude/claude-platform-on-aws#api-key-authentication)).
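
The permissions in items 5 and 6 can be sketched as an identity-based IAM policy. The action names come from the list above. The `build_policy` helper and the `WORKSPACE_ARN` placeholder are hypothetical. The STS and bearer-token actions use `"*"` as the resource. Check the Workspace scoping section for the workspace ARN format and the IAM policies section for an example that adds conditions to `sts:GetWebIdentityToken`.

```python
import json


def build_policy(workspace_arn: str, use_api_key: bool = False) -> dict:
    """Hypothetical helper that assembles a minimal policy for inference calls."""
    statements = [
        {
            "Effect": "Allow",
            "Action": ["aws-external-anthropic:CreateInference"],
            "Resource": workspace_arn,  # Scope inference to one workspace.
        },
        {
            "Effect": "Allow",
            "Action": ["sts:GetWebIdentityToken", "sts:TagGetWebIdentityToken"],
            "Resource": "*",
        },
    ]
    if use_api_key:
        # Needed only when the principal authenticates with an API key.
        statements.append(
            {
                "Effect": "Allow",
                "Action": ["aws-external-anthropic:CallWithBearerToken"],
                "Resource": "*",  # This action doesn't bind to a workspace ARN.
            }
        )
    return {"Version": "2012-10-17", "Statement": statements}


# WORKSPACE_ARN is a placeholder. Replace it with your workspace's ARN.
print(json.dumps(build_policy("WORKSPACE_ARN", use_api_key=True), indent=2))
```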

### Enable outbound web identity federation

The Claude Platform on AWS gateway calls `sts:GetWebIdentityToken` server-side to mint a JWT, which it forwards to Anthropic. This STS capability is **disabled by default** on every AWS account. Enable it once for each account:

```bash CLI
aws iam enable-outbound-web-identity-federation
```

If the response is `[ERROR] (FeatureEnabled) ... already enabled`, the setting is already on for your account and you can move on. To verify the setting and retrieve your account’s issuer URL, run:

```bash CLI
aws iam get-outbound-web-identity-federation-info
```

<Warning>
  Without this step, every request returns `"Outbound web identity federation is disabled for your account"`. This is the most common setup error.
</Warning>
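
If you automate account setup, you can make this step safe to rerun by treating the `FeatureEnabled` error as success. The following sketch wraps the CLI command shown above. The `ensure_outbound_federation` helper is hypothetical, and it assumes the CLI exits with a nonzero status and prints `FeatureEnabled` when the setting is already on.

```python
import subprocess


def ensure_outbound_federation(run=subprocess.run) -> bool:
    """Hypothetical helper. Returns True if newly enabled, False if already on."""
    result = run(
        ["aws", "iam", "enable-outbound-web-identity-federation"],
        capture_output=True,
        text=True,
    )
    if result.returncode == 0:
        return True
    # Assumption: the "already enabled" case exits nonzero and names FeatureEnabled.
    if "FeatureEnabled" in result.stdout + result.stderr:
        return False
    # Any other failure (for example, missing permissions) needs attention.
    raise RuntimeError(result.stderr.strip())
```

Call `ensure_outbound_federation()` once with credentials for each AWS account. The `run` parameter exists so you can substitute a fake in tests.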

### Obtain your workspace ID

You create a workspace from the AWS Console after completing account setup (see [Set up your account](https://platform.claude.com/docs/en/build-with-claude/claude-platform-on-aws#set-up-your-account)). Workspaces are bound to a single AWS region. You can find the workspace ID in the [Claude Console](https://platform.claude.com/docs/en/build-with-claude/claude-platform-on-aws#using-the-claude-console) under **Workspaces** or in the **Workspaces** section of the AWS Console service page.

Set the `ANTHROPIC_AWS_WORKSPACE_ID` and `AWS_REGION` environment variables so the SDK clients read them automatically:

```bash CLI
# Replace these values with your workspace ID and its AWS region
export ANTHROPIC_AWS_WORKSPACE_ID='wrkspc_01AbCdEf23GhIj'
export AWS_REGION='us-west-2'
```

Instead of setting `AWS_REGION`, you can pass `aws_region` (TypeScript, PHP: `awsRegion`; Go: `AWSRegion`; Java, Rust: `.region()`; C#: `AwsClientOptions.AwsRegion`) when you create the client. All AWS commercial regions are supported. For how the client finds a region, see [Region resolution](https://platform.claude.com/docs/en/build-with-claude/claude-platform-on-aws#region-resolution).
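
If your application relies on these two environment variables, a small startup check can catch a missing or malformed value early. This sketch uses the documented ID format (`wrkspc_` followed by an alphanumeric identifier). The `check_environment` helper is hypothetical and assumes you don’t supply the region some other way.

```python
import os
import re
from typing import List, Mapping

# "wrkspc_" followed by one or more alphanumeric characters.
WORKSPACE_ID_PATTERN = re.compile(r"wrkspc_[A-Za-z0-9]+")


def check_environment(env: Mapping[str, str]) -> List[str]:
    """Hypothetical preflight check. Returns a list of problems, empty if none."""
    problems = []
    if not WORKSPACE_ID_PATTERN.fullmatch(env.get("ANTHROPIC_AWS_WORKSPACE_ID", "")):
        problems.append("ANTHROPIC_AWS_WORKSPACE_ID is missing or malformed")
    # Assumption: the region comes from AWS_REGION, not from a client argument.
    if not env.get("AWS_REGION"):
        problems.append("AWS_REGION is not set")
    return problems


for problem in check_environment(os.environ):
    print(problem)
```

The check validates only the format. It can’t confirm that the region matches the one your workspace is bound to.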

## Authentication

Claude Platform on AWS supports two authentication methods: AWS IAM with Signature Version 4 (SigV4) request signing (primary) and API key authentication. Both use the same base URL and request format.

### SigV4 authentication

SigV4 is the primary authentication method and integrates with your existing AWS IAM policies, roles, and auditing. Configure AWS credentials with any method that the SDK supports. The [AWS default credential provider chain](https://docs.aws.amazon.com/sdkref/latest/guide/standardized-credentials.html) includes:

* Environment variables (`AWS_ACCESS_KEY_ID`, `AWS_SECRET_ACCESS_KEY`, `AWS_SESSION_TOKEN`)
* Shared credentials file (`~/.aws/credentials`)
* Shared config file (`~/.aws/config`), including SSO and `credential_process`
* Web identity (`AWS_WEB_IDENTITY_TOKEN_FILE` and `AWS_ROLE_ARN`) for IRSA and GitHub Actions
* ECS container credentials
* EC2 instance metadata service (IMDS)

Verify that your credentials are working:

```bash CLI
aws sts get-caller-identity
```
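
The SDK signs requests for you, but seeing how SigV4 derives its signing key helps when you debug signature errors. The following sketch shows only the standard key-derivation step, not full request signing. The function names are hypothetical, and the `aws-external-anthropic` service name is taken from the cURL example on this page.

```python
import hashlib
import hmac

SERVICE = "aws-external-anthropic"  # Service name from the cURL example.


def credential_scope(date: str, region: str, service: str = SERVICE) -> str:
    """Hypothetical helper. The date is the request's UTC date as YYYYMMDD."""
    return f"{date}/{region}/{service}/aws4_request"


def derive_signing_key(secret_key: str, date: str, region: str, service: str = SERVICE) -> bytes:
    """Hypothetical helper that chains HMAC-SHA256 over each part of the scope."""
    key = ("AWS4" + secret_key).encode("utf-8")
    for part in (date, region, service, "aws4_request"):
        key = hmac.new(key, part.encode("utf-8"), hashlib.sha256).digest()
    return key


print(credential_scope("20260101", "us-west-2"))
# 20260101/us-west-2/aws-external-anthropic/aws4_request
```

Because the region and service name feed into the key, a signature computed for one region doesn’t validate in another.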

### API key authentication

For simpler integrations, such as local development and scripts, you can authenticate with an API key instead of SigV4. Set the `ANTHROPIC_AWS_API_KEY` environment variable or pass `api_key` (TypeScript, PHP: `apiKey`; Go: `APIKey`; Java: `.apiKey()`; C#: `AwsClientOptions.ApiKey`; Rust: `Auth::ApiKey`) when you create the client.

Generate API keys in the **AWS Console** under **Claude Platform on AWS → API keys**. Click **Generate a key**, then copy the key value. Principals that use API keys need the same IAM permissions as principals that sign requests with SigV4, including two STS actions (see [IAM policies](https://platform.claude.com/docs/en/build-with-claude/claude-platform-on-aws#iam-policies)). Also grant the `aws-external-anthropic:CallWithBearerToken` IAM action to the principals that should be allowed to use API key authentication.

<Note>
  API keys for Claude Platform on AWS are managed in the AWS Console, not the Claude Console. Keys created in the standard Claude Console at [platform.claude.com](https://platform.claude.com/) (for first-party API access) don’t work with the Claude Platform on AWS endpoint.
</Note>
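
Without an SDK, an API key request is an ordinary HTTPS call with a bearer token. The following standard-library sketch reuses the URL, headers, and model from the cURL example on this page, and assumes the key goes in the `Authorization: Bearer` header, as the SDK client sends it. The `build_request` and `send` helpers are hypothetical.

```python
import json
import urllib.request


def build_request(api_key: str, region: str, workspace_id: str, prompt: str) -> urllib.request.Request:
    """Hypothetical helper that builds (but does not send) a Messages API request."""
    body = {
        "model": "claude-opus-5-6",
        "max_tokens": 1024,
        "messages": [{"role": "user", "content": prompt}],
    }
    return urllib.request.Request(
        f"https://aws-external-anthropic.{region}.api.aws/v1/messages",
        data=json.dumps(body).encode("utf-8"),
        headers={
            # Assumption: the AWS-generated key is sent as a bearer token.
            "authorization": f"Bearer {api_key}",
            "content-type": "application/json",
            "anthropic-version": "2026-10-21",
            "anthropic-workspace-id": workspace_id,
        },
        method="POST",
    )


def send(request: urllib.request.Request) -> dict:
    """Hypothetical helper that sends the request and parses the JSON response."""
    with urllib.request.urlopen(request, timeout=60) as response:
        return json.load(response)
```

Pass the values of `ANTHROPIC_AWS_API_KEY`, `AWS_REGION`, and `ANTHROPIC_AWS_WORKSPACE_ID` to `build_request`, then hand the result to `send`.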

#### Short-term API keys

For workloads that need to hand a credential to a separate process (such as an LLM gateway, a serverless function, or a tool that supports bearer-token authentication but not SigV4), generate a short-term API key from your AWS credentials instead of provisioning a long-lived key in the AWS Console.

AWS publishes token-generator libraries for [JavaScript](https://github.com/aws/token-generator-for-aws-external-anthropic-js), [Python](https://github.com/aws/token-generator-for-aws-external-anthropic-python), and [Java](https://github.com/aws/token-generator-for-aws-external-anthropic-java). Each library reads your AWS credentials through the standard provider chain and returns a time-limited token that you send as `Authorization: Bearer <token>`. Token lifetime defaults to 12 hours and is capped at the shortest of your requested duration, the time left until your AWS credentials expire, and 12 hours. See the linked repository READMEs for installation and full configuration options.
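
The lifetime rule amounts to taking a minimum. This sketch models the rule for planning purposes and isn’t the libraries’ own code. The `token_lifetime` function is hypothetical, and it assumes `None` stands for credentials with no expiry.

```python
from datetime import datetime, timedelta, timezone
from typing import Optional

MAX_LIFETIME = timedelta(hours=12)  # Both the default and the upper bound.


def token_lifetime(
    now: datetime,
    credentials_expiry: Optional[datetime],
    requested: timedelta = MAX_LIFETIME,
) -> timedelta:
    """Hypothetical model: the shortest of the applicable limits wins."""
    limits = [requested, MAX_LIFETIME]
    # Assumption: None means the credentials don't expire.
    if credentials_expiry is not None:
        limits.append(credentials_expiry - now)
    return min(limits)


now = datetime(2026, 1, 1, 9, 0, tzinfo=timezone.utc)
# Credentials that expire in one hour limit the token to one hour.
print(token_lifetime(now, now + timedelta(hours=1)))  # 1:00:00
```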

Pass the generated token to the SDK the same way you’d pass an AWS Console-generated API key:

<CodeGroup exclude="shell, csharp, go, php, ruby">
  ```python Python
  from token_generator_for_aws_external_anthropic import TokenGenerator
  from anthropic import AnthropicAWS

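  # Generate a short-term token from your current AWS credentials
  token = TokenGenerator(region="us-west-2").get_token()

  # The workspace ID is read from ANTHROPIC_AWS_WORKSPACE_ID
  client = AnthropicAWS(api_key=token, aws_region="us-west-2")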
  ```

  ```typescript TypeScript
  import { getTokenProvider } from "@aws/token-generator-for-aws-external-anthropic";
  import AnthropicAws from "@anthropic-ai/aws-sdk";

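  // Generate a short-term token from your current AWS credentials
  const tokenProvider = getTokenProvider({ region: "us-west-2" });
  const token = await tokenProvider();

  // The workspace ID is read from ANTHROPIC_AWS_WORKSPACE_ID
  const client = new AnthropicAws({ apiKey: token, awsRegion: "us-west-2" });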
  ```

  ```java Java
  import software.amazon.awsexternalanthropic.token.TokenGenerator;
  import software.amazon.awssdk.regions.Region;
  import com.anthropic.aws.backends.AwsBackend;
  import com.anthropic.client.AnthropicClient;
  import com.anthropic.client.okhttp.AnthropicOkHttpClient;

  void main() {
      String token = TokenGenerator.builder()
          .region(Region.US_WEST_2)
          .build()
          .getToken();

      AnthropicClient client = AnthropicOkHttpClient.builder()
          .backend(AwsBackend.builder()
              .apiKey(token)
              .region(Region.US_WEST_2)
              .workspaceId(System.getenv("ANTHROPIC_AWS_WORKSPACE_ID"))
              .build())
          .build();
  }
  ```
</CodeGroup>

If you can generate the token locally, your process already has SigV4 credentials, and SigV4 authentication is usually the simpler choice. Use short-term keys when the process making API calls is separate from the process that holds AWS credentials.

The SDK does not refresh short-term keys automatically. When a token expires, generate a new one and construct a new client. The principal whose AWS credentials you use to generate the token needs the permissions described in [API key authentication](https://platform.claude.com/docs/en/build-with-claude/claude-platform-on-aws#api-key-authentication).
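
One way to handle expiry is a small wrapper that rebuilds the client shortly before the token runs out. This is a single-threaded sketch, not an SDK feature. `RefreshingClient`, its parameters, and the five-minute safety margin are hypothetical, and it assumes you know the token’s effective lifetime.

```python
import time
from typing import Any, Callable


class RefreshingClient:
    """Hypothetical wrapper that rebuilds a client before its token expires."""

    def __init__(
        self,
        make_token: Callable[[], str],
        make_client: Callable[[str], Any],
        lifetime_s: float,  # Assumption: the token's effective lifetime is known.
        margin_s: float = 300.0,  # Assumption: refresh five minutes early.
        clock: Callable[[], float] = time.time,
    ) -> None:
        self._make_token = make_token
        self._make_client = make_client
        self._usable_s = lifetime_s - margin_s
        self._clock = clock
        self._client = None
        self._refresh_at = 0.0

    def get(self) -> Any:
        """Return the cached client, or a new one if the token is near expiry."""
        now = self._clock()
        if self._client is None or now >= self._refresh_at:
            self._client = self._make_client(self._make_token())
            self._refresh_at = now + self._usable_s
        return self._client
```

With the Python classes shown above, `make_token` could be `lambda: TokenGenerator(region="us-west-2").get_token()` and `make_client` could be `lambda token: AnthropicAWS(api_key=token, aws_region="us-west-2")`. Call `get()` before each request instead of holding on to the client.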

### Credential precedence

The platform-specific client resolves authentication in the following order, starting with what you pass when you create it:

1. `api_key` (TypeScript, PHP: `apiKey`; Go: `APIKey`; Java: `.apiKey()`; C#: `AwsClientOptions.ApiKey`; Rust: `Auth::ApiKey`) → `Authorization: Bearer` header
2. `aws_access_key` (TypeScript, PHP: `awsAccessKey`; Go: `AWSAccessKey`; Java: `.awsAccessKey()`; C#: `AwsClientOptions.AwsAccessKey`; Rust: `Auth::provider()`) + `aws_secret_key` (Ruby: `aws_secret_access_key`; TypeScript, PHP: `awsSecretAccessKey`; Go: `AWSSecretAccessKey`; Java: `.awsSecretAccessKey()`; C#: `AwsClientOptions.AwsSecretAccessKey`; Rust: `aws_credential_types::Credentials`) → AWS SigV4
3. `aws_profile` (TypeScript, PHP: `awsProfile`; Go: `AWSProfile`; Java: `.awsProfile()`; C#: `AwsClientOptions.AwsProfile`; Rust: `Auth::Profile`) → AWS SigV4 with named profile
4. `ANTHROPIC_AWS_API_KEY` environment variable → `Authorization: Bearer` header
5. Default AWS credential provider chain → AWS SigV4
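
The order above can be modeled as a chain of early returns. This sketch illustrates the documented precedence and isn’t the SDK’s implementation. The `resolve_auth` function and its return labels are hypothetical.

```python
from typing import Mapping, Optional


def resolve_auth(
    env: Mapping[str, str],
    api_key: Optional[str] = None,
    aws_access_key: Optional[str] = None,
    aws_secret_key: Optional[str] = None,
    aws_profile: Optional[str] = None,
) -> str:
    """Hypothetical model of the precedence list. The first match wins."""
    if api_key:
        return "bearer:argument"
    if aws_access_key and aws_secret_key:
        return "sigv4:static-keys"
    if aws_profile:
        return "sigv4:profile"
    if env.get("ANTHROPIC_AWS_API_KEY"):
        return "bearer:environment"
    return "sigv4:default-chain"


# An explicit profile outranks an API key set in the environment.
print(resolve_auth({"ANTHROPIC_AWS_API_KEY": "k"}, aws_profile="dev"))  # sigv4:profile
```

One consequence: a leftover `ANTHROPIC_AWS_API_KEY` variable takes priority over the default credential provider chain, so unset it if you intend to use SigV4 through that chain.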

### Region resolution

If you don’t set `aws_region` (TypeScript, PHP: `awsRegion`; Go: `AWSRegion`; Java, Rust: `.region()`; C#: `AwsClientOptions.AwsRegion`), the client reads `AWS_REGION` from the environment. Every SDK except Java then tries `AWS_DEFAULT_REGION`. The TypeScript and Rust SDKs then check your AWS config file. The Java SDK reads the environment only when you call `AwsBackend.fromEnv()`, which uses the [default AWS Region provider chain](https://docs.aws.amazon.com/sdk-for-java/latest/developer-guide/region-selection.html). That chain also checks your AWS config file and EC2 instance metadata.

The client needs a region to sign requests with SigV4 and to build the base URL. There is no default, so `AnthropicAWS` (TypeScript: `AnthropicAws`; C#: `AnthropicAwsClient`; Go: `anthropicaws.NewClient()`; Java: `AwsBackend`; PHP: `Anthropic\Aws\Client`; Ruby: `Anthropic::AWSClient`; Rust: `aws::Client`) fails with an error if it needs a region and can’t find one. With an API key and a base URL in the `ANTHROPIC_AWS_BASE_URL` environment variable, it doesn’t need a region.
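
For an SDK that doesn’t check the AWS config file, such as Python, these rules can be sketched as follows. The `resolve_region` function is hypothetical.

```python
from typing import Mapping, Optional


def resolve_region(
    env: Mapping[str, str],
    aws_region: Optional[str] = None,
    api_key: Optional[str] = None,
) -> Optional[str]:
    """Hypothetical model that returns the region."""
    # Argument first, then AWS_REGION, then AWS_DEFAULT_REGION.
    region = aws_region or env.get("AWS_REGION") or env.get("AWS_DEFAULT_REGION")
    base_url = env.get("ANTHROPIC_AWS_BASE_URL")
    # A region is optional only with both an API key and an explicit base URL.
    if not region and not (api_key and base_url):
        raise ValueError("No AWS region found")
    return region


print(resolve_region({"AWS_DEFAULT_REGION": "us-west-2"}))
```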

## Install an SDK

The [client SDK](https://platform.claude.com/docs/en/cli-sdks-libraries/overview) supports Claude Platform on AWS and provides `AnthropicAWS` (TypeScript: `AnthropicAws`; C#: `AnthropicAwsClient`; Go: `anthropicaws.NewClient()`; Java: `AwsBackend`; PHP: `Anthropic\Aws\Client`; Ruby: `Anthropic::AWSClient`; Rust: `aws::Client`), which handles SigV4 signing, region-based base URL construction, and the `anthropic-workspace-id` header.

<Tabs>
  <Tab title="Python">
    ```bash
    pip install -U "anthropic[aws]"
    ```

    <Tip>
      On macOS with Homebrew Python or other externally managed Python environments, `pip install` can fail with a PEP 668 `externally-managed-environment` error. Create and activate a virtual environment first: `python3 -m venv .venv && source .venv/bin/activate`.
    </Tip>
  </Tab>

  <Tab title="TypeScript">
    ```bash
    npm install @anthropic-ai/aws-sdk
    ```
  </Tab>

  <Tab title="C#">
    ```bash
    dotnet add package Anthropic.Aws
    ```
  </Tab>

  <Tab title="Go">
    ```bash
    go get github.com/anthropics/anthropic-sdk-go/v2/aws
    ```
  </Tab>

  <Tab title="Java">
    <Tabs>
      <Tab title="Gradle">
        ```kotlin
        implementation("com.anthropic:anthropic-java:3.27.0")
        implementation("com.anthropic:anthropic-java-aws:3.27.0")
        ```
      </Tab>

      <Tab title="Maven">
        ```xml
        <dependency>
            <groupId>com.anthropic</groupId>
            <artifactId>anthropic-java</artifactId>
            <version>3.27.0</version>
        </dependency>
        <dependency>
            <groupId>com.anthropic</groupId>
            <artifactId>anthropic-java-aws</artifactId>
            <version>3.27.0</version>
        </dependency>
        ```
      </Tab>
    </Tabs>
  </Tab>

  <Tab title="PHP">
    ```bash
    composer require anthropic-ai/sdk aws/aws-sdk-php
    ```
  </Tab>

  <Tab title="Ruby">
    ```bash
    gem install anthropic aws-sdk-core
    ```
  </Tab>

  <Tab title="Rust">
    ```bash
    cargo add anthropic --features aws
    cargo add tokio --features macros,rt-multi-thread
    ```
  </Tab>
</Tabs>

<Note>
  The SDK client for Claude Platform on AWS is in beta.
</Note>

## Available models

The following models are available on Claude Platform on AWS:

| Model | Model ID |
| :---- | :---- |
| Claude Fable 5.2 | `claude-fable-5-2` |
| Claude Fable 5.1 | `claude-fable-5-1` |
| Claude Fable 5 | `claude-fable-5` |
| Claude Opus 5.6 | `claude-opus-5-6` |
| Claude Opus 5.5 | `claude-opus-5-5` |
| Claude Opus 5 | `claude-opus-5` |
| Claude Opus 4.8 | `claude-opus-4-8` |
| Claude Opus 4.7 | `claude-opus-4-7` |
| Claude Opus 4.6 | `claude-opus-4-6` |
| Claude Opus 4.5 ([deprecated](https://platform.claude.com/docs/en/about-claude/model-deprecations)) | `claude-opus-4-5` |
| Claude Sonnet 5.6 | `claude-sonnet-5-6` |
| Claude Sonnet 5.5 | `claude-sonnet-5-5` |
| Claude Sonnet 5 | `claude-sonnet-5` |
| Claude Sonnet 4.6 | `claude-sonnet-4-6` |
| Claude Haiku 5.5 | `claude-haiku-5-5` |
| Claude Haiku 4.5 | `claude-haiku-4-5` |

Model IDs are identical to those on the first-party Claude API. There are no Bedrock-style ARNs or `anthropic.` prefixes.

New models typically launch on Claude Platform on AWS on the same day as on the first-party Claude API.

Claude Platform on AWS follows the first-party Claude API’s lifecycle schedule. For deprecation and retirement dates, see [Model deprecations](https://platform.claude.com/docs/en/about-claude/model-deprecations).
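
If you’re porting configuration from Amazon Bedrock, a quick guard can flag leftover Bedrock-style identifiers. This sketch only rejects them and doesn’t try to convert them. The `check_model_id` helper is hypothetical, and matching on `arn:` and `anthropic.` is an assumed heuristic.

```python
def check_model_id(model: str) -> str:
    """Hypothetical guard that rejects Bedrock-style model identifiers."""
    # Assumed heuristic: ARNs start with "arn:" and Bedrock IDs contain "anthropic.".
    if model.startswith("arn:") or "anthropic." in model:
        raise ValueError(f"{model!r} looks like a Bedrock ID; use a Claude API model ID")
    return model


print(check_model_id("claude-sonnet-5-6"))  # claude-sonnet-5-6
```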

To have Claude Code migrate your code to a newer model, run this prompt in Claude Code:

```text
/claude-api migrate this project to the latest Claude Opus model
```

## Making requests

Claude Platform on AWS uses the same API endpoints as the first-party Claude API. The differences are the base URL, the authentication method, and the `anthropic-workspace-id` header, which identifies the [workspace](https://platform.claude.com/docs/en/build-with-claude/claude-platform-on-aws#workspaces) a request targets. The header is required on inference and resource requests, such as calls to the Messages API, Models API, Files API, and Claude Managed Agents endpoints. Requests to the [Admin API](https://platform.claude.com/docs/en/manage-claude/admin-api) don’t require it.
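
If you build requests yourself, for example in a gateway, the header rule can be sketched as a path check. The `platform_headers` helper is hypothetical, and treating `/v1/organizations` as the Admin API path prefix is an assumption to verify against the Admin API reference. Authentication headers are left out.

```python
from typing import Dict

# Assumption: Admin API endpoints live under this path prefix.
ADMIN_PREFIX = "/v1/organizations"


def platform_headers(path: str, workspace_id: str) -> Dict[str, str]:
    """Hypothetical helper that returns the non-authentication headers for a request."""
    headers = {"anthropic-version": "2026-10-21"}
    is_admin = path == ADMIN_PREFIX or path.startswith(ADMIN_PREFIX + "/")
    # Inference and resource requests must name the target workspace.
    if not is_admin:
        headers["anthropic-workspace-id"] = workspace_id
    return headers


print(platform_headers("/v1/messages", "wrkspc_01AbCdEf23GhIj"))
```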

Before running these examples, complete the steps in [Before making API calls](https://platform.claude.com/docs/en/build-with-claude/claude-platform-on-aws#before-making-api-calls). If you have a Zero Data Retention (ZDR) arrangement, [check that it applies to Claude Opus 5.6](https://platform.claude.com/docs/en/build-with-claude/claude-platform-on-aws#data-retention) before you call that model.

<CodeGroup>
  ```bash cURL
  # Replace us-west-2 with your AWS region in both the URL and --aws-sigv4
  # Omit the x-amz-security-token header if you use long-term IAM user credentials
  curl "https://aws-external-anthropic.us-west-2.api.aws/v1/messages" \
    --aws-sigv4 "aws:amz:us-west-2:aws-external-anthropic" \
    -u "$AWS_ACCESS_KEY_ID:$AWS_SECRET_ACCESS_KEY" \
    -H "x-amz-security-token: $AWS_SESSION_TOKEN" \
    -H "content-type: application/json" \
    -H "anthropic-version: 2026-10-21" \
    -H "anthropic-workspace-id: $ANTHROPIC_AWS_WORKSPACE_ID" \
    -d '{
      "model": "claude-opus-5-6",
      "max_tokens": 1024,
      "messages": [
        {"role": "user", "content": "Hello!"}
      ]
    }'
  ```

  ```bash CLI
  # Replace us-west-2 with your AWS region
  # ant reads ANTHROPIC_API_KEY. Generate a key in the AWS Console
  # (see API key authentication).
  export ANTHROPIC_API_KEY="YOUR_AWS_API_KEY"

  ant messages create \
    --base-url https://aws-external-anthropic.us-west-2.api.aws \
    --workspace-id "$ANTHROPIC_AWS_WORKSPACE_ID" \
    --model claude-opus-5-6 \
    --max-tokens 1024 \
    --message '{role: user, content: "Hello!"}'
  ```

  ```python Python
  from anthropic import AnthropicAWS

  client = AnthropicAWS()

  message = client.messages.create(
      model="claude-opus-5-6",
      max_tokens=1024,
      messages=[{"role": "user", "content": "Hello!"}],
  )
  print(message)
  ```

  ```typescript TypeScript
  import AnthropicAws from "@anthropic-ai/aws-sdk";

  const client = new AnthropicAws();

  const message = await client.messages.create({
    model: "claude-opus-5-6",
    max_tokens: 1024,
    messages: [{ role: "user", content: "Hello!" }]
  });
  console.log(message);
  ```

  ```csharp C#
  using Anthropic;
  using Anthropic.Aws;
  using Anthropic.Models.Messages;

  var client = new AnthropicAwsClient();

  var message = await client.Messages.Create(new()
  {
      Model = Model.ClaudeOpus5_6,
      MaxTokens = 1024,
      Messages = [new UserMessageParam { Content = "Hello!" }]
  });

  Console.WriteLine(message);
  ```

  ```go Go
  client, err := anthropicaws.NewClient(context.Background(), anthropicaws.ClientConfig{})
  if err != nil {
  	panic(err)
  }

  message, err := client.Messages.New(context.Background(), anthropic.MessageNewParams{
  	Model:     anthropic.ModelClaudeOpus5_6,
  	MaxTokens: 1024,
  	Messages: []anthropic.MessageParam{
  		anthropic.NewUserMessage(anthropic.NewTextBlock("Hello!")),
  	},
  })
  if err != nil {
  	panic(err)
  }

  fmt.Println(message)
  ```

  ```java Java
  import com.anthropic.aws.backends.AwsBackend;
  import com.anthropic.client.AnthropicClient;
  import com.anthropic.client.okhttp.AnthropicOkHttpClient;
  import com.anthropic.models.messages.Message;
  import com.anthropic.models.messages.MessageCreateParams;
  import com.anthropic.models.messages.Model;

  void main() {
      AnthropicClient client = AnthropicOkHttpClient.builder()
          .backend(AwsBackend.fromEnv())
          .build();

      Message message = client.messages().create(
          MessageCreateParams.builder()
              .model(Model.CLAUDE_OPUS_5_6)
              .maxTokens(1024)
              .addUserMessage("Hello!")
              .build()
      );

      IO.println(message);
  }
  ```

  ```php PHP
  <?php

  // Assumes the SDK was installed with Composer
  require __DIR__ . '/vendor/autoload.php';

  use Anthropic\Aws\Client;
  use Anthropic\Messages\Model;

  $client = new Client();

  $message = $client->messages->create(
      model: Model::CLAUDE_OPUS_5_6,
      maxTokens: 1024,
      messages: [['role' => 'user', 'content' => 'Hello!']],
  );

  echo $message;
  ```

  ```ruby Ruby
  require "anthropic"

  client = Anthropic::AWSClient.new

  message = client.messages.create(
    model: Anthropic::Model::CLAUDE_OPUS_5_6,
    max_tokens: 1024,
    messages: [{ role: "user", content: "Hello!" }]
  )

  puts message
  ```

  ```rust Rust
  use anthropic::{
      platforms::aws,
      types::messages::{MessageCreateParams, MessageParam, Model},
  };

  // Assumes the Tokio runtime
  #[tokio::main]
  async fn main() -> Result<(), Box<dyn std::error::Error>> {
      let client = aws::Client::from_env()?;

      let question = MessageParam::user("Hello!");
      let params = MessageCreateParams::new(Model::ClaudeOpus5_6, [question], 1024);
      let message = client.messages().create(params).await?;
      println!("{message:#?}");
      Ok(())
  }
  ```
</CodeGroup>

The SDK client reads `AWS_REGION` and `ANTHROPIC_AWS_WORKSPACE_ID` from the environment. You can override either value when you create the client:

| Language | Region | Workspace ID |
| :---- | :---- | :---- |
| Python, Ruby | `aws_region` | `workspace_id` |
| TypeScript, PHP | `awsRegion` | `workspaceId` |
| Go | `AWSRegion` | `WorkspaceID` |
| Java | `.region()` | `.workspaceId()` |
| Rust | `.region()` | `.workspace_id()` |
| C# | `AwsClientOptions.AwsRegion` | `AwsClientOptions.WorkspaceId` |

The client fails with an error if it can’t find the workspace ID, or if it needs a region and can’t find one.
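
The lookup order can be sketched as follows. This illustrates the behavior described here and isn’t the SDK’s implementation: `resolve_client_config`, its `needs_region` and `env` parameters, and the `ValueError` type are assumptions.

```python
import os
from typing import Mapping, Optional, Tuple


# Hypothetical helper that mimics the documented lookup order.
def resolve_client_config(
    aws_region: Optional[str] = None,
    workspace_id: Optional[str] = None,
    needs_region: bool = True,
    env: Optional[Mapping[str, str]] = None,
) -> Tuple[Optional[str], str]:
    env = os.environ if env is None else env

    # Explicit arguments override environment variables.
    region = aws_region or env.get("AWS_REGION") or env.get("AWS_DEFAULT_REGION")
    workspace = workspace_id or env.get("ANTHROPIC_AWS_WORKSPACE_ID")

    if not workspace:
        raise ValueError("workspace ID not found")
    if needs_region and not region:
        raise ValueError("AWS region not found")
    return region, workspace


sample_env = {
    "AWS_REGION": "us-west-2",
    "ANTHROPIC_AWS_WORKSPACE_ID": "wrkspc_01AbCdEf23GhIj",
}
print(resolve_client_config(aws_region="us-east-2", env=sample_env))
# ('us-east-2', 'wrkspc_01AbCdEf23GhIj')
```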

<Note>
  The `x-amz-security-token` header (cURL) is required only for temporary credentials, such as those from IAM roles, SSO, or STS. Omit it when you use long-term IAM user credentials. The SDK clients handle this automatically based on the credential source.
</Note>

The `--aws-sigv4` value follows the format `aws:amz:<region>:<service>`. The SigV4 service name is `aws-external-anthropic`, and the region must match the region in your endpoint URL. A mismatch in either produces a generic signature-rejection error rather than a specific diagnostic.
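
One way to avoid a mismatch is to derive the URL and the `--aws-sigv4` value from a single region variable. The following sketch does that; `signed_target` is a hypothetical helper name.

```python
from typing import Tuple

SERVICE = "aws-external-anthropic"


# Hypothetical helper: both values share one region, so they can't diverge.
def signed_target(region: str, path: str = "/v1/messages") -> Tuple[str, str]:
    url = f"https://{SERVICE}.{region}.api.aws{path}"
    sigv4 = f"aws:amz:{region}:{SERVICE}"
    return url, sigv4


url, sigv4 = signed_target("us-west-2")
print(url)    # https://aws-external-anthropic.us-west-2.api.aws/v1/messages
print(sigv4)  # aws:amz:us-west-2:aws-external-anthropic
```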

### Context window

Context window sizes on Claude Platform on AWS are identical to those on the first-party Claude API. See [Context windows](https://platform.claude.com/docs/en/build-with-claude/context-windows) for per-model limits.

### Connect through AWS PrivateLink

To connect your VPC to the Claude Platform on AWS endpoint through AWS PrivateLink, create an interface VPC endpoint in your workspace’s AWS region. For the procedure, see [Access an AWS service using an interface VPC endpoint](https://docs.aws.amazon.com/vpc/latest/privatelink/create-interface-endpoint.html) in the AWS documentation.

The endpoint service name follows this format:

```text wrap
com.amazonaws.{region}.aws-external-anthropic
```

For example:

```text wrap
com.amazonaws.us-east-2.aws-external-anthropic
```

The endpoint service name is a different string from the hostname in the base URL, `aws-external-anthropic.{region}.api.aws`. That hostname is the service’s private DNS name. With private DNS enabled on the interface endpoint, it resolves to that endpoint inside your VPC. The SDK client and cURL requests keep the same base URL.
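
The following sketch keeps the two names apart and offers a rough check that private DNS is in effect. All function names are hypothetical, and the check assumes your VPC uses private IPv4 ranges such as `10.0.0.0/8`.

```python
import ipaddress
import socket
from typing import List


# Hypothetical helpers for illustration.
def endpoint_service_name(region: str) -> str:
    """Name to use when you create the interface VPC endpoint."""
    return f"com.amazonaws.{region}.aws-external-anthropic"


def api_hostname(region: str) -> str:
    """Hostname that clients keep using in the base URL."""
    return f"aws-external-anthropic.{region}.api.aws"


def all_private(addresses: List[str]) -> bool:
    return bool(addresses) and all(
        ipaddress.ip_address(address).is_private for address in addresses
    )


def resolves_privately(region: str) -> bool:
    # Assumption: the endpoint's network interfaces have private IPv4 addresses.
    infos = socket.getaddrinfo(api_hostname(region), 443, family=socket.AF_INET)
    return all_private([info[4][0] for info in infos])


print(endpoint_service_name("us-east-2"))
# com.amazonaws.us-east-2.aws-external-anthropic
```

Call `resolves_privately` from a host inside the VPC. A `False` result suggests the hostname isn’t resolving to the interface endpoint.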

## Feature support

Claude Platform on AWS uses Claude API endpoints directly, so it has feature parity with the first-party Claude API except where noted in the [feature limitations](https://platform.claude.com/docs/en/build-with-claude/claude-platform-on-aws#features-not-supported):

* **Feature access:** Because Anthropic operates both platforms, most new features and beta headers become available on Claude Platform on AWS without a separate integration step. See [feature limitations](https://platform.claude.com/docs/en/build-with-claude/claude-platform-on-aws#features-not-supported) for exceptions.
* **Beta features:** Pass the standard `anthropic-beta` header to access beta features, as you would with the Claude API.
* **Agent Skills:** Use pre-built and custom [Agent Skills](https://platform.claude.com/docs/en/agents-and-tools/agent-skills/overview) with the same `container.skills` parameter as the Claude API. All pre-built Skills (PowerPoint, Excel, Word, PDF) work without extra setup.
* **Code execution:** Run code in Anthropic’s managed sandbox using the [code execution tool](https://platform.claude.com/docs/en/agents-and-tools/tool-use/code-execution-tool).
* **Tool use:** All [tool use capabilities](https://platform.claude.com/docs/en/agents-and-tools/tool-use/overview) are available.
* **Thinking:** [Adaptive thinking](https://platform.claude.com/docs/en/build-with-claude/thinking), the [effort parameter](https://platform.claude.com/docs/en/build-with-claude/effort), and, on the models that support it, [extended thinking](https://platform.claude.com/docs/en/build-with-claude/extended-thinking) work with the same parameters as the Claude API.
* **Streaming:** Stream responses in real time with full server-sent events (SSE) support.
* **Batch processing:** Submit batch requests for high-throughput workloads.
* **Prompt caching:** Cache tools, system prompts, and message history to reduce latency and cost. All prompt caching capabilities (5-minute TTL, 1-hour TTL, and automatic caching) are available.
* **Files API:** Upload and reference files across requests.
* **Customer-managed encryption keys (CMEK):** [CMEK](https://platform.claude.com/docs/en/manage-claude/cmek) is available with [AWS KMS](https://platform.claude.com/docs/en/manage-claude/cmek-aws-kms) keys only. Google Cloud KMS and Azure Key Vault keys cannot be registered.
  * **Key requirements:** The key must be a single-region KMS key in the same AWS account and region as the workspace it is attached to. Its key policy must grant access to the `aws-external-anthropic.amazonaws.com` service principal. See [Set up CMEK on Claude Platform on AWS](https://platform.claude.com/docs/en/manage-claude/cmek-claude-platform-on-aws).
  * **Registration:** Register and attach keys in the [Claude Console](https://platform.claude.com/docs/en/build-with-claude/claude-platform-on-aws#using-the-claude-console). The external key endpoints are also available, authorized through [IAM actions](https://platform.claude.com/docs/en/api/claude-platform-on-aws-iam-actions#encryption-keys).
  * **Validation:** There is no separate validation step. The key is implicitly validated when you attach it to a workspace (the attach call performs an encrypt/decrypt round), so a key policy problem surfaces at attach time rather than at registration.
* **Compliance API:** With the Admin role and the `UpdateComplianceSettings` IAM action, you can turn on the [Compliance API](https://platform.claude.com/docs/en/manage-claude/compliance-api) in the [Claude Console](https://platform.claude.com/docs/en/build-with-claude/claude-platform-on-aws#using-the-claude-console). After it’s on, you can read its [Activity Feed](https://platform.claude.com/docs/en/manage-claude/compliance-activity-feed) and use the [Safety Cases API](https://platform.claude.com/docs/en/manage-claude/enterprise-frontier-safeguards/safety-cases-api?cloud=aws#get-access) with AWS credentials. The Safety Cases API is in beta. See [Set up the Compliance API](https://platform.claude.com/docs/en/manage-claude/compliance-api-access#set-up-the-compliance-api).
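
Because CMEK problems can go unnoticed until you attach a key, a local check of the ARNs might catch some of them earlier. This sketch compares a KMS key ARN with a workspace ARN and relies on the AWS convention that multi-Region key IDs start with `mrk-`. The `cmek_problems` name and the sample key ID are hypothetical, and the sketch doesn’t inspect the key policy.

```python
from typing import List


# Hypothetical preflight check; it doesn't replace validation at attach time.
def cmek_problems(key_arn: str, workspace_arn: str) -> List[str]:
    # ARN layout: arn:partition:service:region:account:resource
    _, _, service, key_region, key_account, key_resource = key_arn.split(":", 5)
    _, _, _, ws_region, ws_account, _ = workspace_arn.split(":", 5)

    problems = []
    if service != "kms":
        problems.append("not an AWS KMS key")
    if key_resource.startswith("key/mrk-"):
        problems.append("multi-region key")
    if key_region != ws_region:
        problems.append("region mismatch")
    if key_account != ws_account:
        problems.append("account mismatch")
    return problems


workspace = (
    "arn:aws:aws-external-anthropic:us-west-2:123456789012:"
    "workspace/wrkspc_01AbCdEf23GhIj"
)
# Hypothetical key created in a different region from the workspace.
key = "arn:aws:kms:us-east-2:123456789012:key/1234abcd-12ab-34cd-56ef-1234567890ab"
print(cmek_problems(key, workspace))  # ['region mismatch']
```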

See the [comparison table](https://platform.claude.com/docs/en/build-with-claude/claude-platform-on-aws#claude-platform-on-aws-vs-amazon-bedrock) for feature-availability differences from Amazon Bedrock.

### Claude Managed Agents

[Claude Managed Agents](https://platform.claude.com/docs/en/managed-agents/overview) is available on Claude Platform on AWS, including [agents](https://platform.claude.com/docs/en/managed-agents/agent-setup), [environments](https://platform.claude.com/docs/en/managed-agents/environments), [sessions](https://platform.claude.com/docs/en/managed-agents/sessions), [scheduled deployments](https://platform.claude.com/docs/en/managed-agents/scheduled-deployments), [credential vaults](https://platform.claude.com/docs/en/managed-agents/vaults), [memory stores](https://platform.claude.com/docs/en/managed-agents/memory), [webhooks](https://platform.claude.com/docs/en/managed-agents/webhooks), [multiagent orchestration](https://platform.claude.com/docs/en/managed-agents/multiagent-orchestration), and [self-hosted sandboxes](https://platform.claude.com/docs/en/managed-agents/self-hosted-sandboxes).

Sessions and self-hosted workers on Claude Platform on AWS differ from first-party Claude Managed Agents in three ways:

* **Autonomous-session reauthentication:** A session can run autonomously, without any [user events](https://platform.claude.com/docs/en/managed-agents/reference#event-types), for up to 6 hours. After 6 hours, the session requires reauthentication before it continues. To reauthenticate, send any user-role event to the session (see [Session event stream](https://platform.claude.com/docs/en/managed-agents/events-and-streaming)).
* **[Memory stores in self-hosted sandboxes](https://platform.claude.com/docs/en/managed-agents/self-hosted-sandboxes-memory):** A session that runs on a self-hosted environment cannot attach memory stores; a session that includes one is rejected at creation. Sessions on cloud environments attach memory stores as usual. On first-party Claude Managed Agents, sessions on both cloud and self-hosted environments can attach memory stores.
* **[Worker authentication on self-hosted environments](https://platform.claude.com/docs/en/managed-agents/self-hosted-sandboxes#prerequisites):** A worker authenticates with AWS IAM (SigV4) or an [API key generated in the AWS Console](https://platform.claude.com/docs/en/build-with-claude/claude-platform-on-aws#api-key-authentication), not an environment key. Environment keys generated in the Claude Console don’t work with the Claude Platform on AWS endpoint.
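
For long-running sessions, you might track the 6-hour limit yourself. This sketch measures how long the session has run without any user events. The `needs_user_event` name and the 15-minute margin are hypothetical.

```python
from datetime import datetime, timedelta, timezone

AUTONOMOUS_LIMIT = timedelta(hours=6)


# Hypothetical helper that measures the time without any user events.
def needs_user_event(
    last_user_event: datetime,
    now: datetime,
    margin: timedelta = timedelta(minutes=15),
) -> bool:
    """Return True when the session is within `margin` of the limit or past it."""
    return now - last_user_event >= AUTONOMOUS_LIMIT - margin


start = datetime(2026, 1, 1, 8, 0, tzinfo=timezone.utc)
print(needs_user_event(start, start + timedelta(hours=5)))              # False
print(needs_user_event(start, start + timedelta(hours=5, minutes=50)))  # True
```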

### HIPAA readiness

HIPAA readiness is available on Claude Platform on AWS. To enable it in the Claude Console, you need the following:

* **A private offer:** Your organization needs an active [private offer](https://platform.claude.com/docs/en/about-claude/pricing#private-offers) for Claude Platform on AWS. After you accept the offer, the **HIPAA compliance** card in the Claude Console can take a day or more to appear.
* **An organization without ZDR:** If your organization has a Zero Data Retention (ZDR) arrangement, set up a separate organization in another AWS account. The separate organization also needs an active private offer.
* **The Admin role:** [Sign in to the Claude Console](https://platform.claude.com/docs/en/build-with-claude/claude-platform-on-aws#signing-in) with this role.

If your organization doesn’t meet these requirements or the **HIPAA compliance** card still doesn’t appear, contact your Anthropic account representative or the [Anthropic sales team](https://claude.com/contact-sales).

HIPAA readiness applies to your whole organization, and it doesn’t carry over from another Anthropic organization. Before you enable it, check the [feature eligibility table](https://platform.claude.com/docs/en/manage-claude/api-and-data-retention#feature-eligibility) and [What HIPAA readiness does not cover](https://platform.claude.com/docs/en/manage-claude/api-and-data-retention#what-hipaa-readiness-does-not-cover). For requirements, covered features, and what to confirm with your Anthropic account representative, see the [HIPAA Implementation Guide](https://trust.anthropic.com/resources).

<Warning>
  After you enable HIPAA readiness for your organization, the configuration is permanent. An administrator can’t disable it.
</Warning>

To accept Anthropic’s Business Associate Agreement (BAA), follow the steps in [Enable in the Console (standard BAA)](https://platform.claude.com/docs/en/manage-claude/api-and-data-retention#enable-in-the-console-standard-baa).

When you accept, Anthropic emails a record of your acceptance to the email address entered during [account setup](https://platform.claude.com/docs/en/build-with-claude/claude-platform-on-aws#set-up-your-account). Keep the following in mind:

* **A copy for a second address:** Before you accept, you can enter one more address in the same domain as the account setup address. If the account setup address uses a public email provider, you can’t add a second address.
* **Customer-managed encryption keys:** If any workspace has a [customer-managed encryption key](https://platform.claude.com/docs/en/manage-claude/cmek), Anthropic might not email the record. After you accept, download the BAA from the card instead.

### Features not supported

The following capabilities are not currently available on Claude Platform on AWS:

* **Parts of the Admin API:** For details, see the Claude Platform on AWS part of [Cloud platforms](https://platform.claude.com/docs/en/manage-claude/admin-api#cloud-platforms) on the Admin API page. To manage organization membership, use AWS IAM instead of the Admin API.
* **Workspace member management:** Adding or removing users from individual workspaces is not available. AWS IAM policies on workspace ARNs control access.
* **Claude Code workspace and Claude Code Analytics API:** The Claude Code workspace with automatic rate limits is not available. Claude Code usage appears in the general usage view rather than a dedicated screen.
* **OAuth authentication:** Not supported. Use SigV4 or API key authentication.
* **Fast mode:** Not available on Claude Platform on AWS.
* **Signing in with Claude (beta):** To support [signing in with Claude](https://platform.claude.com/docs/en/manage-claude/oauth-apps/sign-in-with-claude), create your app in an organization on the first-party Claude API instead.
* **OpenAI-compatible API endpoints:** Not available on Claude Platform on AWS.
* **MCP tunnels:** Only MCP servers exposed over the public internet are supported.
* **Linked billing (beta):** [Linked billing](https://platform.claude.com/docs/en/manage-claude/oauth-apps/linked-billing) is not available on Claude Platform on AWS.
* **Workload authorization grants (beta):** [Workload authorization grants](https://platform.claude.com/docs/en/managed-agents/workload-authorization-grants) are not available on Claude Platform on AWS.

## Data residency

Claude Platform on AWS supports the following inference geographies:

* **US:** Inference stays within US data centers. A 1.1x pricing multiplier applies.
* **Global:** Inference can route to any Anthropic-operated data center worldwide. Standard pricing applies.
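
As a rough illustration of the multiplier, the following sketch scales a cost computed at standard pricing. The `estimate_cost` name and the $200 figure are hypothetical, and actual invoices might round differently.

```python
from decimal import Decimal

GEO_MULTIPLIER = {"global": Decimal("1"), "us": Decimal("1.1")}


# Hypothetical helper: scale a standard-pricing cost and round to cents.
def estimate_cost(standard_cost: Decimal, inference_geo: str) -> Decimal:
    scaled = standard_cost * GEO_MULTIPLIER[inference_geo]
    return scaled.quantize(Decimal("0.01"))


print(estimate_cost(Decimal("200.00"), "global"))  # 200.00
print(estimate_cost(Decimal("200.00"), "us"))      # 220.00
```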

<Note>
  The AWS region your workspace is bound to controls which gateway endpoint you call and where AWS-side resources (IAM, CloudTrail, billing) are scoped. It does not pin where model inference runs. To pin inference to a specific geography, set `inference_geo` on each request or configure a workspace default.
</Note>

Set the inference geography for each request with the `inference_geo` parameter:

<CodeGroup>
  ```bash cURL
  # Replace us-west-2 with your AWS region in both the URL and --aws-sigv4
  # Omit the x-amz-security-token header if you use long-term IAM user credentials
  curl "https://aws-external-anthropic.us-west-2.api.aws/v1/messages" \
    --aws-sigv4 "aws:amz:us-west-2:aws-external-anthropic" \
    -u "$AWS_ACCESS_KEY_ID:$AWS_SECRET_ACCESS_KEY" \
    -H "x-amz-security-token: $AWS_SESSION_TOKEN" \
    -H "content-type: application/json" \
    -H "anthropic-version: 2026-10-21" \
    -H "anthropic-workspace-id: $ANTHROPIC_AWS_WORKSPACE_ID" \
    -d '{
      "model": "claude-opus-5-6",
      "max_tokens": 1024,
      "inference_geo": "us",
      "messages": [
        {"role": "user", "content": "Hello!"}
      ]
    }'
  ```

  ```bash CLI
  # Replace us-west-2 with your AWS region
  # ant reads ANTHROPIC_API_KEY. Generate a key in the AWS Console
  # (see API key authentication).
  export ANTHROPIC_API_KEY="YOUR_AWS_API_KEY"

  ant messages create \
    --base-url https://aws-external-anthropic.us-west-2.api.aws \
    --workspace-id "$ANTHROPIC_AWS_WORKSPACE_ID" \
    --model claude-opus-5-6 \
    --max-tokens 1024 \
    --inference-geo us \
    --message '{role: user, content: "Hello!"}'
  ```

  ```python Python
  from anthropic import AnthropicAWS

  client = AnthropicAWS()

  message = client.messages.create(
      model="claude-opus-5-6",
      max_tokens=1024,
      inference_geo="us",
      messages=[{"role": "user", "content": "Hello!"}],
  )
  print(message)
  ```

  ```typescript TypeScript
  import AnthropicAws from "@anthropic-ai/aws-sdk";

  const client = new AnthropicAws();

  const message = await client.messages.create({
    model: "claude-opus-5-6",
    max_tokens: 1024,
    inference_geo: "us",
    messages: [{ role: "user", content: "Hello!" }]
  });
  console.log(message);
  ```

  ```csharp C#
  using Anthropic;
  using Anthropic.Aws;
  using Anthropic.Models.Messages;

  var client = new AnthropicAwsClient();

  var message = await client.Messages.Create(new()
  {
      Model = Model.ClaudeOpus5_6,
      MaxTokens = 1024,
      InferenceGeo = "us",
      Messages = [new UserMessageParam { Content = "Hello!" }]
  });

  Console.WriteLine(message);
  ```

  ```go Go
  client, err := anthropicaws.NewClient(context.Background(), anthropicaws.ClientConfig{})
  if err != nil {
  	panic(err)
  }

  message, err := client.Messages.New(context.Background(), anthropic.MessageNewParams{
  	Model:        anthropic.ModelClaudeOpus5_6,
  	MaxTokens:    1024,
  	InferenceGeo: anthropic.String("us"),
  	Messages: []anthropic.MessageParam{
  		anthropic.NewUserMessage(anthropic.NewTextBlock("Hello!")),
  	},
  })
  if err != nil {
  	panic(err)
  }

  fmt.Println(message)
  ```

  ```java Java
  import com.anthropic.aws.backends.AwsBackend;
  import com.anthropic.client.AnthropicClient;
  import com.anthropic.client.okhttp.AnthropicOkHttpClient;
  import com.anthropic.models.messages.Message;
  import com.anthropic.models.messages.MessageCreateParams;
  import com.anthropic.models.messages.Model;

  void main() {
      AnthropicClient client = AnthropicOkHttpClient.builder()
          .backend(AwsBackend.fromEnv())
          .build();

      Message message = client.messages().create(
          MessageCreateParams.builder()
              .model(Model.CLAUDE_OPUS_5_6)
              .maxTokens(1024)
              .inferenceGeo("us")
              .addUserMessage("Hello!")
              .build()
      );

      IO.println(message);
  }
  ```

  ```php PHP
  <?php

  // Assumes the SDK was installed with Composer
  require __DIR__ . '/vendor/autoload.php';

  use Anthropic\Aws\Client;
  use Anthropic\Messages\Model;

  $client = new Client();

  $message = $client->messages->create(
      model: Model::CLAUDE_OPUS_5_6,
      maxTokens: 1024,
      inferenceGeo: 'us',
      messages: [['role' => 'user', 'content' => 'Hello!']],
  );

  echo $message;
  ```

  ```ruby Ruby
  require "anthropic"

  client = Anthropic::AWSClient.new

  message = client.messages.create(
    model: Anthropic::Model::CLAUDE_OPUS_5_6,
    max_tokens: 1024,
    inference_geo: "us",
    messages: [{ role: "user", content: "Hello!" }]
  )

  puts message
  ```

  ```rust Rust
  use anthropic::{
      platforms::aws,
      types::messages::{MessageCreateParams, MessageParam, Model},
  };

  // Assumes the Tokio runtime
  #[tokio::main]
  async fn main() -> Result<(), Box<dyn std::error::Error>> {
      let client = aws::Client::from_env()?;

      let question = MessageParam::user("Hello!");
      let params =
          MessageCreateParams::new(Model::ClaudeOpus5_6, [question], 1024).inference_geo("us");
      let message = client.messages().create(params).await?;
      println!("{message:#?}");
      Ok(())
  }
  ```
</CodeGroup>

If you omit `inference_geo`, the request uses the workspace’s `default_inference_geo` if one is configured, otherwise `global`.

The `inference_geo` parameter is supported on Claude 4.6 and later models. Requests with `inference_geo` on earlier models return a 400 error. See [Data residency](https://platform.claude.com/docs/en/manage-claude/data-residency#model-availability) for model availability details.
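
The fallback order and the model restriction can be sketched together. The `effective_geo` name is hypothetical, the set of earlier models covers only those in the model table on this page, and the sketch doesn’t attempt to model how a workspace default applies to those earlier models.

```python
from typing import Optional

# Models on this page that predate Claude 4.6.
NO_INFERENCE_GEO = {"claude-opus-4-5", "claude-haiku-4-5"}


# Hypothetical helper that mirrors the documented rules on the client side.
def effective_geo(
    model: str,
    request_geo: Optional[str] = None,
    workspace_default: Optional[str] = None,
) -> str:
    if request_geo and model in NO_INFERENCE_GEO:
        # The API returns a 400 error for this combination.
        raise ValueError(f"{model} does not support inference_geo")
    # Request value first, then the workspace default, then "global".
    return request_geo or workspace_default or "global"


print(effective_geo("claude-opus-5-6"))                          # global
print(effective_geo("claude-opus-5-6", workspace_default="us"))  # us
```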

Workspace-level inference geography controls (`allowed_inference_geos` and `default_inference_geo`) are also available on Claude Platform on AWS. See [Workspace-level restrictions](https://platform.claude.com/docs/en/manage-claude/data-residency#workspace-level-restrictions).

## Workspaces

Inference and resource requests on Claude Platform on AWS target a workspace. You pass the workspace’s ID in the `anthropic-workspace-id` header on these API calls. Workspace IDs use the tagged format `wrkspc_` followed by an alphanumeric identifier (for example, `wrkspc_01AbCdEf23GhIj`). See [Obtain your workspace ID](https://platform.claude.com/docs/en/build-with-claude/claude-platform-on-aws#obtain-your-workspace-id) if you don’t have it yet.
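
A quick format check can catch mistakes such as passing a workspace ARN in place of the ID. This sketch uses a hypothetical `is_workspace_id` helper, assumes no fixed identifier length, and doesn’t confirm that the workspace exists.

```python
import re

# Assumption: any nonempty run of ASCII letters and digits follows the prefix.
WORKSPACE_ID = re.compile(r"wrkspc_[A-Za-z0-9]+")


# Hypothetical helper: checks the format only.
def is_workspace_id(value: str) -> bool:
    return WORKSPACE_ID.fullmatch(value) is not None


print(is_workspace_id("wrkspc_01AbCdEf23GhIj"))            # True
print(is_workspace_id("workspace/wrkspc_01AbCdEf23GhIj"))  # False
```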

### Workspace scoping

Each workspace is bound to a single AWS region. A workspace created in `us-west-2` can be accessed only through the `us-west-2` endpoint. Usage, quotas, cost, files, batches, and Skills all roll up by workspace, so the Claude Console’s per-workspace views also give you per-region breakdowns.

Workspaces also serve as the primary IAM resource for Claude Platform on AWS. You grant or deny access to specific workspaces through AWS IAM policies using the workspace ARN. The ARN’s resource segment is the same `wrkspc_`-prefixed ID you pass in the `anthropic-workspace-id` header:

```text wrap
arn:aws:aws-external-anthropic:{region}:{account-id}:workspace/{workspace-id}
```

For example:

```text wrap
arn:aws:aws-external-anthropic:us-west-2:123456789012:workspace/wrkspc_01AbCdEf23GhIj
```
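
Because the ARN contains both the region and the workspace ID, you can derive the base URL and header value from it. This is a minimal sketch with a hypothetical `target_from_arn` helper.

```python
from typing import Tuple


# Hypothetical helper: workspace ARN -> (base URL, anthropic-workspace-id value).
def target_from_arn(arn: str) -> Tuple[str, str]:
    _, _, service, region, _, resource = arn.split(":", 5)
    resource_type, _, workspace_id = resource.partition("/")
    if service != "aws-external-anthropic" or resource_type != "workspace":
        raise ValueError("not a workspace ARN")
    # The workspace is reachable only through the endpoint in its own region.
    return f"https://aws-external-anthropic.{region}.api.aws", workspace_id


base_url, workspace_id = target_from_arn(
    "arn:aws:aws-external-anthropic:us-west-2:123456789012:"
    "workspace/wrkspc_01AbCdEf23GhIj"
)
print(base_url)      # https://aws-external-anthropic.us-west-2.api.aws
print(workspace_id)  # wrkspc_01AbCdEf23GhIj
```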

See [IAM policies](https://platform.claude.com/docs/en/build-with-claude/claude-platform-on-aws#iam-policies) for policy examples.

### Managing workspaces

Create, rename, or archive workspaces from the AWS Console **Workspaces** page or with the [Admin API](https://platform.claude.com/docs/en/manage-claude/admin-api) workspace endpoints. These endpoints don’t require the `anthropic-workspace-id` header. The create and list operations act on the organization; the get, update, and archive operations take the workspace ID in the URL path. A new workspace is bound to the AWS region of the endpoint you call to create it (see [Workspace scoping](https://platform.claude.com/docs/en/build-with-claude/claude-platform-on-aws#workspace-scoping)). With the Admin role, you can also create, rename, and archive workspaces from the Claude Console **Workspaces** page.

## Using the Claude Console

Claude Platform on AWS uses the standard Claude Console at [platform.claude.com](https://platform.claude.com/). When you sign in from the AWS Console, an **Account managed by AWS** indicator appears in the bottom-left corner of the Claude Console sidebar, and the Claude Console is scoped to your Claude Platform on AWS organization. The Claude Console provides usage analytics, cost breakdowns, rate limit visibility, workspace management, and pages for managing files, Agent Skills, batch jobs, and Claude Managed Agents resources (agents, sessions, environments, credential vaults, memory stores, and webhooks).

### Signing in

Access to the Claude Console is federated through AWS IAM. See [Set up your account](https://platform.claude.com/docs/en/build-with-claude/claude-platform-on-aws#set-up-your-account) for the full first-time sign-in flow. In short:

1. Assume an IAM role with the `aws-external-anthropic:AssumeConsole` permission. See [Console access](https://platform.claude.com/docs/en/api/claude-platform-on-aws-iam-actions#console-access).
2. Navigate to the Claude Platform on AWS page in the [AWS Console](https://console.aws.amazon.com/).
3. Select **Admin** or **Developer** and click **Sign in**. The AWS Console issues a JSON Web Token (JWT) and redirects you to `platform.claude.com`. On first sign-in, the platform provisions your Claude Console user automatically.

Two Claude Console roles are available: **Admin** and **Developer**. The Admin role grants access to all Claude Console pages and settings available for Claude Platform on AWS. The Developer role grants read access to usage, cost, and rate limit information. On pages such as **Workspaces**, **Agents**, and **Credential vaults**, what either role can view and manage depends on the principal’s IAM policies.

To limit which role a principal can select, allow `AssumeConsole` only in an IAM statement that has a condition on `aws-external-anthropic:Capability` (`admin` or `developer`). Any other statement that allows `AssumeConsole` without that condition, such as one that allows `aws-external-anthropic:*`, grants both roles.
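
A role-limiting policy might look like the output of this sketch. The action and condition key come from this page; the `console_policy` name is hypothetical.

```python
import json


# Hypothetical helper that builds a policy allowing one Claude Console role.
def console_policy(capability: str) -> dict:
    if capability not in ("admin", "developer"):
        raise ValueError("capability must be 'admin' or 'developer'")
    return {
        "Version": "2012-10-17",
        "Statement": [
            {
                "Effect": "Allow",
                "Action": "aws-external-anthropic:AssumeConsole",
                "Resource": "*",  # AssumeConsole doesn't bind to a workspace ARN.
                "Condition": {
                    # An exact string match on the condition key.
                    "StringEquals": {
                        "aws-external-anthropic:Capability": capability
                    }
                },
            }
        ],
    }


print(json.dumps(console_policy("developer"), indent=2))
```

The restriction holds only if no other policy attached to the principal allows `AssumeConsole` unconditionally.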

### Available pages

The **Through AWS gateway** column indicates whether the page reads and writes data through the AWS gateway, where [IAM actions for Claude Platform on AWS](https://platform.claude.com/docs/en/api/claude-platform-on-aws-iam-actions) govern access. Where a page or part of a page doesn’t go through the gateway, its requests reach Anthropic directly and bypass IAM action checks.

| Page | Available | Through AWS gateway | Notes |
| ----- | ----- | ----- | ----- |
| **Usage** | Yes | No | View token usage by model, workspace, and dimension. Data can take a few minutes to appear after a request. |
| **Cost** | Yes | No | View cost breakdowns by model and workspace. AWS Cost Explorer shows the aggregated [Claude Consumption Unit (CCU)](https://platform.claude.com/docs/en/build-with-claude/claude-platform-on-aws#billing) line item. |
| **Rate limits** | Yes | No (except the **Request higher limits** button) | View rate limits. With the Admin role, you can also request higher limits; see [Rate limits and quotas](https://platform.claude.com/docs/en/build-with-claude/claude-platform-on-aws#rate-limits-and-quotas). |
| **Logs** | Yes (Admin role) | No | View per-request metadata such as time, model, workspace, token counts, and status. Log entries do not include prompts or responses. |
| **Workspaces** | Yes | Yes (except spend limits) | View per-region workspaces. With the Admin role, you can also create, rename, and archive workspaces. |
| **Encryption keys** | Yes | Yes | A section of the [Data retention](https://platform.claude.com/data-controls/retention#encryption-keys) page (`platform.claude.com/data-controls/retention`) in the Claude Console, shown while **Organization** is selected in the dropdown menu at the top of the page. Register AWS KMS keys there (Admin role), as described in [Set up CMEK on Claude Platform on AWS](https://platform.claude.com/docs/en/manage-claude/cmek-claude-platform-on-aws). To attach a registered key to a workspace, select the workspace from that dropdown menu, then select the key under **Encryption key**. |
| **HIPAA compliance** | Yes (Admin role) | No | A card in [Data retention in the Claude Console](https://platform.claude.com/data-controls/retention) (`platform.claude.com/data-controls/retention`), for organizations with an active private offer. See [how to enable HIPAA readiness](https://platform.claude.com/docs/en/build-with-claude/claude-platform-on-aws#hipaa-readiness). |
| **Files** | Yes | Yes | View and manage uploaded files. |
| **Skills** | Yes | Yes | View and manage Agent Skills. |
| **Batches** | Yes | Yes | View and manage batch processing jobs. |
| **Agents** | Yes | Yes (except the **Observability** tab) | View and manage agent definitions. An agent’s **Observability** tab shows its session analytics. |
| **Agents overview** | Yes | No (except the list of agents) | View session counts, error rates, and active time for the agents in a workspace. |
| **Sessions** | Yes | Yes | View agent sessions and event history. |
| **Environments** | Yes | Yes | View and manage cloud sandbox configurations for sessions. |
| **Credential vaults** | Yes | Yes | View and manage credential vaults for session authentication. |
| **Memory stores** | Yes | Yes | View and manage persistent agent memory. |
| **Webhooks** | Yes | Yes | View and manage webhook endpoints. |
| **Compliance** | Yes (Admin role) | No (except the **Compliance API** toggle) | Turn on the Compliance API. For the IAM action that the toggle needs, see [Set up the Compliance API](https://platform.claude.com/docs/en/manage-claude/compliance-api-access#set-up-the-compliance-api). |
| **API keys** | No | N/A | Manage API keys in the AWS Console (**Claude Platform on AWS → API keys**). See [API key authentication](https://platform.claude.com/docs/en/build-with-claude/claude-platform-on-aws#api-key-authentication). |
| **Members** | No | N/A | Not applicable. AWS IAM manages access. |
| **Spend limits** | Yes | No | View spend limits. With the Admin role, you can also set monthly limits for your organization and its workspaces; see [Spend limits](https://platform.claude.com/docs/en/build-with-claude/claude-platform-on-aws#spend-limits). AWS Marketplace manages invoicing. View cost breakdowns on the **Cost** page. |
| **Claude Code** | No | N/A | View Claude Code usage on the **Usage** page. |

### Switching organizations

The Claude Console does not support organization switching for Claude Platform on AWS. To access a different organization, sign out and reauthenticate through the AWS Console using the IAM role for that organization’s AWS account.

## Rate limits and quotas

New organizations on Claude Platform on AWS are placed on the Start tier. Anthropic manages rate limits directly, not through AWS quota systems.

Usage tiers are fixed steps: each tier pairs rate limits with a [monthly spend cap](https://platform.claude.com/docs/en/build-with-claude/claude-platform-on-aws#spend-limits), and moving to a higher tier raises both. For tier details and per-model limits, see [Rate limits](https://platform.claude.com/docs/en/api/rate-limits).

Claude Platform on AWS is also subject to [ramp limits](https://platform.claude.com/docs/en/api/rate-limits#ramp-limits), which cap how fast your organization’s token usage on a model can grow.

Organizations on Claude Platform on AWS can move to a higher usage tier automatically as they build a history of paid AWS Marketplace invoices. The badge on the **Rate limits** page shows **Custom tier** for every organization on Claude Platform on AWS, whatever its usage tier.

To request higher limits or a higher tier, use the form in the Claude Console:

1. [Sign in to the Claude Console](https://platform.claude.com/docs/en/build-with-claude/claude-platform-on-aws#signing-in) with the Admin role.

2. Go to [Rate limits in the Claude Console](https://platform.claude.com/spending/rate-limits) (`platform.claude.com/spending/rate-limits`) and click **Request higher limits**.

   <Frame caption="The button is at the top right of the Rate limits page.">
     ![Header of the Rate limits page in the Claude Console, with a Custom tier badge and the Request higher limits button.](https://platform.claude.com/docs/images/rate-limits/request-higher-limits-button.png)
   </Frame>

3. Fill in every field. Rough estimates are fine for the numbers:

   * In **Which models?**, choose the models that need higher limits.
   * Under **Peak tokens per minute**, enter your peak **Input** and **Output** tokens (not daily totals). In **Input**, leave out tokens read from the cache. For most models, they don’t count toward input-token limits (see [Cache-aware ITPM](https://platform.claude.com/docs/en/api/rate-limits#cache-aware-itpm)). The numbers apply to each model you chose. If a model needs different numbers, add them in the next field.
   * In **What are you building, and why do you need higher limits?**, describe your use case and the reason you need higher limits. If you need a higher tier or spend cap, say so here.
   * In **Expected monthly spend**, enter a whole number of US dollars.
   * In **Contact email**, enter one email address for the reply.

   <Frame caption="The form, with an example request.">
     ![Request higher limits form with fields for models, peak tokens per minute, reason, monthly spend, and contact email.](https://platform.claude.com/docs/images/rate-limits/request-higher-limits-form.png)
   </Frame>

4. Click **Send request**.

Anthropic support reviews your request and replies to the contact email address. Your organization can send one request every 24 hours.
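If you keep the `usage` object from each response, you can estimate the **Peak tokens per minute** values from your own logs. The following sketch handles one model at a time. The record layout (`timestamp` plus `usage`), the function name, and the sample numbers are hypothetical. It assumes the usual Messages API usage fields, where cache reads are reported separately from `input_tokens`.

```python
from collections import defaultdict
from datetime import datetime


def peak_tokens_per_minute(records):
    """Return (peak input, peak output) tokens per minute for one model."""
    input_by_minute = defaultdict(int)
    output_by_minute = defaultdict(int)
    for record in records:
        # Bucket each request by the calendar minute it was logged in.
        minute = datetime.fromisoformat(record["timestamp"]).replace(
            second=0, microsecond=0
        )
        usage = record["usage"]
        # Count uncached input and cache writes; leave out cache reads.
        input_by_minute[minute] += usage["input_tokens"] + (
            usage.get("cache_creation_input_tokens") or 0
        )
        output_by_minute[minute] += usage["output_tokens"]
    return (
        max(input_by_minute.values(), default=0),
        max(output_by_minute.values(), default=0),
    )


# Hypothetical log records, for illustration only.
sample = [
    {"timestamp": "2026-10-01T12:00:05+00:00",
     "usage": {"input_tokens": 1200, "cache_creation_input_tokens": 800,
               "output_tokens": 300}},
    {"timestamp": "2026-10-01T12:00:40+00:00",
     "usage": {"input_tokens": 500, "cache_read_input_tokens": 9000,
               "output_tokens": 700}},
    {"timestamp": "2026-10-01T12:01:10+00:00",
     "usage": {"input_tokens": 1000, "output_tokens": 200}},
]
print(peak_tokens_per_minute(sample))  # (2500, 1000)
```

Calendar-minute buckets can understate a burst that straddles two minutes, so consider rounding the result up.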

**Request higher limits** goes through the [AWS gateway](https://platform.claude.com/docs/en/build-with-claude/claude-platform-on-aws#available-pages), so the IAM principal you sign in with also needs these IAM actions. Both are account-scoped, so grant them with `"Resource": "*"` (see [IAM policies](https://platform.claude.com/docs/en/build-with-claude/claude-platform-on-aws#iam-policies)):

* **See the button:** `aws-external-anthropic:ListAccountRateLimitIncreaseRequests`. Without this action, the page shows **Contact sales** instead, with no error message.
* **Send a request:** `aws-external-anthropic:CreateAccountRateLimitIncreaseRequest`. Without this action, the form shows an error when you send the request.

The `AnthropicFullAccess` managed policy grants both actions. For any other policy, including the other AWS managed policies, check that the policy document allows each action in a statement with `"Resource": "*"`. A statement scoped to workspace ARNs doesn’t grant them, even with a `List*` or `Create*` wildcard.
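As a minimal sketch, the following script prints a policy document that grants only these two actions. The `Sid` value is a hypothetical label. The principal still needs its other permissions, such as those for signing in to the Claude Console.

```python
import json

policy = {
    "Version": "2012-10-17",
    "Statement": [
        {
            "Sid": "RequestHigherLimits",  # Hypothetical label
            "Effect": "Allow",
            "Action": [
                # Shows the Request higher limits button
                "aws-external-anthropic:ListAccountRateLimitIncreaseRequests",
                # Allows sending the form
                "aws-external-anthropic:CreateAccountRateLimitIncreaseRequest",
            ],
            # Both actions are account-scoped, so a workspace ARN won't work here
            "Resource": "*",
        }
    ],
}

print(json.dumps(policy, indent=2))
```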

Your organization can’t use the form if it has HIPAA readiness enabled, a Zero Data Retention (ZDR) arrangement, or [customer-managed encryption keys (CMEK) turned on](https://platform.claude.com/docs/en/manage-claude/cmek#availability). Even with both IAM actions, the page shows **Contact sales**, or the form shows an error when you send the request. Contact your Anthropic account representative or [Anthropic support](https://support.claude.com) with the same details instead.

Organizations that can use the form can also contact their account representative or Anthropic support.

## Billing

Claude Platform on AWS bills through [AWS Marketplace](https://aws.amazon.com/marketplace). Usage is denominated in Claude Consumption Units (CCUs), metered hourly, and invoiced monthly in arrears on your AWS bill. CCUs are not prepaid credits. There is no CCU balance or commitment.

For the CCU price, conversion mechanics, discount application, and per-model token rates, see [Claude Platform on AWS pricing](https://platform.claude.com/docs/en/about-claude/pricing#claude-platform-on-aws-pricing).

### Spend limits

The Start, Build, and Scale usage tiers each carry a monthly spend cap; see the [per-tier spend caps](https://platform.claude.com/docs/en/api/rate-limits#spend-limits) for current values. When your organization’s usage for the calendar month reaches its tier’s cap, API requests fail with HTTP 429 (see the [spend-cap error](https://platform.claude.com/docs/en/api/rate-limits#reaching-your-spend-cap)). Retrying doesn’t succeed until 00:00 UTC on the first day of the next month, or until your organization moves to a higher tier. To raise the cap, or to restore access sooner, request a higher tier (see [Rate limits and quotas](https://platform.claude.com/docs/en/build-with-claude/claude-platform-on-aws#rate-limits-and-quotas)).

With the Admin role, you can also set your own monthly spend limits below the cap, in US dollars at list prices. First, [open the Claude Console](https://platform.claude.com/docs/en/build-with-claude/claude-platform-on-aws#using-the-claude-console) and go to [Spend limits in the Claude Console](https://platform.claude.com/spending/spend-limits) (`platform.claude.com/spending/spend-limits`). A limit needs at least one email recipient. A recipient in **Email recipients** under **Organization limit** covers both organization and workspace limits. For a workspace limit, a recipient under **Workspace limits** is also enough. After you add a recipient, set the limit:

* **Organization spend limit:** Under **Organization limit**, click **Set limit** or **Adjust limit** next to **Monthly spend limit**.
* **Workspace spend limits:** Under **Workspace limits**, select a workspace from the dropdown menu. Then click **Set limit** or **Adjust limit** next to **Monthly spend limit**.

When usage reaches a limit you set, requests fail with HTTP 400 (see the [spend limit error](https://platform.claude.com/docs/en/api/rate-limits#setting-your-own-spend-limit)) until 00:00 UTC on the first day of the next month, or until you raise or remove the limit.
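Both the tier cap and your own limits reset at the same moment, so a job scheduler can pause work until then instead of retrying. A minimal sketch of that calculation follows; the function name is hypothetical, and it assumes you pass a timezone-aware `datetime`.

```python
from datetime import datetime, timezone


def next_spend_reset(now):
    """Return 00:00 UTC on the first day of the month after `now`."""
    # Convert first: the month boundary is defined in UTC, not local time.
    now = now.astimezone(timezone.utc)
    if now.month == 12:
        return datetime(now.year + 1, 1, 1, tzinfo=timezone.utc)
    return datetime(now.year, now.month + 1, 1, tzinfo=timezone.utc)


reset = next_spend_reset(datetime(2026, 12, 15, 9, 30, tzinfo=timezone.utc))
print(reset.isoformat())  # 2027-01-01T00:00:00+00:00
```

Treat this time as an upper bound. Access can return earlier if you move to a higher tier, or raise or remove your own limit.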

Spend is calculated at list prices and can take about 2 hours to reflect recent usage. As a result, usage can exceed the cap or a limit before requests start failing. The overshoot is billed.
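One way to account for the delay is to set your limit below your actual budget by the amount you could spend while recent usage is still uncounted. The following sketch treats the delay as 2 hours, which is approximate. The function name, budget, and hourly rate are hypothetical.

```python
def limit_with_headroom(budget_usd, peak_usd_per_hour, lag_hours=2):
    """Return a monthly limit that leaves room for usage not yet counted."""
    # Estimated overshoot: peak spend rate sustained for the whole delay.
    overshoot = peak_usd_per_hour * lag_hours
    return max(0, budget_usd - overshoot)


# Hypothetical figures: $5,000 budget, $150 per hour at peak (list prices).
print(limit_with_headroom(5000, 150))  # 4700
```

This estimate isn’t a guarantee. A longer delay or a higher spend rate than you assumed can still exceed the budget.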

Who gets an email notice depends on what stopped your requests:

* **Tier cap:** Your organization’s **Email recipients** and the email address used at AWS Marketplace sign-up.
* **Organization spend limit:** Your organization’s **Email recipients** only.
* **Workspace spend limit:** The workspace’s **Email recipients**, which you set under **Workspace limits**, or your organization’s if the workspace has none. The AWS Marketplace sign-up address also gets the notice.

Role-based recipients, such as all admins, aren’t available on Claude Platform on AWS.

## Monitoring and logging

AWS CloudTrail can capture all requests that go through the AWS gateway. It can’t capture Claude Console requests that reach Anthropic directly, such as those from the pages marked **No** under **Through AWS gateway** in [Available pages](https://platform.claude.com/docs/en/build-with-claude/claude-platform-on-aws#available-pages). Captured operations fall into two event types:

* **Management events:** Workspace, external key, telemetry destination, compliance, vault, webhook, and rate limit increase request operations. These are logged by default.
* **Data events:** Inference, batch, file, skill, model, user profile, usage and cost report, and Claude Managed Agents operations (other than vaults and webhooks). These require explicit data event logging configuration, which incurs additional CloudTrail charges.

See the [IAM actions reference](https://platform.claude.com/docs/en/api/claude-platform-on-aws-iam-actions#route-to-action-mapping) for the full event type classification and the [AWS CloudTrail documentation](https://docs.aws.amazon.com/awscloudtrail/latest/userguide/) for configuration details.
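The following sketch shows one way to turn on data events for an existing trail with advanced event selectors. It assumes `cloudtrail` is a Boto3 CloudTrail client. The function and selector names are hypothetical, and `resource_type` is left as a parameter: look up the CloudTrail resource type for this service in the AWS documentation.

```python
def enable_data_events(cloudtrail, trail_name, resource_type):
    """Log management events plus data events for one resource type."""
    selectors = [
        {
            # put_event_selectors replaces the trail's selectors, so keep
            # management events in the list.
            "Name": "Management events",  # Hypothetical selector name
            "FieldSelectors": [
                {"Field": "eventCategory", "Equals": ["Management"]},
            ],
        },
        {
            "Name": "Claude data events",  # Hypothetical selector name
            "FieldSelectors": [
                {"Field": "eventCategory", "Equals": ["Data"]},
                # Assumption: the caller supplies the correct resource type.
                {"Field": "resources.type", "Equals": [resource_type]},
            ],
        },
    ]
    return cloudtrail.put_event_selectors(
        TrailName=trail_name,
        AdvancedEventSelectors=selectors,
    )
```

If the trail already has selectors, read them with `get_event_selectors` and merge them into the list first so they aren’t overwritten.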

### Request IDs

Each response includes two request ID headers:

* **AWS request ID (`x-amzn-requestid`):** The primary ID, indexed in CloudTrail. Use this when investigating requests through AWS tooling or when contacting AWS support.
* **Anthropic request ID (`request-id`):** The secondary ID. Use this when contacting Anthropic support.

<CodeGroup>
  ```bash cURL
  # Replace us-west-2 with your AWS region in both the URL and --aws-sigv4
  # -i includes the response headers in the output
  # Omit the x-amz-security-token header if you use long-term IAM user credentials
  curl -i "https://aws-external-anthropic.us-west-2.api.aws/v1/messages" \
    --aws-sigv4 "aws:amz:us-west-2:aws-external-anthropic" \
    -u "$AWS_ACCESS_KEY_ID:$AWS_SECRET_ACCESS_KEY" \
    -H "x-amz-security-token: $AWS_SESSION_TOKEN" \
    -H "content-type: application/json" \
    -H "anthropic-version: 2026-10-21" \
    -H "anthropic-workspace-id: $ANTHROPIC_AWS_WORKSPACE_ID" \
    -d '{
      "model": "claude-opus-5-6",
      "max_tokens": 1024,
      "messages": [
        {"role": "user", "content": "Hello!"}
      ]
    }'
  ```

  ```bash CLI
  # Replace us-west-2 with your AWS region
  # ant reads ANTHROPIC_API_KEY. Generate a key in the AWS Console
  # (see API key authentication).
  export ANTHROPIC_API_KEY="YOUR_AWS_API_KEY"

  # --debug prints the HTTP response, including the X-Amzn-Requestid and
  # Request-Id headers, to stderr
  ant --debug messages create \
    --base-url https://aws-external-anthropic.us-west-2.api.aws \
    --workspace-id "$ANTHROPIC_AWS_WORKSPACE_ID" \
    --model claude-opus-5-6 \
    --max-tokens 1024 \
    --message '{role: user, content: "Hello!"}'
  ```

  ```python Python
  from anthropic import AnthropicAWS

  client = AnthropicAWS()

  response = client.messages.with_raw_response.create(
      model="claude-opus-5-6",
      max_tokens=1024,
      messages=[{"role": "user", "content": "Hello!"}],
  )

  print(response.headers.get("x-amzn-requestid"))  # AWS request ID
  print(response.headers.get("request-id"))  # Anthropic request ID

  message = response.parse()
  print(message.content)
  ```

  ```typescript TypeScript
  import AnthropicAws from "@anthropic-ai/aws-sdk";

  const client = new AnthropicAws();

  const { data: message, response } = await client.messages
    .create({
      model: "claude-opus-5-6",
      max_tokens: 1024,
      messages: [{ role: "user", content: "Hello!" }]
    })
    .withResponse();

  console.log(response.headers.get("x-amzn-requestid")); // AWS request ID
  console.log(response.headers.get("request-id")); // Anthropic request ID
  console.log(message.content);
  ```

  ```csharp C#
  using Anthropic;
  using Anthropic.Aws;
  using Anthropic.Models.Messages;

  var client = new AnthropicAwsClient();

  using var response = await client.WithRawResponse.Messages.Create(new()
  {
      Model = Model.ClaudeOpus5_6,
      MaxTokens = 1024,
      Messages = [new UserMessageParam { Content = "Hello!" }]
  });

  Console.WriteLine(response.GetHeaderValues("x-amzn-requestid").First()); // AWS request ID
  Console.WriteLine(response.RequestID); // Anthropic request ID
  Console.WriteLine(await response.Deserialize());
  ```

  ```go Go
  package main

  import (
  	"context"
  	"fmt"
  	"net/http"

  	"github.com/anthropics/anthropic-sdk-go/v2"
  	anthropicaws "github.com/anthropics/anthropic-sdk-go/v2/aws"
  	"github.com/anthropics/anthropic-sdk-go/v2/option"
  )

  func main() {
  	client, err := anthropicaws.NewClient(context.Background(), anthropicaws.ClientConfig{})
  	if err != nil {
  		panic(err)
  	}

  	// WithResponseInto stores the raw HTTP response so its headers can be read
  	var response *http.Response
  	message, err := client.Messages.New(
  		context.Background(),
  		anthropic.MessageNewParams{
  			Model:     anthropic.ModelClaudeOpus5_6,
  			MaxTokens: 1024,
  			Messages: []anthropic.MessageParam{
  				anthropic.NewUserMessage(anthropic.NewTextBlock("Hello!")),
  			},
  		},
  		option.WithResponseInto(&response),
  	)
  	if err != nil {
  		panic(err)
  	}

  	fmt.Println(response.Header.Get("x-amzn-requestid")) // AWS request ID
  	fmt.Println(response.Header.Get("request-id"))       // Anthropic request ID
  	fmt.Println(message.Content)
  }
  ```

  ```java Java
  import com.anthropic.aws.backends.AwsBackend;
  import com.anthropic.client.AnthropicClient;
  import com.anthropic.client.okhttp.AnthropicOkHttpClient;
  import com.anthropic.core.http.HttpResponseFor;
  import com.anthropic.models.messages.Message;
  import com.anthropic.models.messages.MessageCreateParams;
  import com.anthropic.models.messages.Model;

  void main() {
      AnthropicClient client = AnthropicOkHttpClient.builder()
          .backend(AwsBackend.fromEnv())
          .build();

      HttpResponseFor<Message> response = client.messages().withRawResponse().create(
          MessageCreateParams.builder()
              .model(Model.CLAUDE_OPUS_5_6)
              .maxTokens(1024)
              .addUserMessage("Hello!")
              .build()
      );

      IO.println(response.headers().values("x-amzn-requestid").get(0)); // AWS request ID
      IO.println(response.requestId().orElse(null)); // Anthropic request ID
      IO.println(response.parse().content());
  }
  ```

  ```php PHP
  <?php

  // Assumes the SDK was installed with Composer
  require __DIR__ . '/vendor/autoload.php';

  use Anthropic\Aws\Client;
  use Anthropic\Messages\Model;

  $client = new Client();

  $response = $client->messages->raw->create([
      'model' => Model::CLAUDE_OPUS_5_6,
      'maxTokens' => 1024,
      'messages' => [['role' => 'user', 'content' => 'Hello!']],
  ]);

  echo $response->getHeaderLine('x-amzn-requestid') . "\n"; // AWS request ID
  echo $response->getHeaderLine('request-id') . "\n"; // Anthropic request ID
  echo $response->parse();
  ```

  ```ruby Ruby
  require "anthropic"

  client = Anthropic::AWSClient.new

  # Read response headers in per-request middleware, which receives the
  # raw HTTP response before the SDK parses it
  aws_request_id = nil
  anthropic_request_id = nil
  read_request_ids = lambda do |request, call_next|
    response = call_next.call(request)
    # Keys in response.headers are lowercase
    aws_request_id = response.headers["x-amzn-requestid"]
    anthropic_request_id = response.headers["request-id"]
    response
  end

  message = client.messages.create(
    model: Anthropic::Model::CLAUDE_OPUS_5_6,
    max_tokens: 1024,
    messages: [{ role: "user", content: "Hello!" }],
    request_options: { middleware: [read_request_ids] }
  )

  puts aws_request_id # AWS request ID
  puts anthropic_request_id # Anthropic request ID
  puts message.content
  ```

  ```rust Rust
  use anthropic::{
      platforms::aws,
      types::messages::{MessageCreateParams, MessageParam, Model},
  };

  // Assumes the Tokio runtime is a dependency
  #[tokio::main]
  async fn main() -> Result<(), Box<dyn std::error::Error>> {
      let client = aws::Client::from_env()?;

      let question = MessageParam::user("Hello!");
      let params = MessageCreateParams::new(Model::ClaudeOpus5_6, [question], 1024);
      let response = client.messages().create(params).with_response().await?;

      let headers = response.headers();
      println!("{:?}", headers.get("x-amzn-requestid")); // AWS request ID
      println!("{:?}", headers.get("request-id")); // Anthropic request ID

      let message = response.into_body();
      println!("{:#?}", message.content);
      Ok(())
  }
  ```
</CodeGroup>
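To trace a request in CloudTrail, you can search delivered log files for the AWS request ID. The following sketch assumes you copied the trail’s gzipped JSON files from S3 to a local directory, and that the `x-amzn-requestid` value appears in each record’s `requestID` field. The function name is hypothetical.

```python
import gzip
import json
from pathlib import Path


def find_events(log_dir, aws_request_id):
    """Yield CloudTrail records whose requestID matches the given ID."""
    for path in sorted(Path(log_dir).rglob("*.json.gz")):
        with gzip.open(path, "rt", encoding="utf-8") as log_file:
            # Files without a Records array contribute nothing.
            records = json.load(log_file).get("Records", [])
        for record in records:
            # Assumption: requestID holds the x-amzn-requestid value.
            if record.get("requestID") == aws_request_id:
                yield record
```

Inference requests are data events, so they appear in these files only if data event logging was on when the request was made.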

Anthropic recommends logging your activity on at least a 30-day rolling basis to understand usage patterns and investigate issues.
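One minimal way to keep a rolling log is to write both request IDs as JSON lines to a file that rotates daily. The function names, logger name, and record fields in this sketch are hypothetical.

```python
import json
import logging
from datetime import datetime, timezone
from logging.handlers import TimedRotatingFileHandler


def make_request_logger(path):
    """Return a logger that rotates at midnight UTC and keeps 30 old files."""
    handler = TimedRotatingFileHandler(
        path, when="midnight", backupCount=30, utc=True
    )
    logger = logging.getLogger("claude_requests")  # Hypothetical logger name
    logger.setLevel(logging.INFO)
    logger.propagate = False  # Keep these records out of the root logger
    logger.addHandler(handler)
    return logger


def log_request(logger, model, headers):
    """Write one JSON line with both request IDs from the response headers."""
    logger.info(json.dumps({
        "time": datetime.now(timezone.utc).isoformat(),
        "model": model,
        "aws_request_id": headers.get("x-amzn-requestid"),
        "anthropic_request_id": headers.get("request-id"),
    }))
```

With the Python SDK, you would pass `response.headers` from a `with_raw_response` call as `headers`. Call `make_request_logger` once per process so the handler isn’t attached twice.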

<Note>
  AWS CloudTrail is configured within your AWS account. Enabling logging does not provide AWS or Anthropic access to your content beyond what is necessary for billing and service operation.
</Note>

## Migrating from Amazon Bedrock

If you currently use Claude on Bedrock, migrating to Claude Platform on AWS requires changes throughout your integration. SigV4 signing remains supported, but the signing context, base URL, model IDs, SDK client and package, request headers, and region availability all change. If you use `bedrock-runtime`, the API format and streaming format change too. Claude Platform on AWS also provisions a new Anthropic organization.

### What changes

What you need to change depends on which Bedrock integration you’re coming from. The following table covers both [Claude in Amazon Bedrock (`bedrock-mantle`)](https://platform.claude.com/docs/en/build-with-claude/claude-in-amazon-bedrock) (Messages API at `bedrock-mantle.{region}.api.aws`) and [Claude on Amazon Bedrock (`bedrock-runtime`)](https://platform.claude.com/docs/en/build-with-claude/claude-on-amazon-bedrock-legacy) (the InvokeModel and Converse APIs).

| Aspect | From [Amazon Bedrock (`bedrock-mantle`)](https://platform.claude.com/docs/en/build-with-claude/claude-in-amazon-bedrock) | From [Amazon Bedrock (`bedrock-runtime`)](https://platform.claude.com/docs/en/build-with-claude/claude-on-amazon-bedrock-legacy) | To Claude Platform on AWS |
| ----- | ----- | ----- | ----- |
| **Base URL** | `bedrock-mantle.{region}.api.aws` | `bedrock-runtime.{region}.amazonaws.com` | `aws-external-anthropic.{region}.api.aws` |
| **API format** | Messages API at `/anthropic/v1/messages` | Bedrock Converse / InvokeModel | Claude API (`/v1/{endpoint}`) |
| **Model IDs** | `anthropic.claude-haiku-4-5` | `anthropic.claude-haiku-4-5-20251001-v1:0` (with a `us.` or `global.` inference profile prefix) | `claude-haiku-4-5` |
| **SDK client** | `AnthropicBedrockMantle` | `AnthropicBedrock` / Bedrock SDK | Platform-specific client (see [Install an SDK](https://platform.claude.com/docs/en/build-with-claude/claude-platform-on-aws#install-an-sdk)), in beta |
| **SDK package** | Python: `anthropic[bedrock]`; TypeScript: `@anthropic-ai/bedrock-sdk`; C#: `Anthropic.Bedrock`; Go: `github.com/anthropics/anthropic-sdk-go/v2/bedrock`; Java: `com.anthropic:anthropic-java-bedrock`; PHP: `anthropic-ai/sdk`; Ruby: `anthropic`; Rust: `anthropic --features bedrock` | Python: `anthropic[bedrock]`; TypeScript: `@anthropic-ai/bedrock-sdk`; C#: `Anthropic.Bedrock`; Go: `github.com/anthropics/anthropic-sdk-go/bedrock`; Java: `com.anthropic:anthropic-java-bedrock`; PHP: `anthropic-ai/sdk`; Ruby: `anthropic`; Rust: `anthropic --features bedrock`; or the AWS SDK | Python: `anthropic[aws]`; TypeScript: `@anthropic-ai/aws-sdk`; C#: `Anthropic.Aws`; Go: `github.com/anthropics/anthropic-sdk-go/v2/aws`; Java: `com.anthropic:anthropic-java-aws`; PHP: `anthropic-ai/sdk`; Ruby: `anthropic`; Rust: `anthropic --features aws` (see [Install an SDK](https://platform.claude.com/docs/en/build-with-claude/claude-platform-on-aws#install-an-sdk)) |
| **SigV4 service name and IAM action namespace** | `bedrock-mantle` | `bedrock` | `aws-external-anthropic`, plus two STS actions (see [IAM policies](https://platform.claude.com/docs/en/build-with-claude/claude-platform-on-aws#iam-policies)) |
| **API key, if you use one** | Amazon Bedrock API key | Amazon Bedrock API key | A new [Claude Platform on AWS API key](https://platform.claude.com/docs/en/build-with-claude/claude-platform-on-aws#api-key-authentication), plus the IAM permissions to use it |
| **Streaming format** | SSE | AWS EventStream | SSE (same as Claude API) |
| **Workspace header** | Not applicable | Not applicable | `anthropic-workspace-id`, required on inference and resource requests |
| **Region availability** | See [Amazon Bedrock regions](https://docs.aws.amazon.com/bedrock/latest/userguide/bedrock-regions.html) | See [Amazon Bedrock regions](https://docs.aws.amazon.com/bedrock/latest/userguide/bedrock-regions.html) | All AWS commercial regions |
| **Anthropic organization** | None required | None required | New organization created at sign-up. Existing organizations can’t be converted (see [Moving from an existing Anthropic organization](https://platform.claude.com/docs/en/build-with-claude/claude-platform-on-aws#moving-from-an-existing-anthropic-organization)) |

If you’re on Claude in Amazon Bedrock (`bedrock-mantle`), the request body already uses the Messages API format. The request-level changes are the base URL and path, the SigV4 service name, the model IDs, and the added `anthropic-workspace-id` header. If you’re on the InvokeModel or Converse API, you also need to rewrite the request and response shapes to the Messages API format. See [Claude on Amazon Bedrock (`bedrock-runtime`)](https://platform.claude.com/docs/en/build-with-claude/claude-on-amazon-bedrock-legacy) for the request-shape mapping.
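The following sketch applies the table’s changes to a simple InvokeModel request, before signing. The helper names and workspace ID are hypothetical. It assumes model IDs follow the patterns in the table and that the body has no Bedrock-specific fields other than `anthropic_version`.

```python
import re


def to_platform_model_id(bedrock_id):
    """Strip the inference profile, vendor prefix, and date/version suffix."""
    # Assumption: IDs follow the patterns shown in the migration table.
    model = re.sub(r"^(?:(?:us|global)\.)?anthropic\.", "", bedrock_id)
    return re.sub(r"-\d{8}-v\d+:\d+$", "", model)


def convert_invoke_model(bedrock_id, body, region, workspace_id):
    """Return the URL, headers, and body for an unsigned Messages API request."""
    # InvokeModel carries the version in the body; the Messages API uses a header.
    new_body = {k: v for k, v in body.items() if k != "anthropic_version"}
    # InvokeModel takes the model ID outside the body; the Messages API needs it inside.
    new_body["model"] = to_platform_model_id(bedrock_id)
    url = f"https://aws-external-anthropic.{region}.api.aws/v1/messages"
    headers = {
        "content-type": "application/json",
        "anthropic-version": "2026-10-21",
        "anthropic-workspace-id": workspace_id,
    }
    return url, headers, new_body


url, headers, body = convert_invoke_model(
    "us.anthropic.claude-haiku-4-5-20251001-v1:0",
    {
        "anthropic_version": "bedrock-2023-05-31",
        "max_tokens": 1024,
        "messages": [{"role": "user", "content": "Hello!"}],
    },
    region="us-west-2",
    workspace_id="YOUR_WORKSPACE_ID",  # Hypothetical placeholder
)
print(body["model"])  # claude-haiku-4-5
```

Sign the result with the `aws-external-anthropic` service name, and check each converted model ID against the models available to your workspace.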

### What you gain

* Typically same-day access to new models and features (see [feature limitations](https://platform.claude.com/docs/en/build-with-claude/claude-platform-on-aws#features-not-supported))
* Agent Skills for document generation (PowerPoint, Excel, Word, PDF)
* Code execution in Anthropic’s managed sandbox
* More Claude API beta features, through the `anthropic-beta` header (see [feature limitations](https://platform.claude.com/docs/en/build-with-claude/claude-platform-on-aws#features-not-supported))
* Claude Console for quota visibility and usage analytics
* Direct Anthropic support

### What stays the same

* AWS IAM with SigV4 as an authentication method
* AWS as the invoicing party. The billing channel changes from native AWS service to AWS Marketplace (see [Commercial considerations](https://platform.claude.com/docs/en/build-with-claude/claude-platform-on-aws#commercial-considerations)).
* AWS commitment retirement (usage continues to draw down your AWS spend commitment)

### Migration pitfalls

Before your first request, [enable outbound web identity federation](https://platform.claude.com/docs/en/build-with-claude/claude-platform-on-aws#enable-outbound-web-identity-federation) once for each AWS account that hasn’t used Claude Platform on AWS. Without it, every request fails with a federation error. Bedrock doesn’t require this step.

<Warning>
  **Zero Data Retention (ZDR) is opt-in on Claude Platform on AWS.** Before migrating production workloads that depend on data-retention guarantees, confirm that ZDR is enabled for your organization and [applies to the models you use](https://platform.claude.com/docs/en/build-with-claude/claude-platform-on-aws#data-retention).
</Warning>

The two platforms handle your data differently:

* **Bedrock:** AWS is the data processor and Anthropic does not retain inference inputs or outputs. Anthropic’s ZDR program does not apply there.
* **Claude Platform on AWS:** Anthropic processes inference data as an independent data processor. ZDR follows the first-party Claude API policy: it is available on request through your Anthropic account representative.

The data retention requirement for Covered Models applies on both platforms. To learn where each platform keeps that data, see [Model-specific data retention requirements](https://platform.claude.com/docs/en/manage-claude/api-and-data-retention#model-specific-data-retention-requirements).

### Commercial considerations

* **Anthropic terms of service:** Using Claude Platform on AWS requires accepting Anthropic’s Commercial Terms of Service and Usage Policy. If your organization hasn’t already accepted these (for example, if you’ve only used Claude through Bedrock), you’re prompted during account setup. See [Set up your account](https://platform.claude.com/docs/en/build-with-claude/claude-platform-on-aws#set-up-your-account).
* **Discounts and private offers:** Negotiated discounts and AWS Marketplace private offers don’t transfer automatically between Bedrock and Claude Platform on AWS. Work with your Anthropic account representative to set up commercial terms for Claude Platform on AWS.

## IAM policies

Claude Platform on AWS integrates with AWS IAM for access control. You grant or deny access to specific API actions on specific workspaces using standard IAM policy syntax.

The SigV4 service name and the IAM action namespace are both `aws-external-anthropic`. Actions follow the pattern `aws-external-anthropic:<Action>` (for example, `aws-external-anthropic:CreateInference`).

Every principal that calls the API, with SigV4 or an API key, also needs permission for two AWS STS actions: `sts:GetWebIdentityToken` and `sts:TagGetWebIdentityToken`. The Claude Platform on AWS gateway calls STS as that principal to get a JWT it forwards to Anthropic (see [Enable outbound web identity federation](https://platform.claude.com/docs/en/build-with-claude/claude-platform-on-aws#enable-outbound-web-identity-federation)). If either permission is missing, requests fail with a 403 `permission_error` whose message names the denied action, even when the `aws-external-anthropic` actions are granted.
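To check a role or user before its first request, you can run the two STS actions through the IAM policy simulator. This sketch assumes `iam` is a Boto3 IAM client whose caller has `iam:SimulatePrincipalPolicy`. The function name is hypothetical, and the context values mirror the conditions in [Example: deny batch inference](https://platform.claude.com/docs/en/build-with-claude/claude-platform-on-aws#example-deny-batch-inference).

```python
STS_ACTIONS = ["sts:GetWebIdentityToken", "sts:TagGetWebIdentityToken"]


def denied_sts_actions(iam, principal_arn):
    """Return the required STS actions the simulator does not allow."""
    response = iam.simulate_principal_policy(
        PolicySourceArn=principal_arn,
        ActionNames=STS_ACTIONS,
        # Supply the condition keys a scoped policy checks, so the
        # simulation resembles a call made by the gateway.
        ContextEntries=[
            {
                "ContextKeyName": "sts:IdentityTokenAudience",
                "ContextKeyValues": ["https://api.anthropic.com"],
                "ContextKeyType": "stringList",
            },
            {
                "ContextKeyName": "aws:CalledViaLast",
                "ContextKeyValues": ["aws-external-anthropic.amazonaws.com"],
                "ContextKeyType": "string",
            },
        ],
    )
    # EvalDecision is "allowed", "explicitDeny", or "implicitDeny".
    return [
        result["EvalActionName"]
        for result in response["EvaluationResults"]
        if result["EvalDecision"] != "allowed"
    ]
```

An empty list suggests the principal’s policies grant both actions. The simulator’s results can differ from live requests, so confirm with a real call.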

If the principal has the `AnthropicFullAccess`, `AnthropicLimitedAccess`, or `AnthropicReadOnlyAccess` AWS managed policy, or administrator access, it already has both actions. A custom policy must grant them, as the following example does. The example allows `sts:GetWebIdentityToken` only when the gateway makes the call and names one of Anthropic’s two audiences, as those managed policies do.

### Example: deny batch inference

The following policy allows real-time inference while blocking batch processing:

```json
{
  "Version": "2012-10-17",
  "Statement": [
    {
      "Effect": "Allow",
      "Action": [
        "aws-external-anthropic:CreateInference",
        "aws-external-anthropic:CountTokens",
        "aws-external-anthropic:GetModel",
        "aws-external-anthropic:ListModels",
        "aws-external-anthropic:GetWorkspace"
      ],
      "Resource": "arn:aws:aws-external-anthropic:*:*:workspace/*"
    },
    {
      "Effect": "Allow",
      "Action": ["aws-external-anthropic:ListWorkspaces", "sts:TagGetWebIdentityToken"],
      "Resource": "*"
    },
    {
      "Effect": "Allow",
      "Action": "sts:GetWebIdentityToken",
      "Resource": "*",
      "Condition": {
        "ForAnyValue:StringEquals": {
          "sts:IdentityTokenAudience": [
            "https://api.anthropic.com",
            "https://platform.claude.com"
          ]
        },
        "StringEquals": {
          "aws:CalledViaLast": "aws-external-anthropic.amazonaws.com"
        }
      }
    },
    {
      "Effect": "Deny",
      "Action": [
        "aws-external-anthropic:CreateBatchInference",
        "aws-external-anthropic:GetBatchInference",
        "aws-external-anthropic:ListBatchInferences"
      ],
      "Resource": "*"
    }
  ]
}
```

The `GetBatchInference` action authorizes both the batch metadata route and the batch results route. Denying it blocks both reads. For a Deny-only policy suitable for ZDR-sensitive workloads, see [Feature lockdown for a ZDR-sensitive workspace](https://platform.claude.com/docs/en/api/claude-platform-on-aws-iam-actions#feature-lockdown-for-a-zdr-sensitive-workspace).

<Note>
  `ListWorkspaces` is account-scoped, so it appears in a separate Allow statement with `"Resource": "*"`. Specifying a workspace ARN on an account-scoped action has no effect (see [Provisioning automation](https://platform.claude.com/docs/en/api/claude-platform-on-aws-iam-actions#provisioning-automation)).

  This policy assumes AWS SigV4 authentication. If the principal authenticates with an API key, also add `aws-external-anthropic:CallWithBearerToken` to the `"Resource": "*"` Allow statement that holds `ListWorkspaces`. `CallWithBearerToken` is a route-less authentication-layer action that does not bind to a workspace ARN. See [Per-customer workspace isolation](https://platform.claude.com/docs/en/api/claude-platform-on-aws-iam-actions#per-customer-workspace-isolation) for a policy that grants it.
</Note>
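If you generate policies in code, the API key change can be sketched as follows. The function name is hypothetical, and it assumes the policy has an account-scoped Allow statement for `ListWorkspaces`, like the batch-deny example.

```python
import copy

LIST_WORKSPACES = "aws-external-anthropic:ListWorkspaces"
BEARER_TOKEN = "aws-external-anthropic:CallWithBearerToken"


def allow_api_key(policy):
    """Return a copy of the policy that also allows CallWithBearerToken."""
    patched = copy.deepcopy(policy)
    for statement in patched["Statement"]:
        actions = statement.get("Action", [])
        # IAM accepts a single string or a list; normalize to a list.
        if isinstance(actions, str):
            actions = [actions]
        if (
            statement["Effect"] == "Allow"
            and statement.get("Resource") == "*"
            and LIST_WORKSPACES in actions
        ):
            if BEARER_TOKEN not in actions:
                actions.append(BEARER_TOKEN)
            statement["Action"] = actions
            return patched
    raise ValueError("No account-scoped Allow statement for ListWorkspaces")
```

The function raises an error rather than adding the action to a workspace-scoped statement, where it would have no effect.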

### Managed policies

AWS provides five managed policies (`AnthropicFullAccess`, `AnthropicReadOnlyAccess`, `AnthropicInferenceAccess`, `AnthropicLimitedAccess`, and `AnthropicSelfHostedEnvironmentAccess`) for common access patterns. For the actions each policy grants, see [Managed policies](https://platform.claude.com/docs/en/api/claude-platform-on-aws-iam-actions#managed-policies) in IAM actions for Claude Platform on AWS. The same page has the complete list of IAM actions, the route-to-action mapping, and additional policy examples.

## Next steps

<CardGroup cols={2}>
  <Card title="Features overview" icon="stack" href="https://platform.claude.com/docs/en/build-with-claude/overview">
    Explore Claude’s advanced features and capabilities.
  </Card>

  <Card title="Pricing" icon="chart" href="https://platform.claude.com/docs/en/about-claude/pricing#claude-platform-on-aws-pricing">
    Learn about Claude Platform on AWS pricing and Claude Consumption Unit rates.
  </Card>

  <Card title="Model deprecations" icon="arrow-clockwise" href="https://platform.claude.com/docs/en/about-claude/model-deprecations">
    As safer and more capable models launch, Anthropic regularly retires older ones. See all API deprecations, along with recommended replacements.
  </Card>
</CardGroup>

## Additional resources

<CardGroup cols={2}>
  <Card title="Claude Console" icon="browser" href="https://platform.claude.com/">
    View usage, cost, and workspaces in the Claude Console. Sign in through the AWS Console.
  </Card>

  <Card title="Claude in Amazon Bedrock (bedrock-mantle)" icon="cloud" href="https://platform.claude.com/docs/en/build-with-claude/claude-in-amazon-bedrock">
    Use AWS-operated Claude if you need AWS as the sole data processor.
  </Card>

  <Card title="AWS Marketplace" icon="coins" href="https://aws.amazon.com/marketplace">
    Manage your AWS Marketplace subscription and billing.
  </Card>
</CardGroup>
